# Ad Copy and Creative Briefs

How to write ads that sound like the owner, and how to hand a visual off to Canva.

Read [the shared voice profile](../../../shared/voice-profile.md) first. Ads carry the owner's name and their neighbors see them. Generic ad-speak in a local market is worse than no ad.

---

## Three variants, three different bets

Draft three variants per ad slot. Each one tests one thing, and you state which.

| Variant | Tests |
|---|---|
| A | The offer — what is being promised |
| B | The angle — the reason to care, usually a different pain |
| C | The format — question versus statement, short versus specific |

Three headlines that differ by a single word still teach nothing after USD 600 of spend. If the owner wants only one ad, give one and say which bet it is making.
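
A quick way to catch near-duplicate headlines before they run is to compare their words pairwise. This is a minimal sketch: the function names and the three-word threshold are assumptions made up for illustration, not a platform rule.

```python
import re
from itertools import combinations

# Assumption: fewer than three different words counts as a near-duplicate.
MIN_DIFFERENT_WORDS = 3


def word_set(text: str) -> set[str]:
    """Lowercase the text and return its distinct words."""
    return set(re.findall(r"[a-z0-9']+", text.lower()))


def near_duplicates(headlines: dict[str, str]) -> list[tuple[str, str]]:
    """Hypothetical helper: return variant pairs whose headlines barely differ."""
    flagged = []
    for (name_a, text_a), (name_b, text_b) in combinations(headlines.items(), 2):
        a, b = word_set(text_a), word_set(text_b)
        # Count the words unique to each side and keep the larger count.
        if max(len(a - b), len(b - a)) < MIN_DIFFERENT_WORDS:
            flagged.append((name_a, name_b))
    return flagged


# Made-up headlines: A and B differ by one word.
print(near_duplicates({
    "A": "Book your AC tune-up today",
    "B": "Book your AC tune-up now",
    "C": "Nobody wants to call us in July",
}))  # [('A', 'B')]
```

An empty result only means the wording differs. Whether the variants make different bets is still a judgment call.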

---

## The structure that works for local service

1. **Say who it is for, in their words.** "Bergen County homeowners" beats "valued customers."
2. **Name the actual problem.** Specific beats broad. "AC quit in the middle of a heat wave" beats "HVAC issues."
3. **Say what happens next.** A real, small next step.
4. **One call to action.** Not three.

Keep the body under 40 words on most placements. People are scrolling.
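
Two of these rules are mechanical enough to check in code: the word limit and the single call to action. A minimal sketch, assuming words are separated by whitespace; `structure_problems` is a hypothetical name.

```python
MAX_BODY_WORDS = 40  # the body must stay under this count


def structure_problems(body: str, ctas: list[str]) -> list[str]:
    """Hypothetical helper: list the length and call-to-action rules a draft breaks."""
    problems = []
    # Assumption: splitting on whitespace is a close enough word count.
    count = len(body.split())
    if count >= MAX_BODY_WORDS:
        problems.append(f"body is {count} words; keep it under {MAX_BODY_WORDS}")
    if len(ctas) != 1:
        problems.append(f"found {len(ctas)} calls to action; use exactly one")
    return problems


print(structure_problems("Takes about an hour.", ["Book a time", "Call now"]))
# ['found 2 calls to action; use exactly one']
```

The audience, the problem, and the next step still need a read-through.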

---

## Worked example

Okonkwo Mechanical, spring tune-up campaign. Ray's voice profile: short sentences, contractions, "the work" not "solutions," never "reach out."

```
Variant A — tests the offer
  Headline:  USD 89 AC Tune-Up Before the First Hot Week
  Body:      We check the whole system, clean the coils, and tell you
             straight if anything's about to go. Takes about an hour.
             Booking now for May.
  CTA:       Book a time

Variant B — tests the angle (fear of the July breakdown)
  Headline:  Nobody Wants To Call Us In July
  Body:      Most emergency calls we get in summer were fixable in spring
             for a fraction of the cost. An hour now saves the 95-degree
             phone call later.
  CTA:       Book a time

Variant C — tests the format (question, shorter)
  Headline:  When Did You Last Have The AC Looked At?
  Body:      If the answer is "no idea," it's time. USD 89, about an hour,
             and a straight answer on what shape it's in.
  CTA:       Book a time
```

All three sound like Ray. None uses a word he has never written.

---

## Rules that keep ads out of trouble

- **Never invent a price, guarantee, discount, or credential.** If the owner has not said it, it does not go in the ad. This is a legal exposure, not a style preference.
- **Never state a response time the owner cannot meet.** "We answer in 15 minutes" written into an ad becomes a promise they will be held to.
- **Avoid superlatives the owner cannot back.** "Best in the county" invites a challenge and reads as noise.
- **Match the ad to the landing page.** An ad promising USD 89 that lands on a page with no price is the fastest way to waste a budget.
- **Watch platform rules.** Personal attributes, health claims, and before-and-after imagery are restricted on most platforms. A rejected ad wastes days.
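
The price, response-time, superlative, and landing-page rules above can get a rough first pass in code. This is a sketch under assumptions: prices are written as `USD 89`, the superlative list is a short made-up sample, and `flag_claims` is a hypothetical name.

```python
import re

# Assumption: prices are written as "USD 89", "USD 1,200", or "USD 89.50".
PRICE = re.compile(r"USD \d+(?:,\d{3})*(?:\.\d{2})?")
# Assumption: a number followed by minutes or hours may read as a time promise.
TIME_CLAIM = re.compile(r"\b\d+\s*(?:minutes?|hours?)\b", re.IGNORECASE)
# Assumption: a sample list only; extend it for the owner's trade.
SUPERLATIVES = ("best", "fastest", "cheapest")


def flag_claims(ad: str, approved_prices: set[str], landing_page: str) -> list[str]:
    """Hypothetical helper: return claims the owner should confirm before launch."""
    flags = []
    landing_prices = set(PRICE.findall(landing_page))
    for price in PRICE.findall(ad):
        if price not in approved_prices:
            flags.append(f"price not from the owner: {price}")
        if price not in landing_prices:
            flags.append(f"price missing from landing page: {price}")
    flags += [f"time claim: {m}" for m in TIME_CLAIM.findall(ad)]
    words = set(re.findall(r"[a-z]+", ad.lower()))
    flags += [f"superlative: {w}" for w in SUPERLATIVES if w in words]
    return flags


for flag in flag_claims(
    "Best in the county. We answer in 15 minutes. USD 89.",
    approved_prices={"USD 89"},
    landing_page="Book your spring tune-up.",
):
    print(flag)
# price missing from landing page: USD 89
# time claim: 15 minutes
# superlative: best
```

A flag is a question for the owner, not a verdict. The sketch does not cover guarantees, discounts, credentials, or platform policy.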

---

## Creative briefs

When Canva is connected, generate the asset. When it is not, the brief is the deliverable: hand it to the owner or their designer as finished work.

```
Creative brief — Spring Tune-Up, Variant B

Message:      The July emergency call you can avoid in May
Format:       Square 1080x1080 for feed, 1080x1920 for stories
Visual:       Technician at an outdoor condenser unit, daylight, real work
              clothes. Not stock-photo polished.
Text on art:  "Nobody wants to call us in July" (large, top third)
Secondary:    "USD 89 spring tune-up" (bottom, smaller)
Brand:        Okonkwo Mechanical logo bottom right. Navy and white.
Avoid:        Cartoon thermometers, sweating-emoji visuals, stock smiling
              families in living rooms
Deliverables: Both sizes, PNG
```

Confirm brand colors, logo, and fonts against what the owner has actually used before. If nothing is on file, ask once and record the answer rather than picking for them.

---

## Sizes worth having on hand

| Placement | Size (width x height, px) |
|---|---|
| Feed, square | 1080 x 1080 |
| Feed, portrait | 1080 x 1350 |
| Stories and Reels, TikTok | 1080 x 1920 |
| Right column and misc | 1200 x 628 |

At minimum, generate the square (1080 x 1080) and the full vertical (1080 x 1920). Most of the cheap impressions come from vertical placements, and a square image stretched into a vertical slot looks like a mistake.
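
The size of that distortion follows from the table. A minimal sketch, assuming the image is scaled to fill the slot with no cropping or padding; the dictionary keys and `vertical_stretch` are hypothetical names.

```python
# (width, height) in pixels, from the table; the keys are hypothetical labels.
SIZES = {
    "feed_square": (1080, 1080),
    "feed_portrait": (1080, 1350),
    "stories": (1080, 1920),
    "right_column": (1200, 628),
}


def vertical_stretch(source: str, slot: str) -> float:
    """Height distortion relative to width; 1.0 means the shapes match."""
    src_w, src_h = SIZES[source]
    slot_w, slot_h = SIZES[slot]
    # Assumption: the image fills the slot exactly, with no crop or padding.
    return (slot_h / src_h) / (slot_w / src_w)


print(round(vertical_stretch("feed_square", "stories"), 2))  # 1.78
```

Under that assumption, everything in the square image comes out about 78% taller than it should.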

---

## After the ads run

Come back with the variant comparison, checked against the minimum volumes in `diagnostics.md`: 1,000 impressions and 15 results per variant before naming a winner. Then say what the winner taught, not just which one won: "the fear-of-July angle beat the price angle by 40%, so lead with consequence, not discount, in the next round."
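
The volume gate and the margin can be sketched as follows. The two minimums come from the rule above; ranking by results per impression, the `pick_winner` name, and the sample counts are assumptions for illustration, not real campaign data.

```python
from typing import Optional

MIN_IMPRESSIONS = 1000  # per variant
MIN_RESULTS = 15        # per variant


def pick_winner(
    variants: dict[str, tuple[int, int]],
) -> Optional[tuple[str, str, float]]:
    """Hypothetical helper: return (winner, runner-up, relative lift) or None.

    Each value is (impressions, results). None means it is too early to call.
    """
    if len(variants) < 2:
        return None
    # Every variant has to clear both minimums before any winner is named.
    if any(i < MIN_IMPRESSIONS or r < MIN_RESULTS for i, r in variants.values()):
        return None
    # Assumption: rank by results per impression.
    rates = {name: r / i for name, (i, r) in variants.items()}
    first, second = sorted(rates, key=rates.get, reverse=True)[:2]
    return first, second, rates[first] / rates[second] - 1


# Made-up counts for illustration only.
outcome = pick_winner({"A": (4000, 20), "B": (4000, 28), "C": (4000, 16)})
if outcome is None:
    print("Too early to call")
else:
    winner, runner_up, lift = outcome
    print(f"{winner} beat {runner_up} by {lift:.0%}")  # B beat A by 40%
```

The sketch applies the volume minimums only and is not a significance test. If the owner cares more about cost per result, rank by that instead, lowest first.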
