# Change Playbook

The changes worth making, and the approval gate each one needs before it happens.

Every change in this file spends, stops, or redirects the owner's money. Recommending one is free. Making one requires a fresh yes.

---

## The approval block

Same shape every time, dollars first. The owner should be able to decide without scrolling.

```
Change:      <what, named exactly as it appears in the ad account>
Costs today: <$ per month at current settings>
After:       <$ per month after the change>
Net:         <$ change per month, plus the expected effect on results>
Reversible:  <Yes or No, and how>
Proceed?
```

Rules that make this work:

- **One change, one block, one yes.** Never bundle. An owner approving "the plan" has not approved five separate spends.
- **Absolute dollars always.** A percentage may appear beside the dollars, never instead of them.
- **Monthly, not daily.** Ad platforms speak in daily budgets; owners think in monthly bills. Convert, and show both when they differ meaningfully.
- **State the expected loss too.** Saving USD 1,400 by pausing a campaign also stops roughly 12 leads a month. An owner who only hears the saving will be angry in three weeks.
- **A yes expires.** If the conversation moves on and comes back, ask again.
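
The block shape and some of these rules can be enforced in code. This is a minimal sketch, assuming monthly dollar figures are already known. `Change`, `approval_block`, and "Campaign A" are hypothetical names, not part of any ad platform's API.

```python
from dataclasses import dataclass


@dataclass
class Change:
    """Hypothetical record for exactly one change."""
    what: str           # named exactly as it appears in the ad account
    monthly_today: int  # USD per month at current settings
    monthly_after: int  # USD per month after the change
    effect: str         # expected effect on results, including any loss
    reversible: str     # "Yes" or "No", and how


def approval_block(change: Change) -> str:
    """Render one change as one approval block, in absolute monthly dollars."""
    if not change.effect.strip():
        # A saving with no stated effect on results is not ready to show.
        raise ValueError("state the expected effect on results")
    net = change.monthly_after - change.monthly_today
    if net == 0:
        net_text = "No spend change."
    else:
        sign = "+" if net > 0 else "-"
        net_text = f"{sign}USD {abs(net):,} a month."
    return "\n".join([
        f"Change:      {change.what}",
        f"Costs today: USD {change.monthly_today:,} a month",
        f"After:       USD {change.monthly_after:,} a month",
        f"Net:         {net_text} {change.effect}",
        f"Reversible:  {change.reversible}",
        "Proceed?",
    ])


# "Campaign A" is a placeholder name.
pause = Change('Pause "Campaign A"', 1400, 0,
               "Stops roughly 12 leads a month.", "Yes, restart any time")
print(approval_block(pause))
```

The function takes a single `Change` rather than a list, so bundling means calling it again and asking again. It does not track whether a yes is still fresh; that stays a judgment call in the conversation.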

---

## Budget changes

**When to increase.** Cost per result is stable or improving, frequency is under 3, and the campaign has 30+ days of history. Increase by no more than 20-30% at a time. Larger jumps reset the platform's learning, and results get worse before they get better. Explain this up front, or the owner will ask why you are not doubling it.

**When to decrease.** Cost per result is 40%+ worse than the trailing average, or frequency is above 4 with falling CTR.

**When to leave it alone.** The campaign is under the minimum volumes in `diagnostics.md`. Most weeks, the right answer is no change.
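
The three cases can be read as one ordered decision. This is a minimal sketch: the function names are hypothetical, the 15% tolerance for "stable" is the "Working" cutoff in `diagnostics.md`, and `meets_min_volume` stands in for the thresholds in `diagnostics.md`.

```python
STABLE_TOLERANCE = 0.15  # "Working" cutoff: within 15% of the trailing average
MAX_STEP = 0.30          # top of the 20-30% range


def budget_advice(cost_per_result: float, trailing_cost: float,
                  frequency: float, ctr_falling: bool,
                  days_of_history: int, meets_min_volume: bool) -> str:
    """Hypothetical helper: return "increase", "decrease", or "hold"."""
    if not meets_min_volume:
        return "hold"  # too little data to act on
    much_worse = cost_per_result >= trailing_cost * 1.4
    fatigued = frequency > 4 and ctr_falling
    if much_worse or fatigued:
        return "decrease"
    stable = cost_per_result <= trailing_cost * (1 + STABLE_TOLERANCE)
    if stable and frequency < 3 and days_of_history >= 30:
        return "increase"
    return "hold"  # anything in between defaults to no change


def capped_daily(current: float, requested: float) -> float:
    """Hypothetical helper: limit an increase to one step of MAX_STEP."""
    return round(min(requested, current * (1 + MAX_STEP)), 2)


print(capped_daily(60, 120))  # 78.0
```

The volume check runs first so that a noisy week never triggers a change. An "increase" or "decrease" result is only a recommendation; it still goes through an approval block.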

```
Change:      Increase daily budget on "Spring Tune-Up" from USD 60 to USD 75
Costs today: USD 1,840 a month
After:       USD 2,300 a month
Net:         +USD 460 a month. At the current USD 54 per lead that's about 8 more
             leads a month, if efficiency holds. It usually slips a little.
Reversible:  Yes, immediately
Proceed?
```
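
The numbers in that block come from two steps of arithmetic. A minimal sketch, assuming monthly spend scales in proportion to the daily budget and cost per lead holds steady; `budget_impact` is a hypothetical name.

```python
import math


def budget_impact(monthly_today: float, old_daily: float, new_daily: float,
                  cost_per_lead: float) -> tuple:
    """Hypothetical helper: (monthly after, net USD, change in leads)."""
    # Assumption: spend scales linearly with the daily budget.
    monthly_after = monthly_today * new_daily / old_daily
    net = monthly_after - monthly_today
    # Round down: understates a gain and overstates a loss.
    lead_change = math.floor(net / cost_per_lead)
    return round(monthly_after), round(net), lead_change


print(budget_impact(1840, 60, 75, 54))  # (2300, 460, 8)
```

Scaling from the current monthly figure avoids picking a days-per-month constant. Rounding down keeps the promise on the cautious side, since efficiency usually slips.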

---

## Pausing and restarting

Pausing is the safest change and the one owners most want. It still needs a gate, because it stops lead flow.

Never pause the only campaign producing results, even if it looks expensive, without saying plainly that it is the only one working.

Restarting is not free either. A restarted campaign re-enters the learning period and performs worse for several days. Say so.
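
One way to make sure none of these warnings gets dropped is to generate them together. A minimal sketch, assuming each campaign's monthly spend and leads are known; `pause_notes` and the campaign names and figures are placeholders.

```python
def pause_notes(target: str, campaigns: dict) -> list:
    """Hypothetical helper. campaigns maps name -> (monthly USD, monthly leads)."""
    spend, leads = campaigns[target]
    notes = [f"Saves USD {spend:,} a month and stops roughly {leads} leads a month."]
    producing = [name for name, (_, n) in campaigns.items() if n > 0]
    if producing == [target]:
        # Say it plainly, however expensive the campaign looks.
        notes.append("This is the only campaign producing results.")
    notes.append("Restarting later re-enters the learning period.")
    return notes


# Placeholder account with one campaign producing leads.
account = {"Campaign A": (1400, 12), "Campaign B": (300, 0)}
for note in pause_notes("Campaign A", account):
    print(note)
```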

---

## Targeting changes

Higher risk than budget changes. The effect is harder to predict, and undoing the change does not restore the old results right away, because the audience data resets.

Worth doing:

- **Narrowing geography** to the area the owner actually serves. Money spent on people 90 minutes outside the service radius is pure waste, and it is the most common fixable leak in local accounts.
- **Excluding existing customers** from acquisition campaigns.
- **Widening an exhausted audience** when frequency is above 4. Reaching a broader audience beats showing new creative to a burnt-out one.

Not worth doing: stacking narrow interest filters. Small audiences cost more per result, and the platform's own targeting usually beats hand-built layers.

```
Change:      Narrow "Emergency Repair" geography from 50 miles to 25 miles
Costs today: USD 860 a month, 7 leads, USD 123 each
After:       Same USD 860 budget, spent on a tighter area
Net:         No spend change. Roughly 30% of impressions were outside the
             service area, so expect cost per lead to fall. Volume may dip
             for a week while it re-learns.
Reversible:  Yes, but the audience learning restarts
Proceed?
```
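
To gauge how far cost per lead could fall in that example, a best-case estimate helps. This is a minimal sketch under three assumptions that will not all hold: spend tracks impressions, every current lead came from inside the service area, and the freed-up spend converts at the same in-area rate. `best_case_after_narrowing` is a hypothetical name.

```python
def best_case_after_narrowing(monthly_spend: float, leads: int,
                              outside_share: float) -> tuple:
    """Hypothetical helper: best-case (cost per lead, leads per month)."""
    # Assumption: share of spend outside the area equals share of impressions.
    in_area_spend = monthly_spend * (1 - outside_share)
    # Assumption: all current leads came from the in-area spend.
    cost_per_lead = in_area_spend / leads
    # Assumption: the full budget now converts at that in-area rate.
    return round(cost_per_lead), round(monthly_spend / cost_per_lead)


print(best_case_after_narrowing(860, 7, 0.30))  # (86, 10)
```

Treat USD 86 as the best the change could do, not a forecast. A smaller audience tends to cost more per result, which is a reason to promise the direction in the block and not the number.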

---

## Publishing a new ad

**The highest-risk action in this skill.** It is public, it carries the owner's brand, and it begins spending money the moment it goes live.

Before the gate, show the owner the complete ad exactly as it will appear: headline, body, image or brief, destination link, call to action, audience, and budget.

```
Change:      Publish new ad "Tune-Up — Straight Answer v2" to Spring Tune-Up
Headline:    <exact text>
Body:        <exact text>
Image:       <the Canva asset, or the brief if Canva is not connected>
Goes to:     <exact destination URL>
Costs today: USD 0 (new ad)
After:       Shares the existing USD 1,840 monthly campaign budget
Net:         No new spend. Splits budget with the 2 ads already running.
Reversible:  Yes, pause any time
Proceed?
```

Three checks before publishing, every time:

1. **The destination link works** and goes where the ad promises. A broken link burns the whole budget on nothing.
2. **Every claim in the copy is true.** Prices, guarantees, response times, licenses. The owner is legally responsible for what the ad says.
3. **No claim the owner did not make.** Never invent a guarantee, a discount, or a credential to make the copy stronger.
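
Part of this checklist can be mechanized. A minimal sketch, assuming the claims have already been pulled out of the copy by hand and the owner has confirmed a set of them as true. The function names and sample claims are hypothetical.

```python
from urllib.request import urlopen


def link_loads(url: str, timeout: float = 10) -> bool:
    """Hypothetical helper: True if an http(s) URL returns a 2xx response."""
    if not url.startswith(("http://", "https://")):
        return False
    try:
        with urlopen(url, timeout=timeout) as response:
            return 200 <= response.status < 300
    except (OSError, ValueError):
        # HTTP errors, DNS failures, and timeouts all count as broken.
        return False


def publish_blockers(link_works: bool, claims: list, confirmed: set) -> list:
    """Hypothetical helper: reasons not to show the gate yet."""
    blockers = [] if link_works else ["Destination link is broken."]
    blockers += [f"Owner has not confirmed: {c}" for c in claims if c not in confirmed]
    return blockers


# Placeholder claims; pass link_loads(url) as the first argument in real use.
print(publish_blockers(True, ["licensed", "same-day service"], {"licensed"}))
```

A page that loads can still be the wrong page, so open the link and compare it with what the ad promises. An empty list means the ad is ready for the approval block, not that it is approved.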

---

## In CSV mode

Same blocks, same dollars, same one-at-a-time discipline. The only difference is the ending: a click path replaces "Proceed?", and the owner makes the change in the ad account.

```
To make this change:
  1. Ads Manager, Campaigns tab
  2. Click "Spring Tune-Up"
  3. Edit, then Budget
  4. Change Daily Budget from USD 60.00 to USD 75.00
  5. Publish
```

Then offer to check back in two weeks and read the next export.
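
Swapping the ending can be sketched as a small text step. This assumes the block ends in "Proceed?" and reuses the menu labels from the example above, which may differ by platform; both function names are hypothetical.

```python
def budget_click_path(campaign: str, old_daily: float, new_daily: float) -> str:
    """Hypothetical helper: numbered steps for one daily budget change."""
    steps = [
        "Ads Manager, Campaigns tab",  # Assumption: labels match the owner's account
        f'Click "{campaign}"',
        "Edit, then Budget",
        f"Change Daily Budget from USD {old_daily:.2f} to USD {new_daily:.2f}",
        "Publish",
    ]
    numbered = [f"  {i}. {step}" for i, step in enumerate(steps, start=1)]
    return "\n".join(["To make this change:"] + numbered)


def to_csv_mode(block: str, click_path: str) -> str:
    """Hypothetical helper: replace the final "Proceed?" line, keep the rest."""
    lines = block.splitlines()
    if not lines or lines[-1] != "Proceed?":
        raise ValueError("expected an approval block ending in 'Proceed?'")
    return "\n".join(lines[:-1] + [click_path])


print(budget_click_path("Spring Tune-Up", 60, 75))
```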
