# Data Sources

Where the numbers come from, how to get them without a connector, and how to reconcile what the ad platform reports with what the CRM shows.

---

## Connectors

| Source | Status | What to pull |
|---|---|---|
| Canva | Available | Creative asset generation from a written brief |
| TikTok Ads | Native connector (TikTok MCP) | Spend, impressions, clicks, results, and cost per result, at campaign, ad group, and ad level |
| Google Ads | No native connector. Reached through a Zapier connection built with `build-connector`; offer it once when the owner runs ads there | Whatever the connected Zapier actions expose. CSV export still works when no connection exists |
| HubSpot | Optional but high value | Leads by source and deals closed by source, used as the truth check on platform claims |
| QuickBooks, Shopify, Square | Optional | Revenue actually collected in the period |

**Check before assuming.** If a TikTok call or a Zapier action fails, do not retry in a loop and do not stall. Say the path is not available, switch to the export path, and keep going. If a platform has no native connector, never call it directly; its data comes through a built Zapier connection or a CSV export.
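
A minimal sketch of that rule, assuming the connected path (a TikTok call or a Zapier action) can be wrapped in a zero-argument callable. The function `pull_once`, the `fetch` parameter, and the message wording are hypothetical, not part of any connector's API.

```python
from typing import Callable, Optional


# Hypothetical helper: `fetch` stands in for a TikTok call or a Zapier action.
def pull_once(
    platform: str, fetch: Optional[Callable[[], list]]
) -> tuple[Optional[list], str]:
    """Try the connected path one time; otherwise ask for the CSV export."""
    if fetch is None:
        # No connection was built, so there is nothing to call.
        return None, f"No {platform} connection exists. Please send a CSV export."
    try:
        return fetch(), f"Pulled {platform} data through the connection."
    except Exception:
        # Broad on purpose: any failure leads to the same next step, with no retry.
        return None, f"The {platform} connection is not available. Please send a CSV export."
```

Returning `None` instead of an empty list keeps "the path failed" distinct from "the account had no activity".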

---

## The CSV export path

This is the common path. Treat it as the default, not the fallback.

### What to ask for, in the owner's words

- **Google Ads:** "In Google Ads, go to Campaigns, set the date range to last 30 days, click the download icon, choose CSV."
- **TikTok:** "Ads Manager, Campaign tab, Export, last 30 days."

Ask for 90 days too when the question is about trend rather than this month. Say why: "30 days tells us where we are, 90 tells us which way it's moving."

### Reading the file

Header names differ by platform and by export settings. Map, do not assume.

| What you need | Common column names |
|---|---|
| Spend | `Amount spent (USD)`, `Cost`, `Total spent` |
| Impressions | `Impressions`, `Impr.` |
| Clicks | `Clicks (all)`, `Link clicks`, `Clicks` |
| Results | `Results`, `Conversions`, `Leads`, `Purchases` |
| Cost per result | `Cost per result`, `Cost / conv.`, or compute it as spend divided by results |
| Reach and frequency | `Reach`, `Frequency` |
| Date range | Usually in a header row above the table, not a column |
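
The mapping table can be sketched as a lookup. The column names come from the table; the field keys, the function names, and the rule that the header is the first row with at least two known names are assumptions. The sketch also assumes a comma-separated file that has already been decoded to text.

```python
import csv
import io

# Column names are from the table; the field keys are hypothetical.
ALIASES = {
    "spend": ["Amount spent (USD)", "Cost", "Total spent"],
    "impressions": ["Impressions", "Impr."],
    "clicks": ["Clicks (all)", "Link clicks", "Clicks"],
    "results": ["Results", "Conversions", "Leads", "Purchases"],
    "cost_per_result": ["Cost per result", "Cost / conv."],
    "reach": ["Reach"],
    "frequency": ["Frequency"],
}
LOOKUP = {name.lower(): field for field, names in ALIASES.items() for name in names}


def find_header(rows: list[list[str]]) -> int:
    """Assumption: the header is the first row with two or more known names."""
    for index, row in enumerate(rows):
        if sum(cell.strip().lower() in LOOKUP for cell in row) >= 2:
            return index
    raise ValueError("no recognizable header row")


def read_export(text: str):
    """Return (lines above the table, field -> matching columns, data rows)."""
    rows = [row for row in csv.reader(io.StringIO(text)) if row]
    start = find_header(rows)
    header = [cell.strip() for cell in rows[start]]
    columns: dict[str, list[str]] = {}
    for name in header:
        field = LOOKUP.get(name.lower())
        if field:
            columns.setdefault(field, []).append(name)
    # The date range usually sits in these lines, so keep them.
    preamble = [", ".join(row) for row in rows[:start]]
    records = [dict(zip(header, row)) for row in rows[start + 1:]]
    return preamble, columns, records
```

Each field maps to a list, so an export carrying both `Clicks (all)` and `Link clicks` surfaces as a choice to make rather than a silent pick. If the export ends in summary rows, they land in `records` and need to be dropped before summing.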

**Two traps in real exports.** First, `Results` can mean different things per campaign: one row's result is a lead form, another's is a page view. Check the `Result type` column if it exists; if it does not, say the results are not comparable across campaigns rather than summing them. Second, numbers with currency symbols and thousands separators arrive as text. Strip those characters before doing arithmetic.
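
One way to guard against both traps, assuming US number formatting (comma for thousands, period for decimals) and non-negative values. The names `to_number` and `results_by_type` are hypothetical; `Results` and `Result type` are the export columns named here.

```python
import re
from collections import defaultdict
from decimal import Decimal
from typing import Optional


def to_number(text: str) -> Optional[Decimal]:
    """Pull the number out of a cell such as '$1,840.50'; None if it has no digits."""
    # Assumption: commas are thousands separators, not decimal marks.
    match = re.search(r"\d+(?:\.\d+)?", text.replace(",", ""))
    return Decimal(match.group()) if match else None


def results_by_type(rows: list[dict[str, str]]) -> Optional[dict[str, Decimal]]:
    """Sum results within each result type, never across types."""
    if not rows or "Result type" not in rows[0]:
        return None  # Not comparable: say so instead of producing a total.
    totals: defaultdict[str, Decimal] = defaultdict(Decimal)
    for row in rows:
        value = to_number(row["Results"])
        if value is not None:
            totals[row["Result type"]] += value
    return dict(totals)
```

An empty cell comes back as `None`, not zero, so missing data is not mistaken for a campaign that produced nothing.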

If a column you need is absent, name it: "This export has spend and clicks but no conversion column, so I can tell you what traffic cost and nothing about what it produced." Then offer the export setting that would include it.
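
A small sketch of working out what an export can and cannot answer before speaking to the owner. The metric list, the field names, and `coverage` are assumptions for illustration.

```python
# Hypothetical: each metric and the fields needed to compute it.
NEEDS = {
    "cost per click": {"spend", "clicks"},
    "cost per result": {"spend", "results"},
}


def coverage(present: set[str]) -> tuple[list[str], dict[str, list[str]]]:
    """Split metrics into computable ones and ones blocked by missing fields."""
    computable = [metric for metric, needed in NEEDS.items() if needed <= present]
    blocked = {
        metric: sorted(needed - present)
        for metric, needed in NEEDS.items()
        if not needed <= present
    }
    return computable, blocked


# The case quoted here: spend and clicks, but no conversion column.
print(coverage({"spend", "clicks"}))
# (['cost per click'], {'cost per result': ['results']})
```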

---

## Reconciling platform numbers against the CRM

The two will never match. The gap is information, not an error.

**Why platforms report more:**

- They count view-through conversions: someone saw the ad, did not click, and bought later
- They attribute across devices, which the CRM cannot see
- Their attribution windows keep crediting the ad after the touch, often 7 days after a click and 1 day after a view
- Each platform claims the same conversion when a customer touched several ads

**Why the CRM reports fewer:**

- The source field is blank on records created by hand
- Phone calls and walk-ins carry no digital source at all
- Some form fills never become a CRM record

### The method

1. Pull platform-reported results per campaign
2. Pull CRM leads and closed deals with that source, over the same dates
3. Show both, side by side, labeled by who reported them
4. Give the owner one number to steer by, cost per closed job from the CRM, and label the platform figure as the optimistic bound
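
The four steps can be sketched for a single campaign as follows. `CrmRecord`, its fields, and `reconcile` are hypothetical and do not mirror HubSpot's schema. The sketch assumes the CRM source field holds the campaign name and that a record belongs to the period in which it was created.

```python
from dataclasses import dataclass
from datetime import date
from typing import Optional


@dataclass(frozen=True)
class CrmRecord:  # Hypothetical shape, not a real CRM object.
    source: str
    created: date
    closed: bool


def cost_per(spend: float, count: int) -> Optional[float]:
    """Spend divided by count; None when there is nothing to divide by."""
    return spend / count if count else None


def reconcile(
    campaign: str,
    spend: float,
    platform_results: int,
    crm: list[CrmRecord],
    start: date,
    end: date,
) -> dict:
    # Assumption: match on source name and on creation date, inclusive.
    leads = [r for r in crm if r.source == campaign and start <= r.created <= end]
    jobs = sum(r.closed for r in leads)
    # The two views stay under separate labels; nothing is averaged.
    return {
        "platform": {
            "results": platform_results,
            "optimistic_cost": cost_per(spend, platform_results),
        },
        "crm": {
            "leads": len(leads),
            "jobs": jobs,
            "cost_per_job": cost_per(spend, jobs),
        },
    }
```

When no tagged lead has closed yet, `cost_per_job` is `None`, which should be reported as "no closed jobs yet" rather than as a cost of zero.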

### Report it like this

```
Paid social — Spring Tune-Up
  Spend                      USD 1,840
  Platform says              34 conversions, USD 54 each
  CRM says                   19 leads tagged to it, 6 became jobs
  Cost per real job          USD 307
  The gap                    The platform counts people who saw the ad and called
                             later. The CRM only counts what got tagged.
                             Real number is probably between the two,
                             closer to the CRM.
```
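
The arithmetic behind the sample, using only its own figures. The middle line, cost per tagged lead, is not in the report; it is included on the assumption that a platform conversion here means a lead, which would make it the like-for-like counterpart of the USD 54.

$$
\begin{aligned}
\text{cost per platform conversion} &= \frac{1840}{34} \approx 54.12 \\
\text{cost per tagged lead} &= \frac{1840}{19} \approx 96.84 \\
\text{cost per closed job} &= \frac{1840}{6} \approx 306.67
\end{aligned}
$$

The spend is the same in every line; only the denominator changes.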

Never publish one blended figure. Owners forward these numbers to partners and lenders.

---

## When there is no tracking at all

Plenty of small accounts run ads with no pixel and no conversion event. Clicks are the only signal.

Say it plainly: "There's no conversion tracking on this account, so nobody — not me, not the platform — can tell you what these ads produced. We can compare cost per click across campaigns, which tells you which creative got attention, and that is all it tells you."

Then make setting up conversion tracking the first recommendation, ahead of any budget change. Tracking comes before optimization; otherwise every later recommendation rests on nothing.
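
Until tracking exists, the cost-per-click comparison is the one calculation available. A minimal sketch, assuming spend and clicks are already parsed into numbers; `rank_by_cpc` and the input shape are hypothetical.

```python
# Hypothetical input shape: campaign name -> (spend, clicks).
def rank_by_cpc(
    campaigns: dict[str, tuple[float, int]]
) -> tuple[list[tuple[str, float]], list[str]]:
    """Rank campaigns by cost per click, cheapest first; list no-click ones apart."""
    ranked = sorted(
        ((name, spend / clicks) for name, (spend, clicks) in campaigns.items() if clicks),
        key=lambda pair: pair[1],
    )
    # With zero clicks there is no cost per click to compare.
    no_clicks = [name for name, (_, clicks) in campaigns.items() if not clicks]
    return ranked, no_clicks
```

The ranking measures attention only. The cheapest click is not evidence of the best campaign.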
