# Diagnostics

How to read an ad account without fooling yourself. Cutoffs, minimum volumes, and what each signal actually means.

---

## Minimum data before you draw a conclusion

Small accounts produce noisy numbers. Most bad ad advice is a two-week swing read as a trend.

| Decision | Minimum before you call it |
|---|---|
| Pause a campaign | 30 days, or 50 results, whichever comes first |
| Declare a creative a winner | 1,000 impressions and 15 results per variant |
| Call a cost-per-result trend real | 3 consecutive weeks in the same direction |
| Judge a brand-new campaign | 7 days, because platforms need a learning period |
| Shift budget between campaigns | 30 days of both running |

Below these, say so: "Two weeks and 9 leads is not enough to call this. Here's what it looks like so far, and what I'd want before changing anything."
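
The minimums table can be sketched as a gate to run before any recommendation. The thresholds come from the table; the function name, decision keys, and parameter names are hypothetical.

```python
def enough_data(decision: str, *, days: int = 0, results: int = 0,
                impressions: int = 0, weeks_same_direction: int = 0) -> bool:
    """Return True when the minimum for this decision is met."""
    # Hypothetical keys, one per table row.
    rules = {
        "pause": days >= 30 or results >= 50,  # whichever comes first
        # Call once per variant; every variant has to pass.
        "creative_winner": impressions >= 1000 and results >= 15,
        "trend": weeks_same_direction >= 3,
        "judge_new": days >= 7,
        # Here, days counts the days both campaigns ran together.
        "shift_budget": days >= 30,
    }
    return rules[decision]


print(enough_data("pause", days=14, results=9))  # False: too early to call
```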

Seasonality matters more than owners expect. An HVAC account in a July heat wave is not the same account in October. Compare to the same weeks last year when the data exists, and say when it does not.
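
A minimal sketch of that comparison, assuming weekly cost per result is keyed by week number. The function name and the figures are placeholders. A week with no match last year comes back as `None` instead of a guess.

```python
from typing import Optional


def year_over_year(this_year: dict[int, float],
                   last_year: dict[int, float]) -> dict[int, Optional[float]]:
    """Fractional change per week number; None when last year has no data."""
    changes: dict[int, Optional[float]] = {}
    for week, cost in this_year.items():
        prior = last_year.get(week)
        # A missing or zero prior value gives nothing to compare against.
        changes[week] = round(cost / prior - 1, 2) if prior else None
    return changes


# Placeholder figures: USD per result, keyed by week number.
print(year_over_year({27: 60.0, 28: 66.0}, {27: 50.0}))  # {27: 0.2, 28: None}
```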

---

## The metrics, and what they actually tell you

| Metric | What it answers | Where it misleads |
|---|---|---|
| Spend | What it cost | Tells you nothing on its own |
| Impressions | How many times it showed | Rewards cheap, worthless audiences |
| Frequency | Times the average person saw it | More is not better: above 3-4 in a month means the audience is exhausted |
| CTR | Whether the creative earns attention | A great CTR to a bad landing page still produces nothing |
| Cost per click | Cost of attention | Says nothing about quality |
| Cost per result | The working number | Only meaningful if the result is defined the same way across campaigns |
| Cost per closed job | The number that matters | Needs CRM data; often unavailable |
| Return on spend | Revenue divided by spend | Only for commerce with reliable purchase tracking |

Lead with cost per result when tracking exists. Lead with cost per closed job when the CRM can supply it. Never lead with impressions.
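
The ratios in the table and the rule for which one leads can be sketched as follows. It assumes the export includes `reach` (unique people who saw the ad), that untracked values arrive as `None`, and that cost per closed job wins when both are available. All names and figures are hypothetical.

```python
from typing import Optional


def ratio(num: Optional[float], den: Optional[float]) -> Optional[float]:
    """Divide, or return None when a value is untracked or the divisor is zero."""
    if num is None or not den:
        return None
    return num / den


def metrics(spend, impressions, reach, clicks,
            results=None, closed_jobs=None, revenue=None) -> dict:
    return {
        "frequency": ratio(impressions, reach),  # reach is an assumed input
        "ctr": ratio(clicks, impressions),
        "cost_per_click": ratio(spend, clicks),
        "cost_per_result": ratio(spend, results),
        "cost_per_closed_job": ratio(spend, closed_jobs),
        "return_on_spend": ratio(revenue, spend),
    }


def lead_metric(m: dict) -> Optional[str]:
    """Name the metric to lead with; None when neither can be computed."""
    # Assumed order: closed jobs outrank raw results.
    for name in ("cost_per_closed_job", "cost_per_result"):
        if m[name] is not None:
            return name
    return None


# Placeholder figures, with no CRM data.
m = metrics(spend=1000, impressions=20000, reach=8000, clicks=400, results=20)
print(lead_metric(m), m["cost_per_result"])  # cost_per_result 50.0
```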

---

## Status cutoffs

Cutoffs are relative to the account's own trailing 90-day average, not to an industry benchmark. Benchmarks from the internet do not know this owner's market.

| Status | Rule |
|---|---|
| Working | Cost per result no more than 15% worse than the trailing average, and volume steady or rising |
| Watch | Cost per result 15-40% worse, or frequency above 3, or volume falling two weeks running |
| Problem | Cost per result more than 40% worse, or spending with zero results for 14+ days |
| No verdict | No conversion tracking, or short of the minimums in the first table |

**No verdict is a real status.** Use it. It is far better than a confident judgment on nothing.
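
One way to apply the cutoffs, using the figures from the worked read at the end of this file. The table does not say which rule wins when several match, so the order here is an assumption: missing tracking first, then the 14-day zero-results rule, then volume, then worst status first. A single down week is treated as steady volume, also by assumption. The function and parameter names are hypothetical.

```python
def status(spend: float, results: int, baseline: float, *,
           tracked: bool = True, enough_volume: bool = True,
           frequency: float = 0.0, weeks_volume_falling: int = 0,
           zero_result_days: int = 0) -> str:
    """baseline is the trailing 90-day average cost per result."""
    # Assumed precedence: checks run top to bottom, first match wins.
    if not tracked:
        return "No verdict"
    if spend > 0 and zero_result_days >= 14:
        return "Problem"
    if not enough_volume or results == 0:
        return "No verdict"

    worse = (spend / results) / baseline - 1  # 0.31 means 31% worse
    if worse > 0.40:
        return "Problem"
    if worse > 0.15 or frequency > 3 or weeks_volume_falling >= 2:
        return "Watch"
    return "Working"


print(status(3100, 41, 58))                 # Watch
print(status(1840, 34, 58, frequency=2.1))  # Working
print(status(860, 7, 58, frequency=4.6))    # Problem
print(status(400, 0, 58, tracked=False))    # No verdict
```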

---

## The signals that carry real meaning

**Rising spend with rising cost per result.** The audience is running out. More budget buys worse results, not more of the same. This is the most common misread in the whole discipline.
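
The average understates the damage. A rough way to see it is marginal cost per result: the extra spend divided by the extra results it bought. The function name and figures in this sketch are placeholders, and it assumes two periods of equal length.

```python
def marginal_cost(spend_before: float, results_before: int,
                  spend_after: float, results_after: int) -> float:
    """Cost of each additional result after a budget increase."""
    extra_results = results_after - results_before
    if extra_results <= 0:
        return float("inf")  # the extra money bought nothing
    return (spend_after - spend_before) / extra_results


# Placeholder figures: the average moves from USD 50.00 to USD 62.50.
print(marginal_cost(1000, 20, 1500, 24))  # 125.0
```

The average rose by a quarter, but each added result cost two and a half times the old price.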

**Frequency climbing while CTR falls.** Creative fatigue. The same people are seeing the same ad repeatedly and have stopped noticing. The fix is new creative, not more money.
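
A minimal check for this pattern on weekly figures. Borrowing the three-week rule from the cost-per-result trend is an assumption, as are the function name and the sample numbers.

```python
def looks_fatigued(frequency: list[float], ctr: list[float],
                   weeks: int = 3) -> bool:
    """True when frequency rose and CTR fell in each of the last `weeks` weeks."""
    points = weeks + 1  # three week-over-week moves need four data points
    if min(len(frequency), len(ctr)) < points:
        return False  # not enough history to call it
    f, c = frequency[-points:], ctr[-points:]
    rising = all(new > old for old, new in zip(f, f[1:]))
    falling = all(new < old for old, new in zip(c, c[1:]))
    return rising and falling


# Placeholder weekly figures, oldest first.
print(looks_fatigued([2.1, 2.8, 3.5, 4.2], [0.021, 0.018, 0.015, 0.011]))  # True
```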

**Strong CTR with weak conversion.** The ad is doing its job; the landing page or the offer is not. Do not touch the ad.
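
A small illustration of why the ad is not the lever. It assumes conversion rate means results divided by clicks; the function name and figures are hypothetical. The same ad sends the same clicks to two different pages.

```python
def funnel(spend: float, impressions: int, clicks: int,
           results: int) -> tuple[float, float, float]:
    """Return (CTR, conversion rate, cost per result)."""
    # Assumed definition: conversion rate = results / clicks.
    return clicks / impressions, results / clicks, spend / results


# Placeholder figures: identical spend, impressions, and clicks.
print(funnel(800, 20000, 400, 40))  # (0.02, 0.1, 20.0)
print(funnel(800, 20000, 400, 8))   # (0.02, 0.02, 100.0)
```

CTR is identical in both rows. The fivefold gap in cost per result opens entirely after the click.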

**One campaign carrying the account.** Check what share of results comes from the top campaign. Above 70%, the account is fragile: one policy flag or one burned-out audience takes the whole thing down.
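
A quick sketch of that check, run on the lead counts from the worked read at the end of this file. The function name is hypothetical.

```python
def top_share(results_by_campaign: dict[str, int]) -> tuple[str, float]:
    """Return the top campaign and its share of all results."""
    total = sum(results_by_campaign.values())
    if total == 0:
        raise ValueError("no results to compare")
    top = max(results_by_campaign, key=results_by_campaign.get)
    return top, results_by_campaign[top] / total


name, share = top_share(
    {"Spring Tune-Up": 34, "Emergency Repair": 7, "Brand Awareness": 0}
)
print(f"{name}: {share:.0%}, fragile={share > 0.70}")
# Spring Tune-Up: 83%, fragile=True
```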

**Results steady, cost per result rising slowly.** Usually auction pressure (competitors bidding more), not a broken campaign. The channel is getting more expensive, which is a pricing conversation, not an optimization one.
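
One way to test that reading: cost per result equals cost per impression divided by CTR and by conversion rate (results per click), so comparing two periods shows which factor moved. Treating a rise in cost per impression alone as auction pressure is an assumption, not proof. The names and figures are placeholders.

```python
def factors(spend: float, impressions: int, clicks: int, results: int) -> dict:
    # spend / results == cost_per_impression / (ctr * conversion)
    return {
        "cost_per_impression": spend / impressions,
        "ctr": clicks / impressions,
        "conversion": results / clicks,
    }


def what_moved(before: dict, after: dict) -> dict:
    """Ratio of after to before for each factor; 1.0 means unchanged."""
    return {key: round(after[key] / before[key], 2) for key in before}


# Placeholder figures: same delivery and results, 20% more spend.
moved = what_moved(factors(1000, 50000, 1000, 20),
                   factors(1200, 50000, 1000, 20))
print(moved)  # {'cost_per_impression': 1.2, 'ctr': 1.0, 'conversion': 1.0}
```

Flat CTR and flat conversion point away from the creative and the landing page, and toward the price of showing the ad.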

**Everything looks fine but the phone is quiet.** Trust the phone. Check whether the lead form is broken, whether leads are going to a mailbox nobody reads, and whether the tracking is double-counting.
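
A rough check for double-counting, assuming the lead export has one contact value per reported lead. The function name and addresses are placeholders. A repeat is a reason to look closer, since a person can also submit a form twice.

```python
from collections import Counter


def repeated_leads(contacts: list[str]) -> dict[str, int]:
    """Contacts that appear more than once, ignoring case and outer spaces."""
    counts = Counter(contact.strip().lower() for contact in contacts)
    return {contact: n for contact, n in counts.items() if n > 1}


# Placeholder export: three reported leads, two distinct contacts.
reported = ["a@example.com", "A@example.com ", "b@example.com"]
print(repeated_leads(reported))  # {'a@example.com': 2}
```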

---

## Worked read

Okonkwo Mechanical, 30 days, paid social:

```
Account            USD 3,100 spent, 41 leads, USD 76 each
                   Trailing 90-day average: USD 58 each. 31% worse. Watch.

Spring Tune-Up     USD 1,840, 34 leads, USD 54 each. Frequency 2.1. Working.
Emergency Repair   USD   860,  7 leads, USD 123 each. Frequency 4.6. Problem.
                   Frequency says this audience is used up, not that the
                   offer is wrong.
Brand Awareness    USD   400,  0 leads. No conversion event on this campaign.
                   No verdict: it was never set up to be measured.
```

The story in one sentence: the account looks 31% worse than usual, and almost all of that is one saturated campaign plus USD 400 a month going somewhere nobody is measuring.
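
One way to check that story is to price each campaign's leads at the USD 58 trailing average and see who spent above it. The figures are the ones in the read; this "excess spend" breakdown and the variable names are an illustration, not a standard platform metric.

```python
BASELINE = 58  # trailing 90-day average, USD per lead

# Campaign name: (spend in USD, leads)
campaigns = {
    "Spring Tune-Up": (1840, 34),
    "Emergency Repair": (860, 7),
    "Brand Awareness": (400, 0),
}

# Illustrative measure: spend beyond what these leads cost at the baseline.
excess = {name: spend - leads * BASELINE
          for name, (spend, leads) in campaigns.items()}

print(excess)
# {'Spring Tune-Up': -132, 'Emergency Repair': 454, 'Brand Awareness': 400}
print(sum(excess.values()))  # 722
```

The two flagged campaigns run USD 854 over the baseline, and Spring Tune-Up gives USD 132 of that back.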
