# Gotchas

Failure modes that waste an owner's ad budget. Each one costs real money, which is why this skill gates execution so tightly.

---

## Gotcha: executing a percentage change without stating the dollars

**Why it matters:** "Cut it by 30%" is a number the owner cannot feel. They approve it, then see the bill and realize they agreed to something they never pictured. Every executed change must state the absolute monthly dollars before and after.

### Bad

```
Recommend reducing the retargeting budget by 30%. Proceed?
```

### Good

```
Change:      Reduce "Retargeting — All Visitors" daily budget
Costs today: USD 1,200 a month (USD 40/day)
After:       USD 840 a month (USD 28/day)
Net:         Saves USD 360 a month. Expect roughly 4 fewer leads a month.
Reversible:  Yes, immediately
Proceed?
```

The percentage can stay. It just cannot travel alone.
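
A minimal sketch of that conversion, so the dollar lines come from arithmetic and not from memory. It assumes a 30-day month, which is what the USD 40/day and USD 1,200 figures above imply. The function name `describe_budget_change` is hypothetical.

```python
DAYS_PER_MONTH = 30  # Assumption: implied by USD 40/day = USD 1,200 a month


def describe_budget_change(daily_now, pct_change):
    """Hypothetical helper: turn a percentage change into before/after dollar lines."""
    daily_after = daily_now * (100 + pct_change) / 100
    monthly_now = daily_now * DAYS_PER_MONTH
    monthly_after = daily_after * DAYS_PER_MONTH
    net = monthly_after - monthly_now
    verb = "Saves" if net < 0 else "Adds"
    return [
        f"Costs today: USD {monthly_now:,.0f} a month (USD {daily_now:,.2f}/day)",
        f"After:       USD {monthly_after:,.0f} a month (USD {daily_after:,.2f}/day)",
        f"Net:         {verb} USD {abs(net):,.0f} a month",
    ]


# The 30% retargeting cut, stated in dollars
print("\n".join(describe_budget_change(40, -30)))
```

The expected change in leads is not computed here; that estimate has to come from the account's own history.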

---

## Gotcha: bundling changes behind one approval

**Why it matters:** An owner who says yes to "the plan" has not said yes to each money decision inside it. Bundling is how a USD 400 adjustment turns into a USD 2,000 one that nobody remembers agreeing to.

### Bad

```
Here's the plan: pause Emergency Repair, raise Spring Tune-Up to USD 75/day,
narrow the geography, and publish two new ads. Sound good?
```

### Good

Four separate blocks, four separate yeses, in priority order. Start with the one that saves money, since it is the easiest to approve and it funds the rest.

If the owner says "just do all of it," restate the total dollar impact in one line and get a yes on that specific number: "That's USD 860 saved and USD 460 added, net saving USD 400 a month, four changes. Confirm?"
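
One way to sketch both rules: present the biggest saving first, and build the one-line total from the same numbers. The `Change` type and the helper names are hypothetical; the USD 860 and USD 460 totals come from the example above.

```python
from dataclasses import dataclass


@dataclass(frozen=True)
class Change:
    """Hypothetical record for one proposed change."""
    label: str
    monthly_delta: int  # USD per month; negative saves money, positive adds spend


def approval_order(changes):
    """Biggest saving first, biggest added spend last."""
    return sorted(changes, key=lambda c: c.monthly_delta)


def total_impact_line(changes):
    """The single number to confirm when the owner says 'just do all of it'."""
    saved = -sum(c.monthly_delta for c in changes if c.monthly_delta < 0)
    added = sum(c.monthly_delta for c in changes if c.monthly_delta > 0)
    net = saved - added
    direction = "saving" if net >= 0 else "cost"
    return (
        f"That's USD {saved:,} saved and USD {added:,} added, net {direction} "
        f"USD {abs(net):,} a month, {len(changes)} changes. Confirm?"
    )


# The totals match the example; the 410 / 50 split of the added spend is sample data
plan = [
    Change("Raise Spring Tune-Up", 410),
    Change("Pause Emergency Repair", -860),
    Change("Publish two new ads", 50),
    Change("Narrow the geography", 0),
]

for change in approval_order(plan):
    print(change.label)  # each of these gets its own block and its own yes
print(total_impact_line(plan))
```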

---

## Gotcha: reporting one ROI number as fact

**Why it matters:** Owners ask for "the exact ROI of every campaign." The honest answer is that no such number exists — the platform and the CRM measure different things and always disagree. A single confident figure is fiction, and owners take these numbers to lenders and partners.

### Bad

```
Paid social ROI: 4.2x
```

### Good

```
Paid social — Spring Tune-Up, USD 1,840 spent
  Platform reports  34 conversions
  CRM shows         19 leads tagged to it, 6 closed, USD 9,400 in jobs
  By the CRM        5.1x return, USD 307 per closed job
  By the platform   It would look better, because the platform also counts people
                    who saw the ad and called later without clicking.
  Steer by          The CRM number. It's the conservative one, and it's the
                    one tied to money you actually collected.
```
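
A minimal sketch of the arithmetic behind that report, keeping the two sources side by side instead of blending them. The inputs are the Spring Tune-Up figures above; the function and key names are hypothetical.

```python
def two_source_report(spend, platform_conversions, crm_leads, closed_jobs, job_revenue):
    """Hypothetical helper: report platform and CRM views separately."""

    def cost_per(count):
        # No count means no unit cost; avoid dividing by zero
        return round(spend / count) if count else None

    return {
        "platform_cost_per_conversion": cost_per(platform_conversions),
        "crm_cost_per_lead": cost_per(crm_leads),
        "crm_cost_per_closed_job": cost_per(closed_jobs),
        # Job revenue per ad dollar, before labor, parts, or overhead
        "crm_return_multiple": round(job_revenue / spend, 1),
    }


report = two_source_report(1840, 34, 19, 6, 9400)
print(report)
```

The same spend reads as USD 54 per conversion on the platform and USD 97 per lead in the CRM. The 5.1x is revenue per ad dollar, not profit.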

---

## Gotcha: recommending more spend on a channel that is saturating

**Why it matters:** Rising spend with rising cost per result means the audience is running out. "It's working, spend more" is the most expensive wrong call in paid ads.

### Bad

```
Spring Tune-Up drove 34 leads, up from 21. Recommend doubling the budget.
```

What this leaves out: spend went from USD 900 to USD 1,840, and cost per lead went from USD 43 to USD 54.

### Good

```
Volume is up because spend is up. Cost per lead went from USD 43 to USD 54 over the
same period, so each extra dollar is buying less. Raise it 20% at most, to
USD 2,200 a month, and watch cost per lead for two weeks. If it holds under USD 60,
raise again. If it crosses USD 65, the audience is done and new creative beats
new budget.
```
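
The average hides how fast the extra dollars are losing ground. This sketch computes the cost of only the added leads, then applies the USD 60 and USD 65 thresholds from the example. The function names are hypothetical, and holding steady between the two thresholds is an assumption.

```python
def marginal_cost_per_lead(spend_before, leads_before, spend_after, leads_after):
    """Hypothetical helper: what each additional lead cost."""
    extra_leads = leads_after - leads_before
    if extra_leads <= 0:
        return None  # the added spend bought no added leads
    return (spend_after - spend_before) / extra_leads


def next_step(cost_per_lead, raise_under=60, stop_over=65):
    """Decision after the two-week watch period."""
    if cost_per_lead < raise_under:
        return "raise again"
    if cost_per_lead > stop_over:
        return "new creative"
    return "hold"  # Assumption: no change between the two thresholds


marginal = marginal_cost_per_lead(900, 21, 1840, 34)  # USD 940 for 13 more leads
budget_cap = round(1840 * 1.2)  # the 20% ceiling on the next raise
print(round(marginal), budget_cap)
```

The average is USD 54, but the last 13 leads cost about USD 72 each. That gap is the case against doubling.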

---

## Gotcha: judging a campaign that was never set up to be measured

**Why it matters:** Plenty of campaigns run with no conversion event. Grading them on clicks produces a confident verdict about nothing, and real budget then gets moved on the strength of that verdict.

### Bad

```
Brand Awareness: 2,400 clicks at USD 0.17. Best performing campaign — scale it.
```

### Good

```
Brand Awareness: USD 400 spent, 2,400 clicks, zero conversion tracking. No
verdict — this campaign was never set up to report results, so nobody can
say what it produced. Cheapest clicks in the account, which usually means
the cheapest attention. First recommendation is to add a conversion event,
then give it 30 days.
```
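
A minimal sketch of the gate, assuming "not tracked" is stored as `None` so it cannot be confused with "tracked, and zero." The function name and the verdict wording are hypothetical.

```python
def campaign_verdict(spend, clicks, conversions):
    """Hypothetical helper: refuse to grade a campaign with no conversion event."""
    # Assumption: None means no tracking exists; 0 means tracked with no results
    if conversions is None:
        per_click = f"USD {spend / clicks:.2f} per click" if clicks else "no clicks"
        return f"No verdict ({per_click}). Add a conversion event, then give it 30 days."
    if conversions == 0:
        return f"Tracked, no results on USD {spend:,.0f} spent."
    return f"USD {spend / conversions:,.0f} per result."


print(campaign_verdict(400, 2400, None))  # the Brand Awareness case
```

The click cost still gets reported, but it never becomes the grade.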

---

## Gotcha: publishing an ad with a claim the owner never made

**Why it matters:** Ad copy is a public promise the owner is legally responsible for. An invented guarantee or price is a liability, not a creative flourish.

### Bad

```
Headline: 100% Satisfaction Guaranteed — Same-Day Service, Always
```

Neither the guarantee nor the same-day promise exists anywhere in what the owner said.

### Good

```
Headline: USD 89 AC Tune-Up Before the First Hot Week
```

Use only what the owner actually offers. If a stronger claim would help, ask whether it is true rather than writing it and hoping.
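
A rough pre-publish check might compare promise-like phrases in the draft against what the owner said. This is a keyword sketch: the pattern list, the function names, and the sample owner statement are all assumptions.

```python
import re

# Assumption: a short, incomplete list of phrases that read as promises
CLAIM_PATTERNS = [
    r"guarantee\w*",
    r"same[- ]day",
    r"\balways\b",
    r"\d+%",
    r"USD \d+(?:,\d{3})*",
]


def claims_in(text):
    """Lowercased set of promise-like phrases found in the text."""
    return {
        match.lower()
        for pattern in CLAIM_PATTERNS
        for match in re.findall(pattern, text, flags=re.IGNORECASE)
    }


def unsupported_claims(ad_copy, owner_said):
    """Hypothetical helper: claims in the draft that the owner never stated."""
    return sorted(claims_in(ad_copy) - claims_in(owner_said))


owner_said = "We do an AC tune-up for USD 89."  # hypothetical statement
bad = "100% Satisfaction Guaranteed, Same-Day Service, Always"
good = "USD 89 AC Tune-Up Before the First Hot Week"
print(unsupported_claims(bad, owner_said))
print(unsupported_claims(good, owner_said))
```

Anything flagged becomes a question for the owner. An empty list only means no listed pattern was unmatched, so the copy still needs a read.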

---

## Gotcha: reading two weeks as a trend

**Why it matters:** Small accounts swing hard week to week. Half of all "the ads stopped working" panics are normal variance, and reacting to them destroys the platform's learning and makes results genuinely worse.

### Bad

```
Cost per lead jumped from USD 54 to USD 89 this week. Pause the campaign.
```

### Good

```
Cost per lead was USD 89 this week against a USD 54 average, but that's 6 leads in
a rainy week, which is inside the normal swing for this account. Nothing to do
yet. If it stays above USD 70 for three straight weeks, that's real and we act.
```
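
To put a rough number on "normal swing," this sketch assumes leads arrive independently at a steady rate (a Poisson model, which is a simplification and not something the account guarantees). It also encodes the three-week rule from the example. The function names are hypothetical.

```python
import math


def chance_of_at_most(leads, expected):
    """Poisson probability of seeing this many leads or fewer by luck alone."""
    # Assumption: leads are independent and arrive at a constant average rate
    return sum(
        math.exp(-expected) * expected**k / math.factorial(k)
        for k in range(leads + 1)
    )


def should_act(weekly_cost_per_lead, threshold=70, weeks=3):
    """True only if the most recent weeks are all above the threshold."""
    recent = weekly_cost_per_lead[-weeks:]
    return len(recent) == weeks and all(cost > threshold for cost in recent)


week_spend = 6 * 89  # implied by 6 leads at USD 89 each
expected_leads = week_spend / 54  # what the USD 54 average would have bought
odds = chance_of_at_most(6, expected_leads)
print(f"{odds:.0%}")
```

Under that model, a week this slow or slower shows up roughly one time in seven with nothing wrong at all.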

---

## Gotcha: treating the CSV path as a downgrade

**Why it matters:** Most owners will not have an ad connector. If the export path feels like an apology, the skill is broken for the majority of the people using it.

### Bad

```
I can't access your ad account, so I can only do a limited review.
```

### Good

```
No ad connector on this account, so we'll work from your export. Same
analysis either way. In your ads platform, export the last 30 days as a CSV,
broken down by campaign. Send me that file and I'll send back the analysis and
the recommended changes, with the exact steps to make each one.
```
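
A minimal sketch of reading such an export. The column names (`campaign`, `spend`, `conversions`) are assumptions, since each platform labels its export differently, and `summarize_export` is a hypothetical name. The sample rows reuse figures from earlier examples.

```python
import csv
import io


def summarize_export(csv_file):
    """Hypothetical helper: spend and cost per result for each campaign row."""
    summary = {}
    # Assumption: these headers; map them to the platform's real ones first
    for row in csv.DictReader(csv_file):
        spend = float(row["spend"].replace(",", ""))
        raw = row["conversions"].strip()
        # Assumption: a blank cell means no conversion tracking, not zero
        conversions = float(raw.replace(",", "")) if raw else None
        summary[row["campaign"]] = {
            "spend": spend,
            "conversions": conversions,
            "cost_per_result": round(spend / conversions) if conversions else None,
        }
    return summary


sample = io.StringIO(
    "campaign,spend,conversions\n"
    'Spring Tune-Up,"1,840",34\n'
    "Brand Awareness,400,\n"
)
summary = summarize_export(sample)
print(summary)
```

For a real file, pass `open(path, newline="")` in place of the in-memory sample. The sketch expects one row per campaign, which is what the by-campaign breakdown asks for.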
