# Coding Rules

Getting each bill to the right account, class, and job.

---

## The order of evidence

These signals run from strongest to weakest. Use the strongest one available and stop. Stacking weak signals produces confident nonsense.

1. **This vendor's history in this ledger.** If the last eight Ferguson bills went to Materials and Supplies, the ninth almost certainly does too.
2. **The PO.** A PO written against a job carries the job code with it.
3. **The line detail.** "Compressor, 3-ton" reads differently from "shop towels."
4. **The owner's stated rule.** If Ray said once that anything from the uniform service is Overhead, that holds until he changes it.
5. **Nothing above applies.** Ask.
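
The ordering above amounts to a first-match lookup. This is a minimal sketch, assuming each signal has already been reduced to one suggested code or to nothing. The `Evidence` record, its field names, and `pick_code` are hypothetical.

```python
from dataclasses import dataclass
from typing import Optional


@dataclass
class Evidence:
    """Hypothetical record: each field is the code a signal suggests, or None."""

    vendor_history: Optional[str] = None
    po: Optional[str] = None
    line_detail: Optional[str] = None
    owner_rule: Optional[str] = None


# Strongest signal first, in the same order as the list.
PRIORITY = ("vendor_history", "po", "line_detail", "owner_rule")


def pick_code(evidence: Evidence) -> tuple[Optional[str], str]:
    """Return (code, source) from the first signal present, ignoring weaker ones."""
    for source in PRIORITY:
        code = getattr(evidence, source)
        if code is not None:
            return code, source
    return None, "ask_owner"  # nothing applies, so ask rather than guess


print(pick_code(Evidence(vendor_history="Materials and Supplies")))
print(pick_code(Evidence(owner_rule="Overhead")))
print(pick_code(Evidence()))
```

Returning the source next to the code makes the one-line reasoning easy to write later. One way to use it, assumed here, is to run it separately for account, class, and job, since a PO may settle the job while history settles the account.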

---

## Confidence threshold

Code a bill automatically when vendor history agrees across at least three prior bills and nothing on this bill contradicts that history.

Everything else goes on the "needs your call" list with a proposed code and one line of reasoning. Keep that list short and specific: an owner will answer four questions and ignore forty.
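
As a rough sketch, the threshold is two conditions and a fallback. It assumes the strict reading of "agrees": every prior bill carries the proposed code. The `triage` function, its parameters, and the status strings are hypothetical.

```python
MIN_AGREEING_BILLS = 3  # the three-bill minimum from the rule


def triage(prior_codes: list[str], proposed: str, contradictions: list[str]) -> dict:
    """Hypothetical helper: auto-code a bill or queue it for the owner."""
    # Assumption: history "agrees" only if every prior bill used the proposed code.
    enough_history = len(prior_codes) >= MIN_AGREEING_BILLS
    unanimous = set(prior_codes) == {proposed}

    if enough_history and unanimous and not contradictions:
        return {"status": "auto", "code": proposed}

    # Anything else carries a proposed code and exactly one line of reasoning.
    if contradictions:
        reason = contradictions[0]
    elif not enough_history:
        reason = f"only {len(prior_codes)} prior bill(s) from this vendor"
    else:
        reason = "prior bills do not all match the proposed code"
    return {"status": "needs_your_call", "code": proposed, "reason": reason}


print(triage(["Materials and Supplies"] * 8, "Materials and Supplies", []))
print(triage([], "Subcontractor", []))
```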

---

## Job and class splits

A single supply-house invoice covering three jobs is normal in the trades and is the most common source of bad margin data.

- **Split by line when the lines carry job references.** Many suppliers print the job name or PO on each line.
- **Split by the owner's allocation when they give one**, and record it so the same vendor gets the same treatment next time.
- **Do not spread evenly as a default.** An even split across three jobs is a fabricated allocation that will show up later as a margin number nobody can explain.

When the split is genuinely unknown, code the whole bill to the most likely job, flag it as unsplit, and say so. A flagged single-job coding is fixable; an invented three-way split looks correct and never gets revisited.
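
The three outcomes (split by line, split by the owner's allocation, or flag as unsplit) can be sketched as below. It assumes lines that belong to no job were already tagged with a destination such as overhead, and that the owner's shares are fractions summing to 1. `split_bill`, its parameters, and the sample jobs and amounts are hypothetical.

```python
from collections import defaultdict
from decimal import ROUND_HALF_UP, Decimal
from typing import Optional

CENT = Decimal("0.01")


def split_bill(
    lines: list[tuple[Decimal, Optional[str]]],
    owner_shares: Optional[dict[str, Decimal]],
    likely_job: str,
) -> tuple[dict[str, Decimal], bool]:
    """Hypothetical helper: return (amount per job, flagged_as_unsplit)."""
    total = sum((amount for amount, _ in lines), Decimal("0"))

    # Every line carries a reference: split by line.
    if all(job is not None for _, job in lines):
        by_job = defaultdict(Decimal)
        for amount, job in lines:
            by_job[job] += amount
        return dict(by_job), False

    # The owner gave an allocation: apply it to the bill total.
    if owner_shares:
        if sum(owner_shares.values()) != 1:
            raise ValueError("owner shares must sum to 1")
        *first, last = owner_shares
        split = {
            job: (total * owner_shares[job]).quantize(CENT, rounding=ROUND_HALF_UP)
            for job in first
        }
        # Assumption: the last job absorbs rounding so the split ties to the total.
        split[last] = total - sum(split.values(), Decimal("0"))
        return split, False

    # Split unknown: one job, flagged. There is deliberately no even-split branch.
    return {likely_job: total}, True


print(split_bill([(Decimal("900.00"), None)], None, likely_job="Job A"))
```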

---

## Categories that routinely go wrong

| Situation | Right answer | Why |
|---|---|---|
| Equipment over the owner's capitalization threshold | Fixed asset, not expense | It changes the P&L and the tax return. Ask for the threshold once and remember it |
| Sales tax on a resale purchase | Flag it | The owner may be paying tax they are exempt from |
| Freight on materials for a job | Job cost, with the materials | Freight parked in overhead hides real job cost |
| Deposit or prepayment to a vendor | Prepaid or vendor deposit | Expensing a deposit understates that month's profit and double-counts the cost on delivery |
| Credit memo | Negative bill against the same vendor | Never net it silently into an unrelated invoice |
| Card charge from Ramp or Expensify | Already paid — code it, do not stage a payment | Paying it again is a real duplicate payment |
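
One way to read the table is as a set of overrides applied after the default code is chosen. This is a minimal sketch, assuming each item has already been classified by kind. The `Item` fields, the `kind` values, the code labels, and the sample amount are hypothetical, and the threshold comes from the owner.

```python
from dataclasses import dataclass
from decimal import Decimal
from typing import Optional

CARD_SOURCES = {"Ramp", "Expensify"}  # charges from these are already paid


@dataclass
class Item:
    """Hypothetical bill item after first-pass coding."""

    kind: str
    amount: Decimal
    default_code: str
    source: str = "bill"
    for_resale: bool = False
    sales_tax: Decimal = Decimal("0")


def apply_overrides(item: Item, cap_threshold: Optional[Decimal]) -> dict:
    """Apply the table's special cases on top of the default code."""
    code, amount, flags = item.default_code, item.amount, []
    payable = item.source not in CARD_SOURCES

    if item.kind == "equipment":
        if cap_threshold is None:
            flags.append("ask owner for capitalization threshold")
        elif amount > cap_threshold:
            code = "Fixed asset"
    elif item.kind == "job_freight":
        code = "Job cost"
    elif item.kind == "deposit":
        code = "Vendor deposit"
    elif item.kind == "credit_memo":
        # Recorded as its own negative bill; assumed to have nothing to pay.
        amount, payable = -abs(amount), False

    if item.for_resale and item.sales_tax > 0:
        flags.append("sales tax charged on resale purchase")

    return {"code": code, "amount": amount, "payable": payable, "flags": flags}


print(apply_overrides(Item("other", Decimal("85.00"), "Shop Supplies", "Ramp"), None))
```

Here `payable` only means a payment could be staged. It says nothing about whether the owner has approved one.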

---

## Recurring bills

Bills from recurring vendors (rent, insurance, the phone bill) code themselves reliably and should. What they do **not** do is approve themselves for payment. Recurrence is evidence about the account code, not consent to spend.

Flag a recurring bill whose amount moved more than 10% from the prior period. That change is often the only visible sign of a rate increase the owner never agreed to.
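
A small sketch of the check, assuming "moved" counts both increases and decreases and that a change of exactly 10% is not flagged. `review_recurring` and the sample amounts are hypothetical.

```python
from decimal import Decimal

MAX_CHANGE = Decimal("0.10")  # the 10% limit from the rule


def review_recurring(prior: Decimal, current: Decimal, usual_code: str) -> dict:
    """Hypothetical helper: code a recurring bill and flag a large change."""
    # Multiplying instead of dividing avoids a zero-division when prior is 0.
    moved = abs(current - prior) > MAX_CHANGE * abs(prior)
    # Recurrence supplies the code only; payment approval never comes from here.
    return {"code": usual_code, "flag": moved, "approved_for_payment": False}


print(review_recurring(Decimal("400"), Decimal("440"), "Phone")["flag"])  # False
print(review_recurring(Decimal("400"), Decimal("445"), "Phone")["flag"])  # True
```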

---

## Worked example

Ferguson invoice 88231, USD 3,417.02, four lines.

- Lines 1–2, condenser and line set, USD 2,980 — job reference "Maple St" printed on the line, coded to Materials, job Maple St
- Line 3, shop consumables, USD 196 — no job reference, coded to Shop Supplies, overhead
- Line 4, freight, USD 241.02 — allocated to Maple St with the materials it carried

No question went to the owner, because vendor history and the printed job references agreed.
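
A quick tie-out shows what each destination ends up carrying and confirms the coded lines add back to the invoice total. The amounts are the ones on the invoice; the list layout and variable names are only illustrative.

```python
from collections import defaultdict
from decimal import Decimal

INVOICE_TOTAL = Decimal("3417.02")  # Ferguson invoice 88231

# Illustrative layout: (description, amount, destination)
coded_lines = [
    ("condenser and line set", Decimal("2980.00"), "Maple St"),
    ("shop consumables", Decimal("196.00"), "Overhead"),
    ("freight", Decimal("241.02"), "Maple St"),
]

totals = defaultdict(Decimal)
for _, amount, destination in coded_lines:
    totals[destination] += amount

# The coded amounts must account for the whole invoice.
assert sum(totals.values()) == INVOICE_TOTAL

print(totals["Maple St"])  # 3221.02
print(totals["Overhead"])  # 196.00
```

Had the freight gone to overhead, Maple St would show USD 2,980.00 and its cost would be understated by USD 241.02.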

Contrast: a first bill from a new sheet-metal fabricator, USD 8,900, single line reading "fabrication per quote." That one goes to Ray with a proposed code of Subcontractor and a note that the vendor is new, has no history, and is billing an amount large enough to matter.
