# Gotchas

These are the failure modes that pay a bill twice, pay the wrong one, or quietly wreck the books. Each one costs real money.

---

## Gotcha: reading a total that isn't legible

**Why it matters:** The extracted total flows into the coded entry, the payment run, and the cash forecast. A confident wrong number is worse than a blank, because nobody checks a number that looks fine.

### Bad

```
Watsco, invoice 40218, total USD 1,847.00
```

(Read from a glare-washed photo where only "1,84" was visible. The remaining digits were guessed.)

### Good

```
Watsco, invoice 40218 — total unreadable, glare across the amount block.
Vendor, date, and PO are clear. Send me the figure or a better photo and
this one's ready.
```
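
One way to keep a partial read blank is to accept only a complete amount and return nothing otherwise. A minimal sketch, assuming US-style amounts printed with cents; `parse_total` is a hypothetical helper, not part of the plugin.

```python
import re
from decimal import Decimal
from typing import Optional

# Assumption: totals look like 1,847.00 or 1847.00, always with two cent digits.
FULL_AMOUNT = re.compile(r"(\d{1,3}(,\d{3})+|\d+)\.\d{2}")


def parse_total(raw: str) -> Optional[Decimal]:
    """Hypothetical helper: return the amount, or None if the read is incomplete."""
    text = raw.strip()
    if not FULL_AMOUNT.fullmatch(text):
        return None  # Leave it blank and ask; never pad the missing digits.
    return Decimal(text.replace(",", ""))


print(parse_total("1,84"))      # None
print(parse_total("1,847.00"))  # 1847.00
```

A format check like this catches a cut-off read. It cannot catch a misread digit, so a blurry but complete-looking amount still needs a flag.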

---

## Gotcha: the same invoice on the email and the statement

**Why it matters:** Duplicate payment is the most expensive thing that goes wrong in accounts payable (AP), and it is quiet. The vendor rarely calls to say you overpaid.

### Bad

Stage the emailed PDF as a bill. Later, stage the statement line as a second bill because it has a different reference. Pay both.

### Good

Match on vendor plus invoice number before coding anything. Flag the pair, name both sources, and let the owner confirm. Statements never create entries on their own, which also covers a statement line whose reference differs from the invoice number.
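
The match can be sketched as a grouping step that runs before coding. The field names (`vendor`, `invoice_no`, `source`), the `triage` function, and the Grainger references are hypothetical, used only to show the shape.

```python
from collections import defaultdict


def triage(docs):
    """Hypothetical helper: split documents into ready-to-code and flagged."""
    groups = defaultdict(list)
    for doc in docs:
        # Normalize case and whitespace so trivial differences still match.
        key = (doc["vendor"].strip().lower(), doc["invoice_no"].strip().upper())
        groups[key].append(doc)

    ready, flagged = [], []
    for key, group in groups.items():
        sources = [d["source"] for d in group]
        # Flag any repeat, and any statement line with no invoice behind it.
        if len(group) > 1 or sources == ["statement"]:
            flagged.append((key, sources))
        else:
            ready.append(group[0])
    return ready, flagged


# Illustrative input; field names and Grainger references are assumptions.
docs = [
    {"vendor": "Watsco", "invoice_no": "40218", "source": "email"},
    {"vendor": "WATSCO ", "invoice_no": "40218", "source": "statement"},
    {"vendor": "Grainger", "invoice_no": "A-1", "source": "email"},
    {"vendor": "Grainger", "invoice_no": "STMT-9", "source": "statement"},
]
ready, flagged = triage(docs)
```

Here only the Grainger email is ready to code. The Watsco pair and the unmatched statement line both go to the owner with their sources named.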

---

## Gotcha: treating approval of coding as approval to pay

**Why it matters:** Coding a bill and paying it are different decisions. An owner who agreed to file bills has not agreed to move USD 22,000. Get this wrong once and the owner stops trusting the plugin, which makes the rest of it useless.

### Bad

```
Staged 19 bills and scheduled the payment run for Thursday.
```

### Good

```
19 bills staged in QuickBooks, USD 41,208, all as unpaid.
Separately: 11 of them are due or discountable this week, USD 22,140.
Want me to build that payment run?
```
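
One way to keep the two decisions apart is to make each step check for its own approval. A minimal sketch; `Approval`, `stage`, `build_payment_run`, and the bill fields are hypothetical names, and nothing here calls QuickBooks.

```python
from enum import Enum, auto


class Approval(Enum):
    # Hypothetical: two separate grants, so one can never stand in for the other.
    CODING = auto()
    PAYMENT = auto()


def require(granted, needed):
    if needed not in granted:
        raise PermissionError(f"owner has not approved {needed.name.lower()}")


def stage(bills, granted):
    require(granted, Approval.CODING)
    # Staged bills are always recorded as unpaid.
    return [{**bill, "status": "unpaid"} for bill in bills]


def build_payment_run(staged, granted):
    require(granted, Approval.PAYMENT)
    # Assumed field: True when the bill is due or discountable this week.
    return [bill for bill in staged if bill["due_or_discountable"]]


granted = {Approval.CODING}
staged = stage([{"vendor": "Watsco", "due_or_discountable": True}], granted)
try:
    build_payment_run(staged, granted)
except PermissionError as err:
    print(err)  # owner has not approved payment
```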

---

## Gotcha: auto-paying the recurring bill

**Why it matters:** Recurrence tells you the account code. It tells you nothing about whether the amount is right this month. Rate increases arrive inside recurring bills, and an auto-approved run is where they slip past.

### Bad

The insurance bill arrives, matches last month's vendor and account, and goes straight into the run with no check on the amount.

### Good

Code it automatically, include it in the proposal, and flag that it moved from USD 1,410 to USD 1,690, up about 20%. The owner may have agreed to that increase. Often they did not.
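
The flag is a comparison against last month's amount. A minimal sketch, assuming any change is worth mentioning and last month's amount is above zero; `amount_flag` is a hypothetical helper.

```python
from decimal import Decimal
from typing import Optional


def amount_flag(last: Decimal, current: Decimal) -> Optional[str]:
    """Hypothetical helper: describe a change in a recurring bill, or None."""
    if current == last:
        return None
    # Assumption: last > 0, so the percentage is defined.
    pct = (current - last) / last * 100
    return f"moved from USD {last:,} to USD {current:,} ({pct:+.0f}%)"


# (1,690 - 1,410) / 1,410 is about 19.9%, which rounds to 20%.
print(amount_flag(Decimal("1410"), Decimal("1690")))
# moved from USD 1,410 to USD 1,690 (+20%)
```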

---

## Gotcha: splitting a job cost evenly because the split is unknown

**Why it matters:** An invented allocation is indistinguishable from a real one three months later, when the owner is trying to work out why the Maple St job lost money.

### Bad

USD 3,400 supply invoice, three jobs open, code USD 1,133 to each. (The three lines add up to USD 3,399, so they do not even match the invoice.)

### Good

Code the full amount to the most likely job, flag it as unsplit, and ask the owner for the real split. A flagged single coding gets fixed. A tidy fake split never does.
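
In code, the rule could be that a split is used only when it comes from the invoice or the owner and adds up to the total. A minimal sketch; `code_job_cost`, its parameters, and the returned keys are hypothetical.

```python
from decimal import Decimal


def code_job_cost(total, likely_job, documented_split=None):
    """Hypothetical helper: never computes an allocation of its own."""
    # Assumption: documented_split maps job name to amount and was supplied
    # by the invoice or the owner.
    if documented_split and sum(documented_split.values()) == total:
        return {"lines": dict(documented_split), "unsplit": False}
    # No usable split: one line for the full amount, flagged for follow-up.
    return {"lines": {likely_job: total}, "unsplit": True}


entry = code_job_cost(Decimal("3400"), "Maple St")
```

The sum check rejects a split that does not reconcile. It cannot tell a real split from an invented one, which is why the function has no path that divides the total itself.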

---

## Gotcha: staging a Ramp or Expensify charge as a payable

**Why it matters:** The vendor was already paid when the card was charged. Staging the charge as a payable records a liability that does not exist and sets up a real double payment.

### Bad

Process the card feed and the bill inbox into the same payables list.

### Good

Card charges get coded, not staged for payment. Keep them in a separate bucket and say so in the summary.
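
The separation can be sketched as routing by source before anything is staged. The `source` labels, the `route` function, and the extra review bucket for unrecognized sources are assumptions for illustration.

```python
# Assumed source labels; the real feeds may name themselves differently.
CARD_SOURCES = {"ramp", "expensify"}
BILL_SOURCES = {"bill_inbox"}


def route(items):
    """Hypothetical helper: only inbox bills become payables."""
    buckets = {"payables": [], "card_charges": [], "review": []}
    for item in items:
        source = item["source"].lower()
        if source in CARD_SOURCES:
            buckets["card_charges"].append(item)  # Code it, never stage it.
        elif source in BILL_SOURCES:
            buckets["payables"].append(item)
        else:
            buckets["review"].append(item)  # Unknown origin: ask first.
    return buckets


buckets = route([
    {"vendor": "Grainger", "source": "Ramp"},
    {"vendor": "Watsco", "source": "bill_inbox"},
])
```

Defaulting unknown sources to review, not to payables, means a new card feed cannot create a payable by accident.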

---

## Gotcha: dropping an excluded bill silently

**Why it matters:** A bill held back for a good reason still has a vendor waiting on it. Silence turns a careful exclusion into a late payment.

### Bad

Present a clean run of 11 bills. Say nothing about the 3 that were held.

### Good

```
Held 3: Johnstone (billed 12, received 8), Grainger (no receiving record),
Watsco (total unreadable). None of these are late yet. Two need the vendor.
```
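
One way to make silent drops hard is to build the run count and the held list from the same input, so every bill appears in one or the other. A minimal sketch; `summarize_run` and the `hold_reason` field are hypothetical.

```python
def summarize_run(bills):
    """Hypothetical helper: report held bills alongside the run."""
    # Assumed field: hold_reason is a short string, or missing when not held.
    run = [b for b in bills if b.get("hold_reason") is None]
    held = [b for b in bills if b.get("hold_reason") is not None]

    lines = [f"In the run: {len(run)}."]
    if held:
        detail = ", ".join(f"{b['vendor']} ({b['hold_reason']})" for b in held)
        lines.append(f"Held {len(held)}: {detail}.")
    return "\n".join(lines)


summary = summarize_run([
    {"vendor": "Johnstone", "hold_reason": "billed 12, received 8"},
    {"vendor": "Grainger", "hold_reason": "no receiving record"},
    {"vendor": "Watsco", "hold_reason": "total unreadable"},
])
print(summary)
```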

---

## Gotcha: creating a vendor record from a bad name read

**Why it matters:** "ACME SUPPLY #4412" as a new vendor splits the history that makes future coding automatic, and it makes the AP aging report wrong.

### Bad

Create a new vendor for every branch number and formatting variant.

### Good

Fuzzy-match against existing vendors first, propose the match, and only create a record when the owner confirms it is genuinely new.
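
A minimal sketch of the matching step, using `difflib.get_close_matches` from the Python standard library as one possible fuzzy matcher. The branch-number pattern, the 0.8 cutoff, the vendor list, and the helper names are assumptions.

```python
import re
from difflib import get_close_matches
from typing import List, Optional


def normalize(name: str) -> str:
    # Assumption: branch numbers appear as "#" followed by digits.
    without_branch = re.sub(r"#\s*\d+", " ", name)
    return " ".join(without_branch.lower().split())


def propose_vendor(raw_name: str, existing: List[str]) -> Optional[str]:
    """Hypothetical helper: suggest an existing vendor; never create one."""
    by_key = {normalize(vendor): vendor for vendor in existing}
    # The 0.8 cutoff is an assumed starting point, not a tuned value.
    hits = get_close_matches(normalize(raw_name), list(by_key), n=1, cutoff=0.8)
    return by_key[hits[0]] if hits else None


vendors = ["Acme Supply", "Grainger"]  # Illustrative vendor list.
print(propose_vendor("ACME SUPPLY #4412", vendors))  # Acme Supply
```

A match is a proposal for the owner to accept. A `None` result means ask whether the vendor is new; it is not permission to create the record.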
