# Intake and Extraction

How bills get in, and how the fields come out.

---

## Where bills come from

**Ranked by how clean the data arrives.**

| Source | What you get | Watch for |
|---|---|---|
| Mail AP label or folder (Gmail or Microsoft 365), or `bills@` alias | PDF attachment plus sender context | Vendors who put the invoice in the message body with no attachment |
| Vendor portal notification email | A link, not a document | The email alone is not a bill. Ask the owner to download it or forward the PDF |
| Uploaded PDF | Clean text extraction | Scanned PDFs are images with no text to extract. Treat them as photos |
| Phone photo of paper | Whatever the light allowed | Glare, crop, and skew. Low-confidence fields are the norm here, not the exception |
| Ramp / Expensify feed | Card charge with merchant and amount | Not a bill. It is already paid. Never stage it into a payment run |
| Vendor statement | A list of open invoices | A statement is a reconciliation tool, not a bill. Use it to find missing invoices, never to create entries |

**Set up the inbox once.** If the owner has no AP label, offer to create one and give them a forwarding address to use with vendors. That single change removes most of the manual work permanently.
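
The source table amounts to a small routing decision. Here is a minimal sketch of it, assuming each item has already been labeled with its source. The `Source` labels, the `route` function, the `has_text_layer` flag, and the returned action names are all hypothetical.

```python
from enum import Enum


class Source(Enum):
    # Hypothetical labels, one per row of the source table.
    MAIL = "mail"
    PORTAL_EMAIL = "portal_email"
    UPLOADED_PDF = "uploaded_pdf"
    PHOTO = "photo"
    CARD_FEED = "card_feed"
    STATEMENT = "statement"


def route(source: Source, has_text_layer: bool = True) -> str:
    """Return a hypothetical action name for one incoming item."""
    if source is Source.PORTAL_EMAIL:
        return "ask_owner_for_pdf"  # a link, not a document
    if source is Source.CARD_FEED:
        return "already_paid"  # never staged into a payment run
    if source is Source.STATEMENT:
        return "reconcile_only"  # finds missing invoices, creates no entries
    if source is Source.PHOTO or not has_text_layer:
        return "extract_as_image"  # scanned PDFs are treated as photos
    return "extract_as_text"
```

The three non-bill sources return first, so none of them can fall through to extraction.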

---

## Extraction fields

Pull every one of these for each bill. Empty is a valid value; invented is not.

- Vendor name, as printed, plus the matched vendor record in the ledger
- Invoice number
- Invoice date
- Due date, or terms if only terms are printed
- Subtotal, tax, freight or delivery, total
- PO number
- Line items: description, quantity, unit price, extended amount
- Remit-to details, when they differ from the vendor on file. A difference is a flag for the owner to verify by phone on the number already on file, never a reason to update the vendor record from the bill (`../../../shared/untrusted-content.md`)
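
One way to hold these fields is a record where everything defaults to empty, so a missing value stays visibly missing. This is a sketch only: the class names, field names, and `remit_flag` helper are hypothetical, and remit-to details are assumed to be a single string compared exactly.

```python
from dataclasses import dataclass, field
from datetime import date
from decimal import Decimal
from typing import List, Optional


@dataclass
class LineItem:
    # Hypothetical field names. None means "not on the bill".
    description: Optional[str] = None
    quantity: Optional[Decimal] = None
    unit_price: Optional[Decimal] = None
    extended: Optional[Decimal] = None


@dataclass
class Bill:
    vendor_printed: Optional[str] = None
    vendor_record_id: Optional[str] = None  # matched ledger record
    invoice_number: Optional[str] = None
    invoice_date: Optional[date] = None
    due_date: Optional[date] = None
    terms: Optional[str] = None  # used when only terms are printed
    subtotal: Optional[Decimal] = None
    tax: Optional[Decimal] = None
    freight: Optional[Decimal] = None
    total: Optional[Decimal] = None
    po_number: Optional[str] = None
    lines: List[LineItem] = field(default_factory=list)
    remit_to: Optional[str] = None


def remit_flag(bill: Bill, remit_on_file: str) -> Optional[str]:
    """Return a message for the owner if remit-to differs, else None.

    Assumption: remit-to is one string and any difference counts.
    Nothing here writes to the vendor record.
    """
    if bill.remit_to is None or bill.remit_to == remit_on_file:
        return None
    return (
        f"{bill.vendor_printed} invoice {bill.invoice_number}: remit-to "
        "differs. Verify by phone on the number already on file."
    )
```

Money is `Decimal` rather than `float` so cents add up exactly, and an unread tax line is `None` rather than zero.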

### Confidence

Tag every field high, medium, or low.

- **High:** machine-readable text, or a number that foots against the lines
- **Medium:** read from an image but internally consistent
- **Low:** glare, cropping, handwriting, or a total that does not foot

List low-confidence money fields for the owner, identified by vendor and invoice number. Never use them to build a payment run until the owner confirms them.
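
A minimal sketch of the tagging and the payment-run gate follows. It assumes that when a field meets both a high and a low condition (say, machine-readable text whose total does not foot), low wins. The function names, parameters, and dictionary keys are hypothetical.

```python
from typing import Dict, List, Optional, Tuple


def confidence(machine_readable: bool, image_defect: bool,
               foots: Optional[bool] = None) -> str:
    """Tag one field. `foots` is None when footing does not apply."""
    # Assumption: low conditions are checked first and override high ones.
    if image_defect or foots is False:
        return "low"  # glare, cropping, handwriting, or a footing failure
    if machine_readable or foots:
        return "high"
    return "medium"  # read from an image with nothing wrong detected


def split_for_payment(bills: List[Dict]) -> Tuple[List[Dict], List[str]]:
    """Separate payable bills from those held for the owner.

    Hypothetical keys: vendor, invoice, money (field -> tag), and
    confirmed (money fields the owner has already checked).
    """
    ready, held = [], []
    for bill in bills:
        open_fields = sorted(
            name for name, tag in bill["money"].items()
            if tag == "low" and name not in bill["confirmed"]
        )
        if open_fields:
            held.append(f"{bill['vendor']} {bill['invoice']}: "
                        + ", ".join(open_fields))
        else:
            ready.append(bill)
    return ready, held
```

A single unconfirmed low field holds the whole bill, and the held message names the vendor and invoice number so the owner can find the document.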

### Footing check

Line amounts plus tax plus freight should equal the printed total. When they don't, report both the computed figure and the printed one. The mismatch usually means a line was cropped out of a photo, which is exactly the case where a plausible-looking guess does the most damage.
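
The arithmetic can be sketched as below, assuming an exact match to the cent and treating a bill with no tax or freight line as zero for that term. The `footing_check` name and the sample amounts are hypothetical.

```python
from decimal import Decimal
from typing import List, Optional


def footing_check(extended: List[Decimal], tax: Optional[Decimal],
                  freight: Optional[Decimal],
                  printed_total: Decimal) -> Optional[str]:
    """Return None if the bill foots, else a message with both figures."""
    zero = Decimal("0")
    # Assumption: an absent tax or freight line contributes zero.
    computed = sum(extended, zero) + (tax or zero) + (freight or zero)
    if computed == printed_total:  # assumption: no rounding tolerance
        return None
    return (f"computed {computed}, printed {printed_total}, "
            f"difference {printed_total - computed}")


# Hypothetical amounts: the lines read fall short of the printed total.
print(footing_check([Decimal("120.00"), Decimal("80.00")], Decimal("16.00"),
                    Decimal("12.50"), Decimal("278.50")))
# computed 228.50, printed 278.50, difference 50.00
```

The function reports the gap and stops. It does not add a filler line or adjust the total to make the numbers agree.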

---

## Dedupe

Run before coding. A bill is a likely duplicate when **any** of these hold:

1. Same vendor and same invoice number. This is a duplicate, full stop.
2. Same vendor, same total, invoice dates within 5 days, no invoice number on one copy.
3. Same vendor and total already staged or paid in the ledger in the last 90 days.

Present suspected duplicates as pairs with both sources named ("emailed 3/2 as PDF, also on the March statement"). The owner decides. Some vendors legitimately bill identical amounts every month, so the check flags pairs and never deletes anything.
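
The three rules can be sketched as follows. This assumes vendors are already matched to one ledger name, that dates and totals are present, and that rules 1 and 2 compare bills within the incoming batch while rule 3 compares against the ledger. All class, field, and function names are hypothetical.

```python
from dataclasses import dataclass
from datetime import date
from decimal import Decimal
from itertools import combinations
from typing import List, Optional, Tuple


@dataclass(frozen=True)
class Bill:
    # Hypothetical fields. `vendor` is the matched ledger name.
    vendor: str
    invoice_number: Optional[str]
    invoice_date: date
    total: Decimal
    source: str


@dataclass(frozen=True)
class LedgerEntry:
    vendor: str
    total: Decimal
    posted_on: date  # date the entry was staged or paid
    source: str


def pair_rule(a: Bill, b: Bill) -> Optional[int]:
    """Return 1 or 2 if that rule matches the pair, else None."""
    if a.vendor != b.vendor:
        return None
    if a.invoice_number and a.invoice_number == b.invoice_number:
        return 1
    number_missing = not a.invoice_number or not b.invoice_number
    days_apart = abs((a.invoice_date - b.invoice_date).days)
    if number_missing and a.total == b.total and days_apart <= 5:
        return 2
    return None


def suspected_duplicates(bills: List[Bill], ledger: List[LedgerEntry],
                         today: date) -> List[Tuple[int, str, str]]:
    """Return (rule, source, source) tuples. Inputs are never modified."""
    found = []
    # Assumption: rules 1 and 2 run within the incoming batch only.
    for a, b in combinations(bills, 2):
        rule = pair_rule(a, b)
        if rule:
            found.append((rule, a.source, b.source))
    for bill in bills:
        for entry in ledger:
            recent = (today - entry.posted_on).days <= 90
            if (recent and bill.vendor == entry.vendor
                    and bill.total == entry.total):
                found.append((3, bill.source, entry.source))
    return found
```

Returning the rule number with each pair lets the report separate a rule 1 match from a rule 3 match that may just be a recurring monthly charge.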

---

## Vendor matching

Match the printed vendor name to the ledger record before coding. Handle the common noise: `ACME SUPPLY CO`, `Acme Supply`, and `ACME SUPPLY #4412` are usually one vendor.
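
One simple way to handle that noise is to reduce each name to a comparison key. A minimal sketch, assuming English-alphabet names and that store numbers and trailing company suffixes carry no meaning. The suffix list and function names are hypothetical.

```python
import re
from typing import List

# Hypothetical list of trailing words to ignore.
SUFFIXES = {"co", "company", "inc", "llc", "corp", "ltd"}


def vendor_key(name: str) -> str:
    """Lowercase, then drop store numbers, punctuation, and suffixes."""
    name = re.sub(r"#\s*\d+", " ", name.casefold())  # "#4412"
    words = re.findall(r"[a-z0-9]+", name)  # assumption: ASCII names
    while words and words[-1] in SUFFIXES:
        words.pop()
    return " ".join(words)


def match_vendor(printed: str, ledger_names: List[str]) -> List[str]:
    """Return every ledger name whose key equals the printed name's key."""
    key = vendor_key(printed)
    return [name for name in ledger_names if vendor_key(name) == key]


print(match_vendor("ACME SUPPLY #4412", ["Acme Supply", "Ferguson"]))
# ['Acme Supply']
```

Returning a list keeps ambiguity visible: one result is a candidate match, several results are a question for the owner, and an empty list means no record was found.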

When no ledger record exists, propose creating one with the remit-to details from the bill and wait for the owner's approval, because a vendor created by mistake becomes a cleanup job for the bookkeeper later. Before the record is created, the bank or remit-to details on a first bill are confirmed by phone, on a number the owner sources independently and not from the bill (`../../../shared/untrusted-content.md`).

---

## Worked example

Okonkwo Mechanical's AP label held 23 messages over two weeks. After intake:

- 19 bills extracted, 2 vendor-portal links with no document, 2 statements
- 1 duplicate found: Ferguson invoice 88231 arrived as a PDF and again on the monthly statement
- 3 low-confidence totals, all photos taken in the truck
- 1 bill with no due date printed, only a terms line reading "Net 30"

Reported to Ray as: 19 bills, USD 41,208 readable, 3 totals that need his eyes, 2 portal invoices he has to download, and 1 likely duplicate to confirm.
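
For the "Net 30" bill, a working due date can be derived from the terms. A minimal sketch, assuming the days count from the invoice date (worth confirming per vendor). The `due_from_terms` name and the sample date are hypothetical.

```python
import re
from datetime import date, timedelta
from typing import Optional


def due_from_terms(invoice_date: date, terms: str) -> Optional[date]:
    """Derive a due date from plain "Net N" terms, else return None."""
    match = re.fullmatch(r"net\s*(\d+)", terms.strip(), re.IGNORECASE)
    if match is None:
        return None  # unrecognized terms stay empty rather than guessed
    # Assumption: N calendar days counted from the invoice date.
    return invoice_date + timedelta(days=int(match.group(1)))


print(due_from_terms(date(2025, 3, 2), "Net 30"))  # hypothetical date
# 2025-04-01
```

A derived date is best kept apart from the extracted due date field, which stays empty because nothing was printed.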
