# Matching and Exceptions

The three-way match, and how to word what it finds.

---

## What matches what

| Document | Answers |
|---|---|
| Purchase order | What was ordered, at what price |
| Receiving ticket or packing slip | What actually showed up |
| Vendor bill | What is being charged |

A clean three-way match means all three agree within tolerance. That bill needs no attention beyond a glance.

Many small businesses do not issue purchase orders (POs). **Absence of a PO is not an exception.** It is the normal state for many of the bills that come through here. Note it and move on. Treat a missing PO as a problem only when the owner has said they require POs above a dollar threshold and the bill is over it.
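
The missing-PO rule comes down to one check. A minimal sketch, assuming the owner's threshold is stored as a single amount (or `None` when there is no PO policy) and that "above" means strictly greater than. The function and parameter names are hypothetical.

```python
from decimal import Decimal
from typing import Optional


# Hypothetical helper: names and signature are illustrative only.
def missing_po_is_exception(
    bill_total: Decimal,
    has_po: bool,
    po_required_above: Optional[Decimal] = None,
) -> bool:
    """Return True only when the owner's PO policy applies and no PO exists."""
    # A PO is present, or the owner never set a policy: nothing to flag.
    if has_po or po_required_above is None:
        return False
    # Assumption: a bill exactly at the threshold does not need a PO.
    return bill_total > po_required_above
```

Defaulting the threshold to `None` keeps the normal case quiet: with no policy on file, a missing PO is never flagged.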

---

## Tolerances

Ask the owner once and remember the answer. Sensible defaults when they have no policy:

- **Price variance:** flag above 2% or USD 25 per line, whichever is larger
- **Quantity variance:** flag any quantity billed above what was received, however small
- **Freight and fuel surcharges not on the PO:** flag above USD 50
- **Total variance:** flag above 1% of PO value

The asymmetry between price and quantity is deliberate. Being billed for more units than arrived is theft or error every time; a small price move is often just the market shifting.
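
One way to apply the four defaults, as a sketch. It assumes the price test runs on the extended line amount (unit price times billed quantity) and that only overbilling is flagged, not underbilling; the defaults do not spell out either point. `Line`, `check_line`, and `check_bill` are hypothetical names.

```python
from dataclasses import dataclass
from decimal import Decimal

# Default tolerances, used when the owner has no policy of their own.
PRICE_PCT = Decimal("0.02")
PRICE_FLOOR = Decimal("25")
SURCHARGE_LIMIT = Decimal("50")
TOTAL_PCT = Decimal("0.01")


# Hypothetical record: one bill line joined to its PO and receiving data.
@dataclass(frozen=True)
class Line:
    po_price: Decimal      # unit price on the PO
    billed_price: Decimal  # unit price on the vendor bill
    billed_qty: int
    received_qty: int


def check_line(line: Line) -> list[str]:
    """Return the line-level exceptions (hypothetical helper)."""
    flags = []
    # Assumption: variance is measured on the extended amount, overbilling only.
    over = (line.billed_price - line.po_price) * line.billed_qty
    limit = max(PRICE_PCT * line.po_price * line.billed_qty, PRICE_FLOOR)
    if over > limit:
        flags.append("price above PO")
    # Quantity has no tolerance: one extra unit is enough.
    if line.billed_qty > line.received_qty:
        flags.append("billed more than received")
    return flags


def check_bill(
    po_total: Decimal, billed_total: Decimal, off_po_surcharges: Decimal
) -> list[str]:
    """Return the bill-level exceptions (hypothetical helper)."""
    flags = []
    if off_po_surcharges > SURCHARGE_LIMIT:
        flags.append("surcharge not on PO")
    # Assumption: only a total above the PO value counts as variance.
    if billed_total - po_total > TOTAL_PCT * po_total:
        flags.append("total variance")
    return flags
```

Under these assumptions the USD 25 floor governs lines worth less than USD 1,250 at PO price, and the 2% test governs larger ones. Two units billed at USD 1,240 against a PO price of USD 1,160 are USD 160 over against a limit of USD 46.40, so the line is flagged.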

---

## Exception types and how to say them

Each exception gets the vendor, the invoice number, both numbers, and the dollar impact. Vague exceptions get ignored.

**Price above PO**
> Ferguson inv 88231, line 2: billed USD 1,240 per unit, PO says USD 1,160. Two units. USD 160 over.

**Billed more than received**
> Johnstone inv 4471: billed 12 filters, receiving ticket shows 8. USD 84 over. Nothing was signed for the other 4.

**Received but never billed**
> Receiving ticket 2201 from Ferguson, 3/14, has no matching bill. Either it is coming or it was missed. Worth knowing before the month closes.

**Billed, never received**
> Grainger inv 55019 for USD 612. No receiving record. Ask whether this shipped.

**Duplicate**
> Ferguson inv 88231 appears twice: emailed 3/2 as a PDF, and again on the March statement. Same invoice number. One of them is a copy.

**Unreadable field**
> Photo of a Watsco invoice, total unreadable from glare. Vendor and date are clear. I need the total before this can be staged.
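
The first two messages and the duplicate check are mechanical enough to sketch. All function names here are hypothetical, and treating vendor plus invoice number as the duplicate key (ignoring vendor case and stray whitespace) is an assumption.

```python
from collections import defaultdict
from decimal import Decimal


# Hypothetical helper: states both prices and the dollar impact.
def price_above_po(
    vendor: str, invoice: str, line_no: int,
    billed: Decimal, po: Decimal, qty: int,
) -> str:
    over = (billed - po) * qty
    return (
        f"{vendor} inv {invoice}, line {line_no}: billed USD {billed:,} per unit, "
        f"PO says USD {po:,}. {qty} units. USD {over:,} over."
    )


# Hypothetical helper: states both quantities and the dollar impact.
def billed_more_than_received(
    vendor: str, invoice: str, item: str,
    billed_qty: int, received_qty: int, unit_price: Decimal,
) -> str:
    over = (billed_qty - received_qty) * unit_price
    return (
        f"{vendor} inv {invoice}: billed {billed_qty} {item}, "
        f"receiving ticket shows {received_qty}. USD {over:,} over."
    )


# Hypothetical helper: takes (vendor, invoice, source) rows and returns
# every key that was seen more than once, with the sources it came from.
def find_duplicates(
    rows: list[tuple[str, str, str]],
) -> dict[tuple[str, str], list[str]]:
    seen = defaultdict(list)
    for vendor, invoice, source in rows:
        # Assumption: vendor + invoice number identifies one bill.
        seen[(vendor.strip().casefold(), invoice.strip())].append(source)
    return {key: sources for key, sources in seen.items() if len(sources) > 1}
```

Computing the dollar impact inside the message builder means it cannot be left out. For the Johnstone example, USD 84 over on 4 missing filters implies a unit price of USD 21.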

---

## Statements

Vendor statements are for finding gaps, not for creating entries.

Reconcile the statement's open items against what is in the ledger:

- On the statement, not in the books → a bill the owner never received. Ask the vendor for a copy.
- In the books, not on the statement → often already paid and applied. Confirm before chasing.
- Amounts disagree → a credit memo or a partial payment is usually the reason.

**Never create a bill from a statement line.** A statement line has no invoice detail, no line items, and no tax breakdown. Entering one produces an entry nobody can audit later.
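
The reconciliation can be sketched as a comparison of two sets of open items for one vendor. This assumes each side is available as a mapping from invoice number to open amount; `reconcile_statement` and its result keys are hypothetical names.

```python
from decimal import Decimal


# Hypothetical helper. Assumption: both inputs map invoice number -> open
# amount for a single vendor.
def reconcile_statement(
    statement: dict[str, Decimal], ledger: dict[str, Decimal]
) -> dict[str, list]:
    """Report gaps between a statement and the ledger without changing either."""
    return {
        # On the statement, not in the books: ask the vendor for a copy.
        "request_copy": sorted(statement.keys() - ledger.keys()),
        # In the books, not on the statement: confirm before chasing.
        "confirm_paid": sorted(ledger.keys() - statement.keys()),
        # On both with different amounts: (invoice, statement, ledger).
        "amount_differs": [
            (inv, statement[inv], ledger[inv])
            for inv in sorted(statement.keys() & ledger.keys())
            if statement[inv] != ledger[inv]
        ],
    }
```

The function only reads its inputs and returns follow-ups. It has no path that writes to the ledger, so a statement line cannot turn into a bill.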

---

## Escalation

Some exceptions are the owner's call, some need an answer from the vendor, and some belong to the bookkeeper. Sort them before presenting:

- **Owner decides:** coding questions, whether to accept a price increase, whether to short-pay
- **Vendor must answer:** quantity shorts, missing invoices, charges for undelivered goods
- **Bookkeeper handles:** prior-period corrections, anything already closed

Draft the vendor-facing message for anything the vendor must answer, but do not send it without approval. See `payment_run.md` for how disputes interact with a scheduled payment.
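
A rough sketch of the sorting and the approval gate. The exception labels, `route`, `VendorDraft`, and `sendable` are hypothetical. Two choices are assumptions: a closed period takes priority over the exception type, and anything unrecognized goes to the owner.

```python
from dataclasses import dataclass
from enum import Enum


class Bucket(Enum):
    OWNER = "owner decides"
    VENDOR = "vendor must answer"
    BOOKKEEPER = "bookkeeper handles"


# Hypothetical labels for the exception kinds in each bucket.
ROUTES = {
    "coding question": Bucket.OWNER,
    "price increase": Bucket.OWNER,
    "short-pay": Bucket.OWNER,
    "quantity short": Bucket.VENDOR,
    "missing invoice": Bucket.VENDOR,
    "undelivered goods": Bucket.VENDOR,
    "prior-period correction": Bucket.BOOKKEEPER,
}


def route(kind: str, period_closed: bool = False) -> Bucket:
    """Pick who handles an exception (hypothetical helper)."""
    # Assumption: anything in a closed period goes to the bookkeeper first.
    if period_closed:
        return Bucket.BOOKKEEPER
    # Assumption: unknown kinds default to the owner, never to the vendor.
    return ROUTES.get(kind, Bucket.OWNER)


# Hypothetical record: a vendor message that starts out unapproved.
@dataclass
class VendorDraft:
    text: str
    approved: bool = False


def sendable(drafts: list[VendorDraft]) -> list[VendorDraft]:
    """Return only the drafts that have been explicitly approved."""
    return [draft for draft in drafts if draft.approved]
```

Because `approved` defaults to `False`, a newly written draft stays put until someone signs off on it.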
