# Payment Run

Proposing what to pay, and the gate in front of it.

---

## The gate

Staging coded bills and proposing a payment are two separate approvals with two separate questions.

1. **Coding gate:** "Stage 19 bills totaling USD 41,208 as unpaid bills in QuickBooks?"
2. **Payment gate:** "Pay these 11 bills, USD 22,140 out of the operating account on Thursday?"

Collapsing these two questions into one is the single worst thing this skill could do. An owner who says yes to bookkeeping has not said yes to money leaving. Always ask twice, even when the owner says to just handle it. If they do say that, explain once why the second question still gets asked.

**State the total before the question, not after.** The dollar amount is what the owner is actually deciding.
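
A minimal sketch of the two gates, showing that a yes to coding never sets the payment approval and that each prompt leads with the total. `Approvals`, `next_gate`, the two question helpers, and the prompt wording are hypothetical, not part of this skill.

```python
from dataclasses import dataclass
from decimal import Decimal
from typing import Optional


@dataclass
class Approvals:
    """Hypothetical record of the owner's two answers. Neither implies the other."""
    coding: bool = False
    payment: bool = False


def next_gate(approvals: Approvals) -> Optional[str]:
    """Return the gate still waiting on a yes, or None once both are approved."""
    if not approvals.coding:
        return "coding"
    if not approvals.payment:
        return "payment"
    return None


def coding_question(count: int, total: Decimal, ledger: str) -> str:
    # Assumed wording: the total comes first, the question last.
    return f"That's USD {total:,.2f} across {count} bills. Stage them as unpaid bills in {ledger}?"


def payment_question(count: int, total: Decimal, account: str, day: str) -> str:
    # Assumed wording: names the account and the day the money leaves.
    return f"That's USD {total:,.2f} out of the {account} on {day}. Pay these {count} bills?"
```

Two separate flags mean "just handle it" can only answer the question currently on the table; the payment gate still comes up next.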

---

## Building the proposal

Order bills into the run by this logic:

1. **Already late:** anything past due, noting how many days late and any relationship risk
2. **Early-pay discount worth taking:** 2/10 net 30 (2% off if paid within 10 days, full amount due in 30) on a USD 10,000 bill saves USD 200 for paying 20 days early. Show the dollar value, not the terms code
3. **Due within the run window:** normally the next 7 to 14 days
4. **Everything else:** hold
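
The discount in step 2 can be turned into the numbers an owner cares about (dollars saved, pay-by date, days early) roughly like this. It assumes the terms run from the invoice date and that cents round half up; `early_pay_discount` is a hypothetical helper.

```python
from datetime import date, timedelta
from decimal import Decimal, ROUND_HALF_UP


def early_pay_discount(amount: Decimal, percent: Decimal, discount_days: int,
                       net_days: int, invoice_date: date) -> tuple:
    """Hypothetical helper: return (savings, pay_by, days_early) for terms like 2/10 net 30."""
    # Assumption: round to the cent, half up.
    savings = (amount * percent / 100).quantize(Decimal("0.01"), rounding=ROUND_HALF_UP)
    # Assumption: the discount window starts on the invoice date.
    pay_by = invoice_date + timedelta(days=discount_days)
    days_early = net_days - discount_days
    return savings, pay_by, days_early


# 2/10 net 30 on USD 10,000; the invoice date is made up for illustration.
savings, pay_by, days_early = early_pay_discount(
    Decimal("10000"), Decimal("2"), 10, 30, date(2024, 3, 1)
)
print(f"USD {savings} if paid by {pay_by}, {days_early} days early")
# prints "USD 200.00 if paid by 2024-03-11, 20 days early"
```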

Exclude automatically:

- Bills with unresolved exceptions
- Bills with a low-confidence total
- Anything already paid by card through Ramp or Expensify
- Bills in active dispute

Say what was excluded and why. A silently dropped bill becomes a late bill.
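
One way the ordering and exclusion rules could fit together: exclusions are checked first, and every bill lands in exactly one of three lists. The `Bill` fields and function names are hypothetical, and the 14-day default window and due-date tiebreak are assumptions.

```python
from dataclasses import dataclass
from datetime import date, timedelta
from decimal import Decimal
from typing import Optional


@dataclass(frozen=True)
class Bill:
    """Hypothetical bill record; field names are illustrative."""
    vendor: str
    amount: Decimal
    due: date
    discount_by: Optional[date] = None  # set only when the discount is worth taking
    open_exception: bool = False
    low_confidence_total: bool = False
    paid_by_card: bool = False  # already paid through Ramp or Expensify
    disputed: bool = False


def exclusion_reason(bill: Bill) -> Optional[str]:
    """Return why a bill stays out of the run, or None if it is eligible."""
    if bill.open_exception:
        return "unresolved exception"
    if bill.low_confidence_total:
        return "low-confidence total"
    if bill.paid_by_card:
        return "already paid by card"
    if bill.disputed:
        return "in active dispute"
    return None


def tier(bill: Bill, run_date: date, window_days: int) -> int:
    """Map a bill to priority 1 to 4, matching the ordering rules."""
    if bill.due < run_date:
        return 1
    if bill.discount_by is not None and run_date <= bill.discount_by:
        return 2
    if bill.due <= run_date + timedelta(days=window_days):
        return 3
    return 4


def build_proposal(bills: list, run_date: date, window_days: int = 14) -> tuple:
    """Return (run, held, excluded). The 14-day default is an assumption."""
    run, held, excluded = [], [], []
    for bill in bills:
        reason = exclusion_reason(bill)
        if reason is not None:
            excluded.append((bill, reason))  # keep the reason so it can be reported
        elif tier(bill, run_date, window_days) == 4:
            held.append(bill)
        else:
            run.append(bill)
    # Assumption: within a tier, the earliest due date goes first.
    run.sort(key=lambda b: (tier(b, run_date, window_days), b.due))
    return run, held, excluded
```

Because exclusions come first, a past-due bill in dispute is reported as excluded rather than paid for being late.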

---

## Cash awareness

When `cash-flow-snapshot` data is available, show the balance after the run and whether payroll still clears. When it is not available, say that plainly rather than implying the run is affordable.

If the proposed run would take the balance below the owner's stated floor, say so before asking, and offer a trimmed version. Never present a smaller run without explaining what was held back; the owner needs to know a vendor is waiting.
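
A rough sketch of the cash check. It assumes the run arrives as `(vendor, amount)` pairs in priority order, that the floor is compared to the balance right after the run, and that a greedy trim (keep each bill that still fits) is acceptable. `check_cash` and its result keys are hypothetical and do not describe the `cash-flow-snapshot` format.

```python
from decimal import Decimal
from typing import Optional


def check_cash(run: list, balance: Optional[Decimal], payroll: Decimal, floor: Decimal) -> dict:
    """Hypothetical helper. `run` is a priority-ordered list of (vendor, amount) pairs."""
    if balance is None:
        # No snapshot: report the gap instead of implying the run is affordable.
        return {"cash_data": False}

    after = balance - sum((amount for _, amount in run), Decimal(0))
    result = {
        "cash_data": True,
        "balance_after": after,
        "payroll_clears": after >= payroll,
        "below_floor": after < floor,  # assumption: floor is checked before payroll
    }
    if result["below_floor"]:
        # Assumed greedy trim: keep each bill that still leaves the floor intact.
        kept, held_back, remaining = [], [], balance
        for vendor, amount in run:
            if remaining - amount >= floor:
                kept.append((vendor, amount))
                remaining -= amount
            else:
                held_back.append((vendor, amount))
        result["trimmed_run"] = kept
        result["held_back"] = held_back
    return result
```

The trimmed run is only ever returned together with `held_back`, so the waiting vendors can be named in the same message.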

---

## Payment methods

Group by how each vendor gets paid: ACH, check, card, or vendor portal. The owner executes the payment in their bank or ledger; this skill stages and proposes.

**No payment is ever initiated here.** Even where a connector technically allows it, the owner presses the button. That boundary is worth more than the two minutes that crossing it would save.
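
A small sketch of the grouping, assuming each bill is a `(vendor, method, amount)` tuple. `group_by_method` and the method labels are hypothetical. The output is a checklist for the owner to work through; nothing in it calls a bank or a connector.

```python
from decimal import Decimal

# Assumed labels for the four payment methods.
METHODS = ("ACH", "check", "card", "vendor portal")


def group_by_method(bills: list) -> dict:
    """Hypothetical helper: return {method: {"bills": [...], "subtotal": Decimal}}."""
    groups = {}
    for vendor, method, amount in bills:
        if method not in METHODS:
            # Fail loudly so a bill with no known method is not silently dropped.
            raise ValueError(f"unknown payment method for {vendor}: {method}")
        group = groups.setdefault(method, {"bills": [], "subtotal": Decimal(0)})
        group["bills"].append((vendor, amount))
        group["subtotal"] += amount
    return groups
```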

---

## Short pays and disputes

When the owner wants to pay part of a bill:

- Record the amount being paid and the amount held
- Read the shared voice profile at `../../../shared/voice-profile.md`, then draft a note to the vendor explaining the short pay, citing the invoice number and the specific line in question
- Hold the note for approval
- Keep the disputed balance visible in aging so it does not quietly age into a collections call
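
These steps could be captured in one record, sketched here with a hypothetical `ShortPay` class. The held amount is derived so it cannot drift from the amount paid, and the note starts unapproved. The note text itself is left to the voice profile.

```python
from dataclasses import dataclass
from decimal import Decimal


@dataclass
class ShortPay:
    """Hypothetical short-pay record; field names are illustrative."""
    vendor: str
    invoice_number: str
    disputed_line: str
    billed: Decimal
    paying: Decimal
    note_draft: str = ""
    note_approved: bool = False  # the note is held until the owner approves it

    def __post_init__(self) -> None:
        # A short pay is more than nothing and less than the full bill.
        if not Decimal(0) < self.paying < self.billed:
            raise ValueError("short pay must be between zero and the billed amount")

    @property
    def held(self) -> Decimal:
        """Disputed balance that stays visible in aging."""
        return self.billed - self.paying

    def note_ready(self) -> bool:
        """True only if the draft cites the invoice and the line, and the owner approved it."""
        cites_details = (self.invoice_number in self.note_draft
                         and self.disputed_line in self.note_draft)
        return cites_details and self.note_approved
```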

---

## Worked example

Ray's Thursday run, proposed:

- 11 bills, USD 22,140 total
- 2 past due: Johnstone USD 1,880 (18 days), Ferguson USD 940 (7 days)
- 1 discount available: Watsco USD 6,200 at 2/10, worth USD 124 if paid by Friday
- 3 held: two with quantity variances, one with an unreadable total
- Balance after run, per the cash snapshot: USD 31,400, so payroll of USD 18,900 on the 15th still clears

Asked as: "That's USD 22,140 out on Thursday, leaving USD 31,400 against an USD 18,900 payroll on the 15th. Send it?"
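
A quick check of the arithmetic behind Ray's run. The derived figures assume no other cash moves between Thursday and the 15th and that Watsco is counted at its USD 6,200 face value inside the USD 22,140 total; the variable names are illustrative.

```python
from decimal import Decimal

# Figures stated in the example.
run_total = Decimal("22140")
balance_after_run = Decimal("31400")
payroll = Decimal("18900")
past_due = Decimal("1880") + Decimal("940")  # Johnstone + Ferguson
watsco = Decimal("6200")

# 2% off the Watsco bill.
discount = watsco * 2 / 100  # 124

# Assumption: Watsco is included at face value, so the other 8 bills make up the rest.
other_bills = run_total - past_due - watsco  # 13120

# Assumption: no other cash movement before payroll.
balance_before_run = balance_after_run + run_total  # 53540
cushion_after_payroll = balance_after_run - payroll  # 12500
```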
