---
name: brand-style
description: >
  Sets and updates the owner's brand look and output preferences, which every
  page and document the plugin produces then follows automatically. Captures
  the brand from a pasted website link or a plain-words description (never a
  hex code, color picker, or upload), previews it on a sample page, asks how
  the owner wants outputs delivered (visual artifacts, Word docs, markdown,
  Notion pages, Canva Docs, or best-for-the-skill), and saves both to the
  business profile. Runs inside smb-onboard on first setup and on its own
  after that. Use when the owner says "update my brand," "we rebranded,"
  "change my colors," "make the reports match our new look," "change how you
  give me reports," "I want Word docs instead," or anything else about the
  look or format of what the plugin hands them.
---

# Brand Style

The one place where the owner controls how everything looks and how it is
delivered. Set once during onboarding; changeable any time after with one
sentence.

## Step 1 — Show what is set now

Read the `## Business context` block. If any of Brand colors, Logo, or Output
preference is already set, play it back in plain words first: "Right now your
pages use a deep green and cream with your leaf logo, and you get visual
pages. What's changing?" An owner updating one thing should not have to
re-answer the rest.

If nothing is stored yet (first run, usually inside `smb-onboard`), skip
straight to capture.
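
A minimal sketch of this check. The onboarding checklist stores each field in
the block as one `- **Field:** value` line. The helper name
`read_brand_fields` is hypothetical.

```python
import re

# The fields this step plays back to the owner.
BRAND_FIELDS = ("Brand colors", "Logo", "Output preference")


def read_brand_fields(profile: str) -> dict[str, str]:
    """Hypothetical helper: return stored brand fields ({} means first run)."""
    # Take the text after the heading, up to the next "## " heading or the end.
    section = re.search(
        r"^## Business context[ \t]*\n(.*?)(?=^## |\Z)", profile, re.M | re.S
    )
    if section is None:
        return {}
    found = {}
    for line in section.group(1).splitlines():
        # One "- **Field:** value" line per field.
        match = re.match(r"- \*\*([^:]+):\*\*\s*(.*)", line)
        # Keep only brand fields that actually hold a value.
        if match and match.group(1) in BRAND_FIELDS and match.group(2).strip():
            found[match.group(1)] = match.group(2).strip()
    return found
```

An empty result means skip to capture; anything else gets played back.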

## Step 2 — Capture the brand, frictionlessly

Two paths, both costing the owner almost nothing:

- **A website link.** Fetch the site (WebFetch) and pull the logo URL,
  primary brand colors (from the CSS, theme, or social-preview image), and
  tagline. The owner does nothing but paste the link. Guidance is in
  [`../smb-onboard/reference/website-research.md`](../smb-onboard/reference/website-research.md).
- **A plain-words description.** "Forest green and cream," "navy and warm
  gray," "like a modern law firm." Translate the words to real colors
  yourself.
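
A rough sketch of the website path, assuming the page's raw HTML is
available. The class name `BrandHints`, the hint keys, and the "logo"
keyword match are hypothetical heuristics. It reads only `meta` and `img`
tags, so colors defined in CSS would need a separate pass.

```python
from html.parser import HTMLParser
from urllib.parse import urljoin


class BrandHints(HTMLParser):
    """Hypothetical helper: collect the first brand hint of each kind."""

    def __init__(self, page_url: str) -> None:
        super().__init__()
        self.page_url = page_url
        self.hints: dict[str, str] = {}

    def handle_starttag(self, tag, attrs):
        # Valueless attributes arrive as None; normalize them to "".
        attr = {name: value or "" for name, value in attrs}
        if tag == "meta" and attr.get("content"):
            key = attr.get("property") or attr.get("name")
            content = attr["content"]
            if key == "theme-color":
                self.hints.setdefault("color", content)
            elif key == "og:image":
                # Resolve relative paths against the pasted link.
                self.hints.setdefault("preview_image", urljoin(self.page_url, content))
            elif key in ("og:description", "description"):
                # Assumption: the description is a usable tagline candidate.
                self.hints.setdefault("tagline", content)
        elif tag == "img" and attr.get("src"):
            # Assumption: logo images say "logo" in their alt, class, or src.
            text = " ".join(attr.get(k, "") for k in ("alt", "class", "src"))
            if "logo" in text.lower():
                self.hints.setdefault("logo", urljoin(self.page_url, attr["src"]))


def brand_hints(page_url: str, html: str) -> dict[str, str]:
    """Parse fetched HTML and return whatever hints were found."""
    parser = BrandHints(page_url)
    parser.feed(html)
    parser.close()
    return parser.hints
```

Treat the hints as candidates only; the Step 3 preview is what confirms them.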

**Never ask for hex codes, color pickers, or file uploads.** Branding costs
one pasted link or one sentence, nothing more. "Skip" is always a valid
answer and means the clean house default.
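
A small sketch of the plain-words path and the "skip" rule. The lookup table
and `candidate_colors` are hypothetical. Forest green and navy use the CSS
named-color values; the cream and warm gray values are illustrative picks.

```python
from typing import Optional

# Hypothetical lookup; cream and warm gray are assumed values.
COLOR_WORDS = {
    "forest green": "#228B22",
    "cream": "#FFFDD0",
    "navy": "#000080",
    "warm gray": "#8B8580",
}


def candidate_colors(answer: str) -> Optional[list[str]]:
    """Return hex colors in the order mentioned, or None for the house default."""
    text = answer.strip().lower()
    if text.strip(".!") == "skip":
        return None
    # Pair each recognized color with its position so the first one named leads.
    hits = [(text.find(word), code) for word, code in COLOR_WORDS.items() if word in text]
    return [code for _, code in sorted(hits)]
```

A description with no color words, such as "like a modern law firm," returns
an empty list: choose the palette yourself rather than asking for codes.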

## Step 3 — Preview before saving

Render a small sample page as an HTML artifact in the house style
(`../../shared/artifact-style.md`) with the candidate brand applied. Include
a title, one stat tile, a short table, and a status pill so the owner sees the
look on real components, not a color swatch. Ask one question: "Match?"

If they ask for an adjustment ("darker green," "less cream"), apply it and
preview again. This loop is cheap; a wrong brand on every future page is not.
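
A minimal sketch of the sample page, assuming two six-digit hex colors and an
optional logo URL. `preview_page`, the class names, the styling, and the
sample figures are all placeholders; the real markup should follow
`artifact-style.md`.

```python
import re
from html import escape


def preview_page(business: str, primary: str, background: str, logo_url: str = "") -> str:
    """Hypothetical helper: build a sample page with the candidate brand."""
    # The colors are written into CSS, so accept only six-digit hex values.
    for color in (primary, background):
        if not re.fullmatch(r"#[0-9A-Fa-f]{6}", color):
            raise ValueError(f"not a hex color: {color!r}")
    logo = f'<img src="{escape(logo_url)}" alt="" height="40">' if logo_url else ""
    # Assumption: white text reads well on the primary color.
    # The figures below are placeholder sample data.
    return f"""<!doctype html>
<html lang="en">
<meta charset="utf-8">
<title>Brand preview</title>
<style>
  :root {{ --primary: {primary}; --background: {background}; }}
  body {{ background: var(--background); font-family: sans-serif; }}
  h1, .tile strong {{ color: var(--primary); }}
  th, .pill {{ background: var(--primary); color: #fff; padding: 4px 10px; }}
  .pill {{ border-radius: 999px; }}
</style>
{logo}<h1>{escape(business)}</h1>
<div class="tile">Sample stat <strong>12</strong></div>
<table><tr><th>Item</th><th>Count</th></tr><tr><td>Sample row</td><td>3</td></tr></table>
<span class="pill">Sample status</span>
</html>"""
```

Because the brand lives in two CSS variables, an adjustment is one more call
with a different color.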

## Step 4 — Ask how outputs should arrive

Offer these six options as a multiple-choice question (skip it if the owner
only came to change colors and the preference is already stored):

1. **Visual artifacts.** Styled pages viewed right here (the default).
2. **Word docs.** DOCX files to download.
3. **Markdown.** Plain .md files to download.
4. **Notion.** Pages created in their Notion workspace. Needs the Notion
   connector; ask where in the workspace the pages should land.
5. **Canva.** Canva Docs created in their Canva account. Needs the Canva
   connector. If it is connected, run `list-brand-kits` and ask once which
   brand kit to apply, or none. If it is not, the first skill that delivers
   to Canva asks instead.
6. **Best for the skill.** Each skill picks what fits its job.

Store the answer as exactly one of these values: `visual artifacts`, `docx`,
`md`, `notion`, `canva`, `best for skill`. If they pick Notion or Canva and
that connector is not connected, store the choice anyway, explain that
deliverables fall back to visual artifacts until it is connected, and offer
to help connect it.
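
A short sketch of the difference between what is stored and what is
delivered. The six values come from this step; `delivery_format` and the
`connected` set of connector names are hypothetical.

```python
# Menu number -> the exact value stored in the profile.
PREFERENCES = {
    1: "visual artifacts",
    2: "docx",
    3: "md",
    4: "notion",
    5: "canva",
    6: "best for skill",
}
NEEDS_CONNECTOR = {"notion", "canva"}


def delivery_format(stored: str, connected: set[str]) -> str:
    """Hypothetical helper: pick today's format without changing the stored one."""
    if stored not in PREFERENCES.values():
        raise ValueError(f"unknown output preference: {stored!r}")
    # Assumption: `connected` holds connector names matching the stored values.
    if stored in NEEDS_CONNECTOR and stored not in connected:
        return "visual artifacts"
    return stored
```

Applying the fallback at delivery time keeps the owner's choice intact, so it
takes effect as soon as the connector is connected.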

## Step 5 — Save, with approval

Show what will be stored: Website, Brand colors, Logo, Output preference,
and, when the preference is Canva, the Canva brand kit (name and id). Wait
for an explicit yes. Then update only those fields in the
`## Business context` block, using the exact field names in
[`../smb-onboard/reference/onboard-checklist.md`](../smb-onboard/reference/onboard-checklist.md).
Never touch the other fields, and never overwrite silently.
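
A minimal sketch of a save that respects these rules, using the onboarding
checklist's layout of one `- **Field:** value` line per field. `save_brand` is
hypothetical, and the field spellings below are taken from this step; check
them against the onboarding checklist.

```python
# The fields this step lists; the onboarding checklist holds the exact names.
EDITABLE = {"Website", "Brand colors", "Logo", "Output preference", "Canva brand kit"}


def save_brand(profile: str, updates: dict[str, str], approved: bool) -> str:
    """Hypothetical helper: return the profile with only brand fields changed."""
    if not approved:
        return profile  # No yes, no write.
    off_limits = set(updates) - EDITABLE
    if off_limits:
        raise ValueError(f"not brand fields: {sorted(off_limits)}")
    lines = profile.splitlines()
    # Raises ValueError if the block is missing.
    start = lines.index("## Business context") + 1
    end = next(
        (i for i in range(start, len(lines)) if lines[i].startswith("## ")),
        len(lines),
    )
    pending = dict(updates)
    for i in range(start, end):
        # One "- **Field:** value" line per field.
        field = lines[i][4:].split(":**", 1)[0]
        if lines[i].startswith("- **") and field in pending:
            lines[i] = f"- **{field}:** {pending.pop(field)}"
    # Add fields not stored yet after the block's last non-blank line.
    while end > start and not lines[end - 1].strip():
        end -= 1
    lines[end:end] = [f"- **{field}:** {value}" for field, value in pending.items()]
    return "\n".join(lines) + "\n"
```

The allow-list turns an attempt to edit any other field into an error instead
of a silent overwrite.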

Close with the effect, not the mechanics: "Done. Every page and document
from here on uses the new look."

## What not to do

- **Do not ask for hex codes, pickers, or uploads.** One link or one
  sentence, always.
- **Do not re-run the whole interview.** This skill changes look and
  delivery, nothing else. An owner who says "update my brand" is not
  signing up for onboarding again.
- **Do not save without the preview and the yes.** A brand applied to every
  future page deserves one confirmation.
- **Do not restyle old deliverables.** The change applies from now on;
  never claim past documents were updated.

## After the update

Give one line on what changed. The natural next step is seeing it live: offer
"Monday brief" (`/monday-brief`) or "how's the business doing?"
(`business-pulse`) so the first branded page arrives immediately. Make no
more than three offers, and never repeat one the owner declined this session.
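
A tiny sketch of the offer rule, assuming the session tracks declined offers
in a set. `next_offers` and its parameters are hypothetical.

```python
MAX_OFFERS = 3


def next_offers(candidates: list[str], declined: set[str]) -> list[str]:
    """Hypothetical helper: drop declined offers, then cap the list at three."""
    # Assumption: `declined` holds every offer turned down this session.
    return [offer for offer in candidates if offer not in declined][:MAX_OFFERS]
```

Filtering before capping means a declined offer never uses up one of the
three slots.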
