---
name: build-agent
description: >
  Turns a task the owner keeps doing by hand into a named, reusable skill they
  can trigger by name or put on a schedule. Watches them do it once or listens
  to them describe it, works out what varies and what stays fixed, writes the
  skill with approval checkpoints in the right places, registers it with the
  router, and shares it with the team. This is how a business gets a workflow
  nobody shipped for them. Use this whenever the owner describes something
  repetitive they wish were automatic, including phrasings like "I do this
  every week," "can you remember how to do this," "make this a thing I can just
  ask for," "build me an agent," "automate this for me," "turn this into a
  workflow," or "I want this to happen every Monday." Reach for it when they
  describe a routine, even without asking for automation.
---

# Build Agent

Turn something the owner does every week into something they ask for by name.

This is what keeps the plugin from having to ship every industry's workflow. No catalog can cover a septic contractor's permit routine or an insurance agency's carrier commission reconciliation. Those owners can build them.

## Step 1 — Watch it happen, or hear it described

There are two starting points, and the first is much better.

**Best: they just did it in this conversation.** If the owner has walked through the task with you (pulled the files, made the decisions, corrected you twice), that transcript is the specification. Extract the skill from it rather than re-interviewing them. The corrections they made are the most valuable part, because they encode judgment the owner would never have thought to state.

**Otherwise: they describe it.** Ask them to walk concretely through the last time they did it. Real specifics beat an abstract description every time: "last Tuesday I pulled the carrier file, matched it against what we'd booked, and chased six discrepancies" tells you more than "I reconcile commissions."

Read `reference/capture.md` for how to get a complete picture without an interrogation.

## Step 2 — Separate what varies from what stays fixed

This separation is what makes the skill reusable. A skill that hardcodes last Tuesday's specifics only works on last Tuesday.

For each part of the task, decide which of these it is:

- **Fixed** — the sequence, the sources, the output format, the rules
- **Varies** — dates, names, amounts, which file, which customer
- **Judgment** — the parts where the owner decides, which become approval gates

The corrections the owner made while walking through the task usually mark either a rule or a judgment point. When someone says "no, not that one, we skip anything under USD 50," that is a rule, and it is fixed. When they say "hmm, depends," that is judgment, and it becomes an approval gate.
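
A minimal sketch of the three-way split, using the carrier reconciliation as the task. The function name, the policy-ID-to-amount data shape, and the reading that the USD 50 rule applies to the size of the gap are all assumptions for illustration, not how any owner's files actually look.

```python
from decimal import Decimal

# Fixed: the owner's stated rule, "we skip anything under USD 50".
# Assumption: the threshold applies to the size of the discrepancy.
SKIP_UNDER_USD = Decimal("50")


def find_discrepancies(carrier_file, booked):
    """Hypothetical helper. Varies: both arguments change on every run.

    Assumed shape: each argument maps a policy ID to a Decimal amount.
    """
    to_review = []
    # Fixed: always compare every policy that appears on either side.
    for policy in sorted(carrier_file.keys() | booked.keys()):
        paid = carrier_file.get(policy)
        expected = booked.get(policy)
        if paid is None or expected is None:
            # One side is missing: report it as missing, never as zero.
            to_review.append((policy, None))
        elif abs(paid - expected) >= SKIP_UNDER_USD:
            to_review.append((policy, paid - expected))
    # Judgment: which of these to chase is left to the owner at a gate.
    return to_review
```

The rule is a constant, last Tuesday's numbers are arguments, and the function stops where the owner's decision starts.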

## Step 3 — Find the approval gates

Every step that sends, spends, publishes, or deletes needs a gate. So does every step where the owner hesitated.

Do not gate everything. A skill that asks permission nine times is worse than doing the task by hand. Gate the consequential and the ambiguous, and let the rest run.
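
The gating rule is small enough to sketch directly. The `Step` record, the action labels, and the sample steps below are hypothetical; only the four consequential verbs and the hesitation test come from this step.

```python
from dataclasses import dataclass

# The four kinds of action that always need approval.
CONSEQUENTIAL = {"send", "spend", "publish", "delete"}


@dataclass(frozen=True)
class Step:
    """Hypothetical record for one step of the captured task."""

    name: str
    action: str  # assumed label, e.g. "read", "compare", "send"
    owner_hesitated: bool = False


def needs_gate(step):
    """Gate the consequential and the ambiguous; let the rest run."""
    return step.action in CONSEQUENTIAL or step.owner_hesitated


# Hypothetical task: four steps, of which only two should ask permission.
steps = [
    Step("pull the carrier file", "read"),
    Step("match against bookings", "compare"),
    Step("pick which gaps to chase", "compare", owner_hesitated=True),
    Step("email the carrier", "send"),
]
gated = [step.name for step in steps if needs_gate(step)]
```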

Read `reference/skill_authoring.md` for where gates belong and how to phrase them.

## Step 4 — Write it

Produce a real skill in the same shape as everything else in this plugin: a `SKILL.md` with frontmatter and numbered steps, plus a `reference/` folder if the detail warrants it.

Requirements it must meet, same as every shipped skill:

- Name and folder match, lowercase with hyphens
- Description says what it does **and** when to trigger, in third person
- Has a real fallback for when a connector is missing
- Puts approval gates on anything consequential
- Never invents a number; missing data is reported as missing
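
The naming requirement and the presence of a description can be checked mechanically. This is a rough sketch, not a checker that ships with the plugin: `check_frontmatter` is hypothetical, it assumes `name:` is a single unquoted line, and it assumes digits are allowed in names.

```python
import re

# Assumption: lowercase words (digits allowed) joined by single hyphens.
NAME_PATTERN = re.compile(r"[a-z0-9]+(?:-[a-z0-9]+)*")


def check_frontmatter(folder, skill_md):
    """Hypothetical check. Returns a list of problems; empty means it passed."""
    lines = skill_md.splitlines()
    # Frontmatter must open on the first line and close on a later one.
    if not lines or lines[0] != "---" or "---" not in lines[1:]:
        return ["missing frontmatter"]
    header = lines[1:lines.index("---", 1)]

    problems = []
    # Assumption: the name is a plain, unquoted value on one line.
    names = [line.split(":", 1)[1].strip() for line in header if line.startswith("name:")]
    if not names:
        problems.append("missing name")
    else:
        if names[0] != folder:
            problems.append("name does not match folder")
        if not NAME_PATTERN.fullmatch(names[0]):
            problems.append("name is not lowercase with hyphens")
    if not any(line.startswith("description:") for line in header):
        problems.append("missing description")
    return problems
```

The rest of the list (trigger wording, fallbacks, gates, honest handling of missing data) still needs a read-through.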

**Write it in the owner's terms, not in generic business language.** If they call it "the carrier file," the skill says carrier file. A skill full of unfamiliar vocabulary is one they will not trust to run unattended.

## Step 5 — Test it on a real case, before they rely on it

Run the new skill against a case the owner already knows the answer to, ideally the exact one they walked through. Show its output next to what they got by hand.

This is the step that determines whether the skill gets used. An owner who has seen it reproduce a known-good result will schedule it. One who hasn't will run it manually and check it every time, which saves nothing.

If it doesn't match, fix the skill and run it again. Do not ask the owner to accept a near-miss.
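
One way to picture the side-by-side check, assuming both results can be reduced to label-and-value pairs. The helper name and the `"(missing)"` placeholder are hypothetical.

```python
MISSING = "(missing)"  # hypothetical placeholder for a line one side lacks


def side_by_side(by_hand, from_skill):
    """Hypothetical helper: return {label: (by_hand, from_skill)} for every mismatch."""
    mismatches = {}
    # Walk labels from both sides, so extra and dropped lines both surface.
    for label in sorted(by_hand.keys() | from_skill.keys()):
        expected = by_hand.get(label, MISSING)
        actual = from_skill.get(label, MISSING)
        # Exact comparison, no tolerance: a near-miss counts as a failure.
        if expected != actual:
            mismatches[label] = (expected, actual)
    return mismatches
```

An empty result is the only pass. Anything else goes back into the skill as a fix.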

## Step 6 — Register and set the cadence

Add it to `smb-router` so plain-English requests reach it, and record the trigger phrases the owner actually uses.

If it is a recurring task, offer to schedule it. Scheduling is what converts "a skill I could run" into "something that happens without me," which is the outcome they wanted.

## Step 7 — Share it, with approval

Offer to share with the team. Say what sharing means: who gets it, what data it can reach, and what it can do unattended.

**Be specific about the risk when a skill sends, spends, or writes.** A skill that emails customers, running for someone who did not build it and does not know its assumptions, is a real hazard. Recommend draft-only for shared skills that send anything.
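
A sketch of what the owner should see before approving a share. The field names and action labels are assumptions for illustration, not a sharing API the plugin exposes.

```python
# Actions whose risk must be spelled out before sharing.
RISKY = {"send", "spend", "write"}


def sharing_summary(recipients, data_sources, actions):
    """Hypothetical summary shown to the owner before they approve a share."""
    return {
        "who_gets_it": sorted(recipients),
        "data_it_can_reach": sorted(data_sources),
        "risks_to_explain": sorted(RISKY & set(actions)),
        # A shared skill that sends anything should be recommended as draft-only.
        "recommend_draft_only": "send" in actions,
    }
```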

## What not to do

- **Do not re-interview about a task they just walked through.** The transcript is the spec.
- **Do not hardcode the example.** Names, dates, and amounts vary; the sequence does not.
- **Do not gate every step.** Nine approvals are worse than doing it by hand.
- **Do not skip the test run.** An untested skill gets checked manually forever, which saves nothing.
- **Do not write it in generic business language.** Use their words, or they won't trust it.
- **Do not build something that sends or spends without approval gates.** Ever, regardless of what the owner asks for.

## After the build

The owner now has a named skill they can trigger or schedule. If the new skill needed a tool that isn't connected, "connect to my ERP" (`build-connector`) is the natural next step, because it turns the missing system into a working source. Also nearby: "brief me" to fold the new output into the daily picture, and "Monday brief" if the skill should feed the weekly one. Offer at most three, and skip any offer the owner already declined this session.

## Reference files

- `reference/capture.md` — getting a complete picture of the task without an interrogation
- `reference/skill_authoring.md` — the structure, frontmatter, and where approval gates belong
- `reference/gotchas.md` — the failure modes that produce a skill nobody uses
