# Capturing the Task

The goal is a complete picture of the task without an interrogation. Owners abandon the capture halfway through if it feels like filling in a form.

---

## Best case: they just did it

If the task was walked through in this conversation, the transcript is the specification. Do not start over with questions.

Extract:

- **The sequence** — what happened, in order
- **The sources** — every file, system, or place data came from
- **The decisions** — every point where a judgment was made
- **The corrections** — everywhere the owner said "no, actually"

**The corrections are the most valuable part.** They encode rules the owner would never have thought to state, because those rules are obvious to them. "No, skip anything under USD 50" is a business rule that would not have surfaced in any interview.

Then confirm the shape in one pass rather than many:

```
Here's what I think this is:

  1. Pull the carrier commission file from the monthly email
  2. Match each line against what's booked in the CRM
  3. Flag anything off by more than USD 5
  4. Draft a chase email per discrepancy, one per carrier
  5. You review and send

Rules I picked up: skip anything under USD 50. Anything over USD 500 you want to
look at yourself before it's chased.

Right?
```

One block, one question.
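
Writing the confirmed rules out as logic is a quick way to check whether the capture is complete. This is a minimal sketch of the matching, flagging, and grouping steps above. The `triage` function, the field names (`ref`, `carrier`, `paid`), and the sample data are hypothetical. It also makes two assumptions the owner did not state: the USD 50 and USD 500 rules apply to the booked amount rather than to the gap, and a line with no CRM match goes to the owner.

```python
from decimal import Decimal

TOLERANCE = Decimal("5")       # flag only if off by more than USD 5
SKIP_BELOW = Decimal("50")     # skip anything under USD 50
REVIEW_ABOVE = Decimal("500")  # owner looks at anything over USD 500


def triage(lines, booked):
    """Hypothetical helper: return (lines to chase per carrier, lines for owner review)."""
    chase, review = {}, []
    for line in lines:
        expected = booked.get(line["ref"])
        if expected is None:
            # Assumption: a line with no CRM match goes to the owner.
            review.append(line)
            continue
        # Assumption: the 50 and 500 thresholds apply to the booked amount.
        if expected < SKIP_BELOW:
            continue
        if abs(line["paid"] - expected) <= TOLERANCE:
            continue
        if expected > REVIEW_ABOVE:
            review.append(line)
        else:
            # Group by carrier so each carrier gets a single draft email.
            chase.setdefault(line["carrier"], []).append(line)
    return chase, review


# Hypothetical sample data.
booked = {"P1": Decimal("40"), "P2": Decimal("200"),
          "P3": Decimal("200"), "P4": Decimal("900")}
lines = [
    {"ref": "P1", "carrier": "A", "paid": Decimal("20")},   # under 50: skipped
    {"ref": "P2", "carrier": "A", "paid": Decimal("197")},  # within tolerance
    {"ref": "P3", "carrier": "A", "paid": Decimal("150")},  # chased
    {"ref": "P4", "carrier": "B", "paid": Decimal("800")},  # over 500: review
    {"ref": "P5", "carrier": "B", "paid": Decimal("75")},   # no match: review
]
chase, review = triage(lines, booked)
print({c: [item["ref"] for item in items] for c, items in chase.items()})  # {'A': ['P3']}
print([item["ref"] for item in review])  # ['P4', 'P5']
```

Each assumption the sketch is forced to make marks a gap in the capture, and is worth confirming with the owner.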

---

## Otherwise: ask about the last time

An abstract description produces an abstract skill. Anchor to a specific instance:

```
Walk me through the last time you did this. What did you open first?
```

Then follow the actual sequence. Ask what happened next, not what usually happens.

The questions that produce the most useful answers:

- What did you open first?
- Where did that number come from?
- What would make you stop and think here?
- What went wrong the last time this went badly?
- What would you never want this to do on its own?

**The last two matter most.** The failure mode and the hard limit are what turn a fragile automation into one the owner will let run unattended.
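
One way to picture the hard limit is as a gate in front of each step. This is a minimal sketch, assuming the owner answered the last question with "never send an email without me". The `run_step` function, the `NEVER_UNATTENDED` set, and the action names are hypothetical.

```python
# Hypothetical: the owner's answer to "what would you never want this to do on its own?"
NEVER_UNATTENDED = {"send_email"}


def run_step(action, perform, approved=False):
    """Hypothetical gate: hold a restricted action unless the owner approved it."""
    if action in NEVER_UNATTENDED and not approved:
        return "held for owner"
    perform()
    return "done"


log = []
print(run_step("draft_email", lambda: log.append("drafted")))           # done
print(run_step("send_email", lambda: log.append("sent")))               # held for owner
print(run_step("send_email", lambda: log.append("sent"), approved=True))  # done
print(log)  # ['drafted', 'sent']
```

The default is to hold, so a forgotten approval stops the action instead of letting it through.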

---

## What to capture: checklist

```
Task:        <what the owner calls it>
Trigger:     <what makes them do it — a date, an email, a request>
Frequency:   <weekly, monthly, ad hoc>
Sources:     <every system, file, or inbox involved>
Sequence:    <steps, in order>
Rules:       <thresholds, exclusions, exceptions>
Judgment:    <points where the owner decides rather than follows a rule>
Output:      <what exists at the end, and who sees it>
Never:       <what it must not do on its own>
Time:        <how long it takes by hand — this is the ROI number>
```

Ask for the Time line explicitly, and record the answer. "Two hours every Monday" is what the owner will repeat when someone asks whether the skill was worth building.
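
The checklist can also be treated as a record, which shows what is still blank and turns the Time line into a yearly figure. This is a minimal sketch: the `Capture` class, its methods, and the sample task are hypothetical, and it assumes 52 weekly or 12 monthly runs a year with no weeks off.

```python
from dataclasses import dataclass, field, fields
from typing import Optional

# Assumption: no skipped runs. Ad hoc tasks have no fixed yearly count.
RUNS_PER_YEAR = {"weekly": 52, "monthly": 12}


@dataclass
class Capture:
    """Hypothetical record with one field per checklist line."""
    task: str = ""
    trigger: str = ""
    frequency: str = ""
    sources: list = field(default_factory=list)
    sequence: list = field(default_factory=list)
    rules: list = field(default_factory=list)
    judgment: list = field(default_factory=list)
    output: str = ""
    never: list = field(default_factory=list)
    hours_per_run: Optional[float] = None  # the Time line

    def missing(self):
        """Names of the fields that are still empty, in checklist order."""
        return [f.name for f in fields(self) if not getattr(self, f.name)]

    def hours_per_year(self):
        """Hours spent by hand per year, or None if that cannot be computed."""
        runs = RUNS_PER_YEAR.get(self.frequency)
        if runs is None or self.hours_per_run is None:
            return None
        return runs * self.hours_per_run


# Hypothetical partial capture: "two hours every Monday".
capture = Capture(task="Monday report", trigger="every Monday",
                  frequency="weekly", hours_per_run=2)
print(capture.hours_per_year())  # 104
print(capture.missing())
# ['sources', 'sequence', 'rules', 'judgment', 'output', 'never']
```

The yearly figure is time spent by hand, so it is an upper bound on the saving: any review the owner still does comes off it.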

---

## How much to ask

Three to five questions, maximum, before showing a draft.

An owner who wanted to save two hours a week will not spend forty minutes specifying a skill. Get to a draft fast — a wrong draft is easier to correct than a blank page, and the correction produces better information than the question would have.

```
That's enough to build a first version. Let me draft it and you tell me what's
wrong — faster than me guessing at more questions.
```

---

## When the task is too big

Some described tasks are really four tasks. "Manage my whole month-end" is not one skill.

Say so, and propose the split:

```
That's really three things: reconciling the accounts, chasing the gaps, and
writing the summary. Building it as one skill means it breaks in ways that are
hard to find.

Want to start with the reconciliation? It's the part that takes longest, and
the other two get easier once it exists.
```

Start with the piece that takes the most time by hand. Momentum matters more than completeness here — an owner with one working skill builds three more.

---

## When the task shouldn't be a skill

Sometimes the honest answer is that a shipped skill already covers it, or that the task varies too much to automate.

Say so plainly:

```
This is close to what `invoice-chase` already does. Want me to look at whether
it covers your case before we build something new?
```

Or:

```
Every one of these seems to go differently. I could build something that
handles the common shape, but you'd still review each one — which is most of
the work. Worth it, or would a checklist serve you better?
```

Building an unnecessary skill costs the owner trust when it fails, and it clutters the router for every future request.
