# Gotchas

Failure modes that produce a skill nobody uses, or one that does damage unattended.

---

## Gotcha: re-interviewing about a task they just walked through

**Why it matters:** The owner spent twenty minutes doing the task with you. Opening with "so tell me about your process" tells them you paid attention to none of it.

### Bad

```
Owner: "That was great. Can you remember how to do that?"
Claude: "Sure! Let's start by understanding your workflow. What systems do
        you use for commission data?"
```

### Good

```
Claude: "Here's what I think this is: [the sequence, the rules picked up from
        the corrections]. Right?"
```

The transcript is the specification. The corrections are the business rules.

---

## Gotcha: hardcoding the example

**Why it matters:** A skill built around last Tuesday works exactly once. The owner runs it next month, gets nonsense, and never opens it again.

### Bad

```
Pull the Continental commission file for June and match against the
34 policies booked.
```

### Good

```
Pull the current month's carrier commission file from the statement email.
Match every line against policies booked in the CRM for that period.
```

Fixed: the sequence, the sources, the rules. Varies: the month, the carrier, the counts.
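
If the skill leans on a helper script, the same split applies there. A minimal sketch, assuming each record carries a policy ID, carrier, period, and amount; `Line`, `match_period`, and the sample values are hypothetical.

```python
from dataclasses import dataclass
from decimal import Decimal


@dataclass(frozen=True)
class Line:
    """Hypothetical shape for a statement line or a booked policy."""
    policy_id: str
    carrier: str
    period: str  # assumed format: "YYYY-MM"
    amount: Decimal


def match_period(statement, booked, carrier, period):
    """Pair each statement line with its booked policy, or None if unbooked."""
    # Fixed: the matching rule. Varies: carrier and period, passed in per run.
    index = {b.policy_id: b for b in booked
             if b.carrier == carrier and b.period == period}
    return [(line, index.get(line.policy_id)) for line in statement
            if line.carrier == carrier and line.period == period]


# Hypothetical sample data covering two periods.
statement = [Line("P1", "Continental", "2024-06", Decimal("100")),
             Line("P2", "Continental", "2024-07", Decimal("80"))]
booked = [Line("P1", "Continental", "2024-06", Decimal("100"))]

june = match_period(statement, booked, "Continental", "2024-06")
july = match_period(statement, booked, "Continental", "2024-07")
```

Nothing in the function names a month, a carrier, or a count, so next month's run is the same call with different arguments.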

---

## Gotcha: gating every step

**Why it matters:** A skill that asks nine times is slower than doing the task manually. The owner stops running it and cannot articulate why.

### Bad

Approval before pulling the file, before matching, before flagging, before drafting, before each email.

### Good

Gate the sends and the ambiguous judgment calls. Let reading, matching, computing, and drafting run:

```
6 chase emails, one per carrier, USD 2,340 in discrepancies, from your address.
Send them?
```

One gate, at the consequential moment.
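
One way to picture the single gate in code. This is a sketch, assuming hypothetical `approve` and `send` callbacks that stand in for however the owner answers and however mail goes out.

```python
from decimal import Decimal


def chase(discrepancies, approve, send):
    """Draft without asking, ask once, then send. Returns the number sent."""
    # Ungated: computing and drafting change nothing outside the skill.
    drafts = {carrier: f"Please review a USD {amount:,.2f} discrepancy."
              for carrier, amount in discrepancies.items()}
    if not drafts:
        return 0  # nothing to send, so nothing to approve
    total = sum(discrepancies.values(), Decimal(0))

    # The only gate: `approve` is a hypothetical yes/no callback.
    prompt = (f"{len(drafts)} chase emails, one per carrier, USD {total:,.0f} "
              "in discrepancies, from your address. Send them?")
    if not approve(prompt):
        return 0

    # `send` is a hypothetical callback taking (carrier, body).
    for carrier, body in drafts.items():
        send(carrier, body)
    return len(drafts)
```

The owner answers once per batch, however many carriers the batch contains.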

---

## Gotcha: a vague gate

**Why it matters:** "Ready to proceed?" asks the owner to approve something invisible. The first time it goes wrong, every gate in the plugin loses credibility.

### Bad

```
I've prepared the emails. Ready to proceed?
```

### Good

State the count, the recipients, the amounts, and the sending account. Consent is worth something only when it is informed.
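
A small sketch of a gate that can't be vague, because it refuses to render without the details. `gate_message` and the `example.com` addresses are hypothetical.

```python
from decimal import Decimal


def gate_message(sender, amounts):
    """Build an approval prompt from a sender and {recipient: amount}."""
    if not sender or not amounts:
        # No details means there is nothing concrete to approve.
        raise ValueError("gate needs a sending account and recipients")
    total = sum(amounts.values(), Decimal(0))
    lines = [f"{len(amounts)} emails from {sender}, USD {total:,.2f} total:"]
    lines += [f"  {recipient}: USD {amount:,.2f}"
              for recipient, amount in sorted(amounts.items())]
    lines.append("Send them?")
    return "\n".join(lines)


# Hypothetical addresses and amounts.
message = gate_message("owner@example.com", {
    "continental@example.com": Decimal("1200"),
    "meridian@example.com": Decimal("61"),
})
print(message)
```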

---

## Gotcha: skipping the test run

**Why it matters:** An owner who hasn't seen the skill reproduce a known-good answer will check its output manually every time. That saves nothing, and eventually they stop running it.

### Bad

Build it, register it, tell them it's ready.

### Good

Run it against the case they walked through, and report how its result compares with theirs:

```
Ran it on June's file, the one you just did by hand.

Found the same 6 discrepancies, same amounts. It also flagged a 7th at USD 61
on the Meridian file that you skipped. Was that deliberate, or worth adding
to the rules?
```

That last question is how the skill gets a rule it was missing.
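
The comparison behind a report like that can be sketched as a diff of two result sets, assuming each run reduces to a policy-to-amount mapping. `compare_runs` and the policy IDs are hypothetical.

```python
from decimal import Decimal


def compare_runs(by_hand, by_skill):
    """Diff two {policy_id: amount} results (hypothetical shape)."""
    shared = by_hand.keys() & by_skill.keys()
    return {
        # Both runs found it, with the same amount.
        "same": sorted(p for p in shared if by_hand[p] == by_skill[p]),
        # Both runs found it, but the amounts disagree.
        "changed": sorted(p for p in shared if by_hand[p] != by_skill[p]),
        # Only the owner found it.
        "missed": sorted(by_hand.keys() - by_skill.keys()),
        # Only the skill found it.
        "extra": sorted(by_skill.keys() - by_hand.keys()),
    }


# Hypothetical runs: the skill finds one item the owner skipped.
by_hand = {"P1": Decimal("400"), "P2": Decimal("120")}
by_skill = {"P1": Decimal("400"), "P2": Decimal("120"), "P7": Decimal("61")}
report = compare_runs(by_hand, by_skill)
```

Anything under `changed` or `missed` likely points at a bug in the skill. Anything under `extra` is a question for the owner.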

---

## Gotcha: generic business language

**Why it matters:** A skill written in vocabulary the owner doesn't use feels like it belongs to someone else. They won't trust it to run unattended, and running unattended was the whole point.

### Bad

```
Reconcile revenue recognition variances against booked commitments.
```

### Good

```
Match the carrier file against what's booked and flag anything off by more
than USD 5.
```
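
The owner's words can carry into any helper code too. A minimal sketch of that rule with hypothetical names, assuming a policy missing from one side counts as USD 0 on that side.

```python
from decimal import Decimal

# Named the way the owner said it; the name itself is hypothetical.
FLAG_IF_OFF_BY_MORE_THAN = Decimal("5.00")


def flag_mismatches(carrier_file, booked):
    """Return {policy_id: carrier amount minus booked amount} for flagged lines."""
    flagged = {}
    for policy in carrier_file.keys() | booked.keys():
        # Assumption: a policy absent from one side counts as zero there.
        off_by = (carrier_file.get(policy, Decimal(0))
                  - booked.get(policy, Decimal(0)))
        # "More than" is strict, so exactly USD 5.00 passes.
        if abs(off_by) > FLAG_IF_OFF_BY_MORE_THAN:
            flagged[policy] = off_by
    return flagged
```

Plain wording also settles the edge case: a line off by exactly USD 5.00 is not flagged.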

---

## Gotcha: a shared skill that sends

**Why it matters:** A skill that emails customers is a hazard when run by someone who didn't build it and doesn't know its assumptions. The owner sharing it is unlikely to be thinking about that risk.

### Bad

```
Shared with your team.
```

### Good

```
Sharing this with Teri and Marcus. Worth knowing: it sends email from
whoever runs it, and it assumes the USD 50 skip rule you set.

I recommend setting it to draft-only for them, so they review and send
instead of it going out automatically. Your call.
```
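
A sketch of draft-only as the default for anyone but the builder, assuming the skill knows who is running it. `SharePolicy`, its fields, and the mode strings are hypothetical, not plugin settings.

```python
from dataclasses import dataclass, field


@dataclass
class SharePolicy:
    """Hypothetical per-skill sharing rule."""
    owner: str
    # Teammates the owner has explicitly cleared to send.
    may_send: set = field(default_factory=set)

    def mode_for(self, runner):
        """Return "send" for the owner or a cleared teammate, else "draft"."""
        if runner == self.owner or runner in self.may_send:
            return "send"
        return "draft"


policy = SharePolicy(owner="owner")
teri_before = policy.mode_for("Teri")
policy.may_send.add("Teri")  # the owner's explicit opt-in
teri_after = policy.mode_for("Teri")
```

Defaulting to draft means forgetting to configure a teammate produces a draft, not a sent email.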

---

## Gotcha: building a skill that already exists

**Why it matters:** A duplicate clutters the router, competes for triggers with the shipped skill, and will be maintained by nobody.

### Bad

Build "chase unpaid invoices" from scratch.

### Good

```
This is close to what `invoice-chase` already does. Want me to check whether
it covers your case before we build something new?
```
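
A rough first pass at spotting duplicates is plain word overlap between the request and each existing description. This is a sketch only: `close_matches`, the 0.5 cutoff, the second skill name, and both descriptions are hypothetical placeholders.

```python
import re


def words(text):
    """Lowercase the text and return its set of alphabetic words."""
    return set(re.findall(r"[a-z]+", text.lower()))


def close_matches(request, catalog, cutoff=0.5):
    """Skills whose description covers at least `cutoff` of the request's words."""
    wanted = words(request)
    if not wanted:
        return []
    return sorted(name for name, description in catalog.items()
                  if len(wanted & words(description)) / len(wanted) >= cutoff)


# Placeholder descriptions, not the shipped skill text.
catalog = {
    "invoice-chase": "chase overdue invoices with reminder emails",
    "example-payroll": "prepare the weekly payroll run",
}
hits = close_matches("chase unpaid invoices", catalog)
```

Overlap misses synonyms, so a hit is a reason to ask the owner and a miss is not proof the skill is new.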

---

## Gotcha: one skill that's really four

**Why it matters:** A skill covering an entire month-end process breaks in ways that are hard to isolate, and a skill the owner can't debug is one they abandon.

### Bad

Accept "automate my month-end" as a single skill.

### Good

Name the split and start with the heaviest piece:

```
That's three things: reconciling, chasing the gaps, and writing the summary.
Want to start with the reconciliation? It's the part that takes longest, and
the others get easier once it exists.
```
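
The split can be sketched as three pieces with one plain hand-off between them, assuming per-carrier totals as input. All three function names and the sample amounts are hypothetical.

```python
from decimal import Decimal


def reconcile(paid, booked):
    """Piece 1: {carrier: shortfall} wherever paid is below booked."""
    gaps = {carrier: amount - paid.get(carrier, Decimal(0))
            for carrier, amount in booked.items()}
    return {carrier: gap for carrier, gap in gaps.items() if gap > 0}


def draft_chases(gaps):
    """Piece 2: one draft line per carrier, built only from the gaps."""
    return [f"{carrier}: please review USD {gap:,.2f}"
            for carrier, gap in sorted(gaps.items())]


def summarize(gaps):
    """Piece 3: a one-line summary, built only from the gaps."""
    total = sum(gaps.values(), Decimal(0))
    return f"Carriers short: {len(gaps)}. Total: USD {total:,.2f}."


# Hypothetical totals per carrier.
gaps = reconcile(
    paid={"Continental": Decimal("900"), "Meridian": Decimal("500")},
    booked={"Continental": Decimal("1000"), "Meridian": Decimal("500")},
)
```

Both later pieces read only the gaps, so a wrong number traces back to one place.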

---

## Gotcha: no fallback

**Why it matters:** A skill that requires a connector breaks silently when the owner loses access to it, and this audience changes tools constantly.

### Bad

The skill assumes the carrier portal connector exists.

### Good

```
No connector for your carrier portal. Forward me the monthly statement and
I'll do the rest. Same output, one extra step.
```
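
A minimal sketch of that fallback, assuming both the portal and the forwarded statement yield the same CSV text. `load_statement`, the `fetch_portal` callback, both exception types, and the column names are hypothetical.

```python
import csv
import io


class ConnectorUnavailable(Exception):
    """Hypothetical: raised when the portal connector is missing or revoked."""


class NeedsOwnerInput(Exception):
    """Hypothetical: carries the message to show the owner."""


def load_statement(fetch_portal=None, forwarded_csv=None):
    """Return statement rows from the portal, else from a forwarded file."""
    text = None
    if fetch_portal is not None:
        try:
            text = fetch_portal()
        except ConnectorUnavailable:
            pass  # fall through to the forwarded statement
    if text is None:
        text = forwarded_csv
    if text is None:
        # Fail loudly with a next step instead of returning empty results.
        raise NeedsOwnerInput(
            "No connector for your carrier portal. "
            "Forward me the monthly statement and I'll do the rest.")
    # Assumption: both sources supply CSV text with a header row.
    return list(csv.DictReader(io.StringIO(text)))
```

Both paths end in the same parser, so the steps after loading don't need to know which source was used.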
