# Skill Authoring

This is the structure a built skill must follow to behave like every other skill in this plugin.

---

## Shape

```
skills/<name>/
  SKILL.md              required — frontmatter plus numbered steps
  reference/            optional — detail that loads on demand
    <topic>.md
```

Do not add a `tests/` directory. This plugin doesn't use one, and a link to a directory that doesn't exist is a broken reference.
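
These layout rules are mechanical enough to check with a script. A minimal sketch, assuming links in `SKILL.md` are inline markdown links resolved relative to the skill folder; `check_shape` is a hypothetical helper, not part of the plugin:

```python
import re
from pathlib import Path

# Assumption: inline markdown links only. Captures the target up to any #anchor.
LINK = re.compile(r"\]\(([^)#\s]+)[^)]*\)")


def check_shape(skill_dir: Path) -> list[str]:
    """Hypothetical helper: list layout problems for one skills/<name>/ folder."""
    skill_md = skill_dir / "SKILL.md"
    if not skill_md.is_file():
        return ["SKILL.md is missing"]

    problems = []
    if (skill_dir / "tests").exists():
        problems.append("tests/ directory present")

    for target in LINK.findall(skill_md.read_text(encoding="utf-8")):
        if "://" in target or target.startswith("mailto:"):
            continue  # external links are out of scope for a layout check
        if not (skill_dir / target).exists():
            problems.append(f"broken link: {target}")
    return problems
```

An empty list means the folder passes.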

---

## Frontmatter

```yaml
---
name: <matches the folder exactly — lowercase, hyphens, no underscores>
description: >
  <What it does, then when to trigger it. Third person. One paragraph.>
allowed-tools: Read, WebFetch
---
```

`allowed-tools` pre-approves tools; it does not grant new ones. Declare only what the skill's steps use — `Read, WebFetch` covers a skill that reads files and fetches pages. Never add `Bash` to a skill that does not run a shell command.

Only these fields are safe: `name`, `description`, `allowed-tools`, `license`, `metadata`, `compatibility`, `version`. Any other field risks the parser rejecting the frontmatter.
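
A rough pre-flight check for the field list and the `name` rule might look like this. It is a line scan, not a YAML parser: it assumes top-level keys start in column 0 with unquoted values, and that digits are allowed in names. `check_frontmatter` is a hypothetical name.

```python
import re

SAFE_FIELDS = {"name", "description", "allowed-tools", "license",
               "metadata", "compatibility", "version"}

# Lowercase words joined by hyphens. Assumption: digits are acceptable.
VALID_NAME = re.compile(r"[a-z0-9]+(-[a-z0-9]+)*")
TOP_LEVEL_KEY = re.compile(r"([A-Za-z][\w-]*):\s*(.*)")


def check_frontmatter(text: str, folder: str) -> list[str]:
    """Hypothetical helper: list unsafe fields and naming problems."""
    lines = text.splitlines()
    if not lines or lines[0] != "---" or "---" not in lines[1:]:
        return ["no frontmatter block"]

    fields = {}
    for line in lines[1:lines.index("---", 1)]:
        # Indented lines (such as a folded description) never match here.
        match = TOP_LEVEL_KEY.match(line)
        if match:
            fields[match.group(1)] = match.group(2).strip()

    problems = [f"unsafe field: {key}" for key in fields if key not in SAFE_FIELDS]
    name = fields.get("name", "")
    if name != folder:
        problems.append("name does not match folder")
    if not VALID_NAME.fullmatch(name):
        problems.append("name must be lowercase with hyphens")
    return problems
```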

**Two patterns break Cowork's YAML parser.** Avoid both:

- A description containing both square brackets and pipes. Write usage in prose instead.
- A bold-wrapped placeholder — double asterisks around a square-bracketed word — especially inside a fenced code block. Use plain angle brackets for placeholders instead.
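
Both patterns can be caught before the file ships. The sketch below matches them as described above and does not reproduce Cowork's parser; `parser_hazards` is hypothetical and assumes the description text has already been extracted.

```python
import re

# Double asterisks wrapped around a square-bracketed word on one line.
BOLD_PLACEHOLDER = re.compile(r"\*\*\[[^\]\n]+\]\*\*")


def parser_hazards(description: str, full_text: str) -> list[str]:
    """Hypothetical helper: flag the two patterns known to break parsing."""
    hazards = []
    has_bracket = "[" in description or "]" in description
    if has_bracket and "|" in description:
        hazards.append("description mixes square brackets and pipes")
    # Scan the whole file so fenced code blocks are covered too.
    if BOLD_PLACEHOLDER.search(full_text):
        hazards.append("bold-wrapped placeholder")
    return hazards
```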

---

## The description is the trigger

The description is the only thing that decides whether the skill fires. Getting it right matters more than anything in the body.

It needs both halves:

- **What it does** — concrete, third person
- **When to trigger** — the actual phrases the owner uses

Use the owner's real words. If they say "the carrier file," the description says carrier file. Generic phrasing means the skill sits there unused while the owner does the task by hand.

Lean toward over-triggering. A skill that fires when it wasn't needed costs one sentence. A skill that stays silent when it was needed costs the owner their afternoon, and they conclude the whole thing doesn't work.

```
Bad:  Reconciles commission data.

Good: Matches the monthly carrier commission file against what's booked in
      the CRM, flags anything off by more than USD 5, and drafts a chase email
      per carrier. Use whenever the owner mentions commissions, the carrier
      file, reconciling what they're owed, or says the monthly statement
      came in.
```
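
One way to test a draft is to list the phrases the owner actually said and see which ones the description leaves out. A literal match is only a crude proxy for whether the skill fires, and `missing_phrases` is a hypothetical helper:

```python
def missing_phrases(description: str, owner_phrases: list[str]) -> list[str]:
    """Hypothetical helper: return owner phrases absent from the description."""
    # Collapse line wraps so a phrase split across lines still matches.
    flat = " ".join(description.lower().split())
    return [phrase for phrase in owner_phrases if phrase.lower() not in flat]


# Phrases taken from the good example above.
phrases = ["commissions", "carrier file", "monthly statement"]
print(missing_phrases("Reconciles commission data.", phrases))
# ['commissions', 'carrier file', 'monthly statement']
```

The bad description misses all three phrases; the good one contains each of them.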

---

## Body structure

Use numbered steps, matching the rest of the plugin:

```markdown
# <Skill Name>

<One or two lines on what this is for and why it matters.>

## Step 1 — <verb phrase>

<What to do. Explain why where the reason isn't obvious.>

## Step 2 — <verb phrase>

...

## What not to do

- **<The mistake>** — <why it matters>

## Reference files

- `reference/<file>.md` — <what's in it and when to read it>
```

Keep the body under about 125 lines. Detail goes into `reference/`, which loads only when needed.
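
A sketch of checking a body against the template, assuming step headings use the exact form shown above and treating 125 as a soft limit. `check_body` is a hypothetical name.

```python
import re

# Matches the template's step headings; \u2014 is the dash after the number.
STEP = re.compile(r"^## Step (\d+) \u2014 ", re.MULTILINE)
SOFT_LINE_LIMIT = 125


def check_body(body: str) -> list[str]:
    """Hypothetical helper: list departures from the body template."""
    problems = []
    steps = [int(number) for number in STEP.findall(body)]
    if not steps:
        problems.append("no numbered steps")
    elif steps != list(range(1, len(steps) + 1)):
        problems.append("steps are not numbered 1, 2, 3 in order")

    if "## What not to do" not in body:
        problems.append("missing 'What not to do' section")
    if len(body.splitlines()) > SOFT_LINE_LIMIT:
        problems.append("too long: move detail into reference/")
    return problems
```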

**Explain the reasoning.** A skill that says "always check X" gets followed literally and breaks on the edge case. One that says "check X, because Y happens otherwise" gets handled sensibly when the situation is slightly different.

---

## Where approval gates belong

Gate anything that:

- **Sends** — email, message, invoice, anything a third party sees
- **Spends** — orders, payments, ad budget
- **Publishes** — posts, listings, public content
- **Deletes or overwrites** — anything not recoverable
- **Commits** — dates, prices, scope

Do not gate reading, computing, drafting, or internal file creation.
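
The rule reduces to a set test: tag each step with its effects, and gate it if any effect is on the list. The effect labels, step names, and `needs_gate` below are illustrative assumptions, not a plugin format.

```python
# Assumption: these labels mirror the list above; the plugin defines no such tags.
GATED_EFFECTS = {"sends", "spends", "publishes", "deletes", "overwrites", "commits"}


def needs_gate(effects: set[str]) -> bool:
    """Hypothetical helper: True if any effect of a step requires approval."""
    return bool(effects & GATED_EFFECTS)


# Hypothetical steps for a commission skill.
steps = {
    "read carrier file": {"reads"},
    "compute discrepancies": {"computes"},
    "draft chase emails": {"drafts"},
    "send chase emails": {"sends"},
}
print([name for name, effects in steps.items() if needs_gate(effects)])
# ['send chase emails']
```

Drafting and sending are separate steps here, so the owner sees the draft before the gate.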

A gate states what will happen before asking:

```
Good: 6 chase emails, one per carrier, totaling USD 2,340 in discrepancies,
      from your address. Send them?

Bad:  Ready to proceed?
```

The bad version asks the owner to approve something they can't see. That is a rubber stamp, not consent, and the first time it goes wrong they stop trusting every gate in the plugin.
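
Building the gate text from the pending actions keeps the count and total in step with what will actually go out. A minimal sketch, assuming one draft per carrier keyed by carrier name; `gate_prompt`, `approved`, and the accepted replies are hypothetical.

```python
from decimal import Decimal


def gate_prompt(discrepancies: dict[str, Decimal]) -> str:
    """Hypothetical helper: state count, total, and sender before asking."""
    total = sum(discrepancies.values(), Decimal("0"))
    return (f"{len(discrepancies)} chase emails, one per carrier, totaling "
            f"USD {total:,} in discrepancies, from your address. Send them?")


def approved(reply: str) -> bool:
    """Hypothetical helper: anything short of an explicit yes counts as no."""
    # Assumption: this set of accepted replies is illustrative.
    return reply.strip().lower() in {"yes", "y", "send them"}
```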

**Three to five gates in a skill is healthy.** At nine, running the skill is worse than doing the task by hand.

---

## The fallback is mandatory

Every skill must work with zero connectors. This is a hard design requirement, not a nice-to-have: this audience has too much tool sprawl to assume any given connector is in place.

The fallback is usually one of:

- Upload a CSV or XLSX
- Paste the text
- Forward the email
- Web research
- Produce files for the owner to send manually

State the fallback plainly rather than apologetically:

```
No connector for your carrier portal. Forward me the monthly statement email
and I'll do the rest — same output, one extra step for you.
```
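
"Same output" holds when both paths hand later steps the same shape of data. A sketch using the CSV fallback, assuming the connector is a callable that returns rows as dicts of strings; `load_statement`, `NeedsOwnerInput`, and the message wording are hypothetical.

```python
import csv
import io
from typing import Callable, Optional

Rows = list[dict[str, str]]


class NeedsOwnerInput(Exception):
    """Hypothetical signal: stop and ask the owner for the data."""


def load_statement(connector: Optional[Callable[[], Rows]] = None,
                   csv_text: Optional[str] = None) -> Rows:
    """Return statement rows from the connector, or from uploaded CSV text."""
    if connector is not None:
        return connector()  # preferred path; assumed to return Rows
    if csv_text is not None:
        return list(csv.DictReader(io.StringIO(csv_text)))  # fallback path
    raise NeedsOwnerInput(
        "No connector for your carrier portal. Upload the monthly statement "
        "as a CSV and I'll do the rest."
    )
```

Later steps never need to know which path ran.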

---

## Rules every built skill inherits

**Never invent a number.** Missing data is reported as missing, by name. Owners forward these outputs to banks and accountants.

**Write in the owner's vocabulary.** Avoid accounting and marketing register.

**One preferred path, plus an escape hatch.** Do not offer three options.

**Name the specific record.** "Some discrepancies" is unusable. "USD 412 on the Continental file, line 34" is actionable.

**Match the owner's voice when drafting for them.** If the built skill drafts anything in the owner's name (email, post, reply, letter), its draft step must read [the shared voice profile](../../../shared/voice-profile.md) first. From a SKILL.md, that path is two levels up: `../../shared/voice-profile.md`. Add the new skill to that file's reader table so a correction the owner makes once holds everywhere.
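
"Never invent a number" and "name the specific record" can meet in one function. A sketch that borrows the USD 5 tolerance from the commission example; `report_line`, its parameters, and the input amounts are assumptions for illustration.

```python
from decimal import Decimal
from typing import Optional


def report_line(carrier: str, line_no: int,
                statement: Optional[Decimal], booked: Optional[Decimal],
                tolerance: Decimal = Decimal("5")) -> Optional[str]:
    """Hypothetical helper: describe one record, or None if it is within tolerance."""
    where = f"the {carrier} file, line {line_no}"

    # A missing value is reported by name, never replaced with zero or a guess.
    values = {"statement amount": statement, "booked amount": booked}
    missing = [name for name, value in values.items() if value is None]
    if missing:
        return f"Missing {' and '.join(missing)} on {where}"

    gap = abs(statement - booked)
    return f"USD {gap:,} on {where}" if gap > tolerance else None


# Illustrative amounts only.
print(report_line("Continental", 34, Decimal("1000"), Decimal("1412")))
# USD 412 on the Continental file, line 34
print(report_line("Continental", 35, None, Decimal("90")))
# Missing statement amount on the Continental file, line 35
```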

---

## Registering it

Add the skill to `smb-router`'s routing table with the trigger phrases the owner actually uses, and any connector it requires. The router refuses to route to a skill whose required connector isn't connected, so that field matters.
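
To show why the connector field matters, here is a toy model of that behavior. It is not `smb-router`'s table format or matching logic; `Route`, `route`, the substring match, and the skill and connector names are all assumptions.

```python
from dataclasses import dataclass
from typing import Optional


@dataclass(frozen=True)
class Route:
    """Hypothetical routing-table row."""
    skill: str
    phrases: tuple[str, ...]
    required: frozenset[str] = frozenset()


def route(message: str, table: list[Route], connected: set[str]) -> Optional[str]:
    """Return the first matching skill whose required connectors are all connected."""
    text = message.lower()
    for row in table:
        # Assumption: substring matching stands in for real trigger matching.
        matched = any(phrase.lower() in text for phrase in row.phrases)
        if matched and row.required <= connected:
            return row.skill
    return None


# Hypothetical skill and connector names.
table = [Route("commission-check", ("carrier file",), frozenset({"crm"}))]
print(route("The carrier file came in", table, set()))    # None
print(route("The carrier file came in", table, {"crm"}))  # commission-check
```

A connector marked as required when it is only preferred makes the router refuse to route to the skill even though its fallback would have worked.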

Then offer a schedule if the task recurs. Scheduling is what turns "a skill I could run" into "something that happens without me."
