# Discovery

This file explains how to find a way to connect to the named tool, in a fixed order. Once a section turns up a match, stop and skip the remaining paths. The one exception is section 3, which only gathers context. Most of the time something already exists, and finding it takes ten minutes where building would take an hour.
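
The order of sections 1 to 5 can be sketched as control flow. This is a minimal sketch, assuming each section boils down to a check that returns a finding or nothing; `discover`, the four check parameters, and the result keys are hypothetical names.

```python
from typing import Callable, Optional

# Assumption: a check takes the product name and returns a finding, or None on a miss.
Check = Callable[[str], Optional[str]]


def discover(product: str, native: Check, zapier: Check, api: Check, export: Check) -> dict:
    """Hypothetical helper: walk sections 1 to 5, stopping at the first usable path."""
    # Sections 1 and 2: a match ends the search.
    for path, check in (("native", native), ("zapier", zapier)):
        finding = check(product)
        if finding:
            return {"path": path, "finding": finding, "api_context": None}

    # Section 3: record what the API docs say, but never stop here.
    api_context = api(product)

    # Section 4: a scheduled export is a usable path.
    finding = export(product)
    if finding:
        return {"path": "scheduled_export", "finding": finding, "api_context": api_context}

    # Section 5: nothing found, so report that along with any API context.
    return {"path": "none", "finding": None, "api_context": api_context}
```

The API check has no `return` of its own, so a documented API can never become the chosen path.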

---

## 1. Search Claude native connectors

**Primary — `ToolSearch`.** Check whether Claude can already reach this tool:

1. Call `ToolSearch` with the exact product name as the query, e.g. `ToolSearch({query: "ServiceTrade", max_results: 5})`.
2. If that returns nothing relevant, retry once with the vendor's category instead of the brand name (e.g. `"field service management"`).

`ToolSearch` only finds connectors already configured for this session, so a miss doesn't rule out a server that exists but hasn't been added yet. A hit may come back twice: once as the owner's own entry and once as the plugin's `small-business:<name>` registration. Both are the same connector. Use whichever entry is authorized, and the owner's if both are (`../../../shared/connector-neutrality.md`, "One connector, two registrations").
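
The tie-break between duplicate registrations can be sketched as follows. The `Entry` shape and `pick_entry` are hypothetical, and the sketch assumes the plugin's registration is recognizable by its `small-business:` prefix.

```python
from dataclasses import dataclass
from typing import Optional

PLUGIN_PREFIX = "small-business:"


@dataclass
class Entry:
    """Hypothetical view of one search hit for the same connector."""
    name: str
    authorized: bool


def pick_entry(entries: list[Entry]) -> Optional[Entry]:
    """Return the authorized entry, preferring the owner's when both are authorized."""
    usable = [e for e in entries if e.authorized]
    # Assumption: anything without the plugin prefix is the owner's own entry.
    owners = [e for e in usable if not e.name.startswith(PLUGIN_PREFIX)]
    candidates = owners or usable
    # None means the connector was found but neither entry is authorized yet.
    return candidates[0] if candidates else None
```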

**Secondary — search the MCP Registry.** If `ToolSearch` comes up empty, check whether an MCP server exists for this tool anywhere in the open ecosystem:

1. Query `ToolSearch` for a `SearchMcpRegistry` tool, which some hosts expose natively. If it's available, call it with the product name.
2. Otherwise, call `WebFetch` on `https://registry.modelcontextprotocol.io/v0.1/servers?search=<exact product name>` — a public, no-auth API with the same underlying data.
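
For the registry fallback, a product name with spaces or punctuation needs URL-encoding before it goes into the query string. A minimal sketch: the base URL is the one above, and the function name is hypothetical.

```python
from urllib.parse import quote, urlencode

REGISTRY = "https://registry.modelcontextprotocol.io/v0.1/servers"


def registry_search_url(product: str) -> str:
    """Hypothetical helper: build the URL to fetch, percent-encoding the product name."""
    return f"{REGISTRY}?{urlencode({'search': product}, quote_via=quote)}"
```

An empty result is a miss. A non-empty result still needs a read, since a name match may belong to a different product.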

If any of the above turns up a match, that is the answer and the best outcome: the whole job is guiding the owner through connecting it. Otherwise, continue to section 2.

---

## 2. Search Zapier connections

**Primary path — the Zapier MCP is present.** This plugin declares it in `.mcp.json`, so this is normally the case:

1. Call `ToolSearch` for `discover_zapier_actions`, Zapier's own app/action discovery tool, then run it with the exact product name from the skill's Step 1.
2. If the app is listed, check for the specific trigger or action this use case needs; being on Zapier is not enough. An app that lacks the one action the scope needs is not a match. Say so plainly and continue to section 3.
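
The match rule in step 2 can be sketched as a membership check. This assumes the discovered triggers and actions have been reduced to a list of labels; `zapier_match` and the labels in the example call are hypothetical, not Zapier's actual output.

```python
def zapier_match(listed: list[str], needed: list[str]) -> tuple[bool, list[str]]:
    """Hypothetical helper: return (is_match, missing) for the scoped triggers and actions."""
    # Assumption: labels can be compared as case-insensitive strings.
    available = {label.strip().lower() for label in listed}
    missing = [label for label in needed if label.strip().lower() not in available]
    # A match needs the app to list something and nothing in scope to be missing.
    return bool(available) and not missing, missing


# Hypothetical labels: the app is listed, but the needed action is not.
is_match, missing = zapier_match(["Create Customer"], ["Find Work Order"])
```

The `missing` list is what to tell the owner when the app is listed but is not a match.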

**Fallback — the Zapier MCP isn't installed or isn't reachable.** Check the public app directory directly instead:

1. Call `WebFetch` on `zapier.com/apps/<product-slug>/integrations.md` (the markdown mirror, not the HTML page) to see if the app is listed and what it integrates with.
2. Treat this as lower-confidence than the MCP path: it confirms the app exists on Zapier, but not which specific trigger or action is available. Confirm that once the MCP connection is available.
3. If it's still unclear which surface to use, `zapier.com/llms.txt` and `zapier.com/.well-known/ai-catalog.json` are Zapier's own machine-readable indexes of its discovery surfaces (MCP, SDK, app directory). They show where to look; they are not search tools themselves.

**Fit and cost.** Zapier is a good fit when the need is an on-demand lookup or action, the volume is low, or the alternative is a fragile custom build. Because Zapier bills per task, it is a poor fit for pulling large volumes of historical data, or anywhere else the task count would add up. Check `zapier.com/pricing.md` for plan tiers and how tasks are billed before committing to this path, and put the estimate in front of the owner (`use-zapier.md`, "Estimating the task bill").
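
A back-of-envelope sketch of how per-task billing adds up. It assumes a 30-day month and a fixed number of billed tasks per run; the function name and every number are hypothetical, and what actually counts as a task comes from the pricing page.

```python
def monthly_tasks(runs_per_day: int, tasks_per_run: int, days: int = 30) -> int:
    """Hypothetical helper: estimated billed tasks per month."""
    # Assumption: every run bills the same number of tasks.
    return runs_per_day * tasks_per_run * days


# Hypothetical volumes: one lookup a day versus two tasks for each of 40 daily records.
daily_lookup = monthly_tasks(runs_per_day=1, tasks_per_run=1)  # 30
per_record = monthly_tasks(runs_per_day=40, tasks_per_run=2)  # 2400
```

Compare the result against the task allowance of the owner's Zapier plan.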

If no connection is found for this app or service, continue to section 3.

---

## 3. Search for a documented API

Most modern SaaS products have an API, even when the pricing page doesn't mention it. This search is for context on what's technically possible. Per the skill's own rule, the API is never something to hand-build against.

1. Call `WebFetch` on `docs.<vendor>.com` or `developer.<vendor>.com`; most vendors publish API docs at one of these.
2. If neither resolves, search the vendor's support knowledge base for "API," and check the owner's account settings for an API key section. A key section proves an API exists even when it is undocumented.
3. If there is still nothing, check the vendor's community forum for integration questions; an API often surfaces there before it's officially documented.
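
Step 1 can be sketched as trying the two hostnames in order. `find_api_docs` is a hypothetical name, and `resolves` is an assumed stand-in for whatever fetch is available, returning true when the page loads.

```python
from typing import Callable, Optional


def find_api_docs(vendor: str, resolves: Callable[[str], bool]) -> Optional[str]:
    """Hypothetical helper: return the first docs URL that loads, else None."""
    # Assumption: `vendor` is the bare name used in the vendor's .com domain.
    for subdomain in ("docs", "developer"):
        url = f"https://{subdomain}.{vendor}.com"
        if resolves(url):
            return url
    # None means move on to the knowledge base, account settings, and forum.
    return None
```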

Once the docs are found, establish auth, endpoints, and limits. Skip the SDK docs, tutorials, and marketing pages:

| Question | Why it matters |
|---|---|
| Auth method | OAuth and tokens are fine. Password-only is a problem worth flagging. |
| Rate limits | Determines whether a daily pull is viable |
| The specific endpoints needed | Not the whole API, just what Step 1 scoped |
| Whether the owner's plan includes API access | Frequently gated to higher tiers — check before building |
| Whether writes are supported | Determines what is possible, and what gates are needed |
| The changelog | How often the API breaks — context on the tool's overall reliability, even though nothing gets built against it |
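
The rate-limit row comes down to arithmetic. A minimal sketch, assuming a paginated endpoint and a limit stated in requests per minute; the function name and the numbers in the example call are hypothetical.

```python
import math


def daily_pull_fits(records: int, page_size: int, requests_per_minute: int,
                    window_minutes: int) -> bool:
    """Hypothetical helper: can the pull finish inside the window without hitting the limit?"""
    # Assumption: one request returns at most one page of records.
    requests_needed = math.ceil(records / page_size)
    return requests_needed <= requests_per_minute * window_minutes


# Hypothetical: 5,000 records at 100 per page is 50 requests, against a budget of 600.
fits = daily_pull_fits(records=5000, page_size=100, requests_per_minute=60, window_minutes=10)
```

The answer is context for the report, not a reason to build against the API.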

**Check the plan tier early.** Building against an API the owner's subscription doesn't include is a wasted afternoon, and it happens often.

**Documented API or not, the search never stops here. The finding is context for what you'll say next, never a build path.** Continue to section 4.

---

## 4. Check for a scheduled export

Underrated and often the best answer.

Many systems can email a report or drop a CSV on a daily, weekly, or monthly schedule. If the need is "pull work orders each morning," a scheduled export into a watched inbox covers it with almost nothing to break and nothing to connect on Claude's side; the owner configures it in their own settings.

Where to look: reporting settings, scheduled reports, subscriptions, automated delivery. If none of these offers a schedule, continue to section 5.

**This is not a lesser option.** It has no tokens to expire, no rate limits, no vendor API changes, and no per-task bill. For a once-daily need it often beats a live integration. Its weaknesses are latency and a quiet failure mode: if the export stops arriving, nothing raises an error. The setup and the staleness check are in `paths.md`, section 3.
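
To illustrate the idea behind a staleness check (the one in `paths.md` remains the reference), here is a minimal sketch. `is_stale` and the example timestamps are hypothetical.

```python
from datetime import datetime, timedelta


def is_stale(last_received: datetime, now: datetime, interval: timedelta) -> bool:
    """Hypothetical helper: True when the next export is overdue."""
    return now - last_received > interval


# Hypothetical daily export last seen two days ago: past the one-day interval.
overdue = is_stale(datetime(2024, 1, 1, 6), datetime(2024, 1, 3, 6), timedelta(days=1))
```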

---

## 5. Genuinely nothing

Rarer than it looks, but real — some older on-premise and vertical systems have no external surface at all.

Say so honestly, and give the options that remain:

```
Straight answer: JobBoss on-premise has no API and isn't on Zapier. Nothing
clean here.

Two things that would work:
  - It can export to CSV manually. If you drop that file weekly, everything
    downstream works from it.
  - There's a scheduled report feature that emails a PDF. Messier to parse,
    but automatic.

The CSV is more reliable. Want to try that?
```

An honest no with a workaround is more useful than a fragile screen-scraping build the owner cannot maintain.

---

## Reporting the finding

Before building anything, state what was found and what it means in time:

```
ServiceTrade isn't in the Claude connector directory, but it's on Zapier
with work-order searches that cover what you need.

One thing: at your volume this lands on Zapier's paid tier. Worth knowing
before we build.

Setup is about twenty minutes on your side. Want me to walk you through it?
```

Remember the rule from the skill: even when the discovery turns up a clean documented API, that is context, not a build path — the build path is Zapier, or a scheduled export when Zapier lacks the tool.

Cost, effort, and blocker in three lines. That is enough for the owner to decide.
