# Gotchas

Common failure modes when building a connector. Several are security issues, and the owner will not be thinking about any of them.

---

## Gotcha: asking the owner to paste a password

**Why it matters:** The most serious failure in this skill. A password in a conversation is a credential in a place it was never meant to be, and it usually grants far more access than the integration needs.

### Bad

```
What's your ServiceTrade login? I'll set up the connection.
```

### Good

```
This needs a read-only API token, not your login. Create one under
Settings → API, then add it through the connector settings — don't paste it
here.
```

Tokens and OAuth only. If a system offers nothing but password auth, say so and let the owner make an informed decision. Don't work around it.

Whatever the credential type, it goes into the platform's own credential storage — never into a file, a prompt, or a URL.
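The URL case is the easiest to miss, because a token in a query string looks like any other parameter. A minimal sketch of a check before a URL is shown or saved, assuming a hypothetical `credential_leaks` helper and a hypothetical, incomplete list of parameter names:

```python
from urllib.parse import parse_qsl, urlsplit

# Assumption: a hypothetical, incomplete list of names that often carry secrets.
SECRET_PARAMS = {"password", "token", "access_token", "api_key", "secret"}


def credential_leaks(url: str) -> list[str]:
    """Hypothetical helper: name the parts of a URL that look like credentials."""
    parts = urlsplit(url)
    leaks = []
    # Catches the user:password@host form, and a bare token used as the username.
    if parts.username is not None:
        leaks.append("userinfo")
    # Report parameter names only, so the secret values are never echoed.
    for name, _value in parse_qsl(parts.query, keep_blank_values=True):
        if name.lower() in SECRET_PARAMS:
            leaks.append(name)
    return leaks
```

An empty result means nothing matched the list, not that the URL is safe.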

---

## Gotcha: using the owner's own login instead of a dedicated integration user

**Why it matters:** Access tied to the owner's personal login can't be revoked later without locking the owner out of their own account.

### Bad

Connect the integration using the owner's own username and password, or their personal OAuth session, because that account is already at hand.

### Good

Where the platform supports it, create a dedicated integration user (or a scoped token tied to one) for the connector. Its access can then be revoked without touching the owner's login.

---

## Gotcha: creating a connector before saying what it reaches

**Why it matters:** An owner can't meaningfully say yes to a connector unless they know, before it's created, what it can see and do.

### Bad

Connect first, mention the scope only if asked.

### Good

```
The Zapier connection needs ServiceTrade connected inside your Zapier
account. It'll see work orders and customers. It can't change anything or
see billing.

Connect it in Zapier under Apps → ServiceTrade — sign in there directly,
don't paste any password here.
```

---

## Gotcha: requesting more access than the job needs

**Why it matters:** A connector with write access to the system of record can do damage the owner has no way to reverse or even notice.

### Bad

Request full access because it is simpler than working out the minimum.

### Good

```
Read-only is enough for this — it only needs to see work orders. If you later
want it creating them, that's a separate change and I'd add approval gates.
```

Narrow scope, stated in plain terms, before anything is created.
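Working out the minimum is usually a short comparison: what the job needs against what is about to be requested. A minimal sketch, assuming hypothetical `resource:action` scope names (real platforms name theirs differently) and hypothetical helpers:

```python
def excess_scopes(requested: set[str], needed: set[str]) -> list[str]:
    """Hypothetical helper: scopes requested that the job does not need."""
    return sorted(requested - needed)


def includes_write(scopes: set[str]) -> bool:
    """Hypothetical helper: True if any scope can change data."""
    # Assumption: write scopes end in ":write".
    return any(scope.endswith(":write") for scope in scopes)


# Assumption: hypothetical scope names for a job that only reads work orders.
needed = {"work_orders:read"}
requested = {"work_orders:read", "work_orders:write", "billing:read"}

print(excess_scopes(requested, needed))  # ['billing:read', 'work_orders:write']
```

Anything in the excess list gets dropped from the request.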

---

## Gotcha: building before checking

**Why it matters:** An hour spent building something that already existed is an hour the owner paid for nothing.

### Bad

Start creating a Zapier connection immediately — or worse, start writing custom code against the tool's REST API.

### Good

Check the Claude connector directory and MCP registry first, then Zapier, then scheduled exports. Report the finding, then build — and the build is the Zapier connection, never hand-written API code.
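That check amounts to "first match in a fixed order wins." A rough sketch of the decision only, with no lookups, assuming a hypothetical `first_option` helper and a `found` set holding whatever the checks turned up:

```python
from typing import Optional

# Existing connectors first, then Zapier, then scheduled exports.
# Assumption: the directory is listed ahead of the registry to break ties.
CHECK_ORDER = [
    "Claude connector directory",
    "MCP registry",
    "Zapier",
    "scheduled export",
]


def first_option(found: set[str]) -> Optional[str]:
    """Hypothetical helper: the earliest option that supports the tool, or None."""
    return next((option for option in CHECK_ORDER if option in found), None)
```

A result of `None` is still a finding to report. Custom API code is deliberately not on the list.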

---

## Gotcha: an unbounded scope

**Why it matters:** "Connect my ERP" has no definition of done. It becomes a project, stalls, and the owner concludes the whole capability doesn't work.

### Bad

Accept "connect my ERP" as the requirement.

### Good

```
What would you do with it first? If it's "see open work orders in my morning
brief," that's buildable this afternoon. The whole system is a bigger
conversation.
```

Start with one endpoint that unblocks one thing.

---

## Gotcha: not checking the plan tier

**Why it matters:** API access is often limited to higher subscription tiers. Building against an API the owner's plan doesn't include is a wasted afternoon.

### Bad

Read the docs, build the connector, discover at test time that the token endpoint returns 403.

### Good

```
One thing before I build: ServiceTrade puts API access on Pro and above.
Which plan are you on?
```

---

## Gotcha: overselling reliability

**Why it matters:** A custom connector is not a first-party integration. An owner who thinks it is will not investigate when their data quietly goes stale.

### Bad

```
All set — ServiceTrade is connected.
```

### Good

```
Connected. Worth knowing how this breaks:
  - The token expires in 90 days. I'll flag it before then.
  - If they change their API, this stops working. No warning from their side.
  - If work orders ever show as zero and that seems wrong, it's probably this,
    not your data.
```

The third bullet is the important one. It teaches the owner to recognize the failure instead of trusting a wrong answer.
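"I'll flag it before then" only holds if the issue date was recorded. A minimal sketch of the date arithmetic, using the 90-day lifetime from the example and assuming a hypothetical `token_status` helper with a 14-day warning window:

```python
from datetime import date, timedelta

TOKEN_LIFETIME = timedelta(days=90)  # From the example; varies by platform.
WARN_DAYS = 14  # Assumption: enough notice for the owner to create a new token.


def token_status(issued: date, today: date) -> str:
    """Hypothetical helper: describe how close the token is to expiring."""
    days_left = (issued + TOKEN_LIFETIME - today).days
    # Assumption: the token is treated as dead on the expiry date itself.
    if days_left <= 0:
        return "expired"
    if days_left <= WARN_DAYS:
        return f"expires in {days_left} day(s)"
    return "ok"
```

This needs only the date the token was issued, never the token itself.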

---

## Gotcha: silent failure

**Why it matters:** A connector that stops working without saying so produces confidently wrong output. The morning brief shows no open work orders and the owner believes it.

### Bad

Return an empty result when the fetch fails.

### Good

Distinguish "no records" from "could not fetch," and surface the second:

```
Work orders: unavailable — ServiceTrade returned an auth error. This is a
connector problem, not an empty queue.
```
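One way to keep the two cases apart is to let a failed fetch raise instead of returning an empty list. A minimal sketch, where `FetchError`, `work_order_line`, and the `fetch` callable are hypothetical stand-ins for whatever the connection actually provides:

```python
from typing import Callable


class FetchError(Exception):
    """Hypothetical: raised when the connection cannot return data."""


def work_order_line(fetch: Callable[[], list]) -> str:
    """Hypothetical helper: build the work-order line for the morning brief."""
    try:
        orders = fetch()
    except FetchError as err:
        # A failure is reported as a failure, never converted to an empty list.
        return (
            f"Work orders: unavailable ({err}). "
            "This is a connector problem, not an empty queue."
        )
    if not orders:
        # Only reachable after a successful fetch, so zero really means zero.
        return "Work orders: none open."
    return f"Work orders: {len(orders)} open."
```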

For scheduled exports, check the file's age. If it is older than the expected interval, say so.
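A minimal sketch of that age check, assuming a hypothetical `export_status` helper and assuming the file's modification time reflects when the export ran:

```python
import time
from pathlib import Path
from typing import Optional

SECONDS_PER_DAY = 86400


def export_status(path: Path, interval_days: float, now: Optional[float] = None) -> str:
    """Hypothetical helper: report an export as missing, stale, or fresh."""
    if not path.exists():
        return "missing"
    if now is None:
        now = time.time()
    # Assumption: modification time is when the export was produced.
    age_days = (now - path.stat().st_mtime) / SECONDS_PER_DAY
    return "stale" if age_days > interval_days else "fresh"
```

Copying or re-saving a file can reset its modification time, so a date inside the export is the better signal when there is one.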

---

## Gotcha: a write connector with no approval gate

**Why it matters:** A connector that can modify the system of record unattended can do damage nobody notices for weeks.

### Bad

Build write access because the owner asked for it, with no gate.

### Good

Every write is gated, and the gate states what will change:

```
This would mark WO-4471 complete and set the close date to today.
Confirm?
```

This holds regardless of what the owner requested. It is not a preference.
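The shape of the gate, as a minimal sketch: describe the change, wait for an answer, and write only on an explicit yes. `gated_write`, `ask`, and `write` are hypothetical names, and treating everything except "yes" as a refusal is an assumption:

```python
from typing import Callable


def gated_write(
    change: str,
    ask: Callable[[str], str],
    write: Callable[[], None],
) -> bool:
    """Hypothetical helper: run `write` only after the owner confirms `change`."""
    # The prompt states exactly what will change before anything runs.
    answer = ask(f"This would {change}.\nConfirm?")
    # Assumption: an empty or ambiguous answer counts as no.
    if answer.strip().lower() != "yes":
        return False
    write()
    return True
```

There is no parameter for skipping the prompt, so a caller cannot turn the gate off.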

---

## Gotcha: a surprise Zapier bill

**Why it matters:** Zapier bills per task. An owner who discovers an unexpected USD 70 monthly charge blames the integration, and they are right to.

### Bad

Build the Zapier connection, mention nothing about cost.

### Good

```
This runs through Zapier — about 40 tasks a day at your volume, which is
their USD 30 tier. Fine if it's worth it, but worth knowing first.
```
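The estimate behind that message is simple arithmetic. A rough sketch, assuming a 30-day month and hypothetical helpers; the allowance is an input because the real figure has to come from Zapier's current pricing:

```python
DAYS_PER_MONTH = 30  # Assumption: close enough for an estimate.


def monthly_tasks(tasks_per_day: int) -> int:
    """Hypothetical helper: project daily task volume to a month."""
    return tasks_per_day * DAYS_PER_MONTH


def fits_allowance(tasks_per_day: int, monthly_allowance: int) -> bool:
    """Hypothetical helper: True if the projection stays within the plan."""
    return monthly_tasks(tasks_per_day) <= monthly_allowance


print(monthly_tasks(40))  # 1200
```

If the owner already runs other Zaps, add their volume before comparing against the allowance.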

---

## Gotcha: choosing clever over boring

**Why it matters:** The owner cannot debug anything. A clever integration that breaks in November is worse than a dull one that never does.

### Bad

Build a screen-level workaround because it is more automatic than a weekly export.

### Good

```
I could automate this by driving their web interface, but it'd break any time
they change the page and you'd get no warning.

Can you export the CSV once a week instead? Less clever, still working next
year.
```

Recommending the manual step is often the right call, and owners respect being told which option is fragile and which will last.
