# Build Paths

Options in order of preference. Prefer the boring one: the owner cannot debug a clever integration when it fails in November.

**There is no direct-API build path.** Even when a tool has a clean, documented REST API, do not hand-build a connector against it. That code becomes the business's to maintain (token plumbing, rate limits, silent vendor changes), and nobody here will maintain it. When the Claude connector directory has nothing, the build path is Zapier.

---

## 1. Existing Claude connector / MCP server

**When:** one exists in the Claude connector directory (or the MCP registry) and covers the need.

Always the first choice. Someone else maintains it and absorbs vendor API changes, and there is nothing custom to break.

Work: install, authenticate, verify scope. Usually minutes.

---

## 2. Zapier connection

**When:** nothing in the directory covers the need, and the tool is one of Zapier's 8,000+ apps. The mechanics are in `use-zapier.md`.

Good for: "when a work order is created, do X." Zapier handles the trigger and the plumbing.

Poor for: bulk historical pulls, or anything high-volume. Zapier bills per task, so the cost climbs with every record moved.

**Say the cost out loud.** An owner who discovers a USD 70 monthly Zapier bill they didn't expect blames the integration, and they are not wrong to.

```
This works through Zapier. Roughly 40 tasks a day at your volume, which is
their USD 30 tier. Fine if that's worth it — worth knowing before we build.
```
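
A minimal sketch of the arithmetic behind that estimate, assuming each billable action step counts as one task and a month is 30 days. The tier limits and prices are placeholders chosen to match the figures in this section, not Zapier's price list, and both function names are hypothetical. Check current pricing and task-counting rules before quoting a number.

```python
from typing import Optional

# ASSUMPTION: placeholder tiers as (tasks included per month, USD per month).
# These are NOT Zapier's real prices; replace them before quoting anything.
PLACEHOLDER_TIERS = [(750, 20), (1500, 30), (5000, 70)]


def monthly_tasks(events_per_day: int, billable_steps: int, days: int = 30) -> int:
    """Hypothetical helper: one task per billable step per event."""
    return events_per_day * billable_steps * days


def cheapest_tier(tasks: int, tiers) -> Optional[int]:
    """Hypothetical helper: lowest price that covers the volume, else None."""
    fitting = [price for limit, price in tiers if tasks <= limit]
    return min(fitting) if fitting else None


for steps in (1, 2):
    tasks = monthly_tasks(events_per_day=40, billable_steps=steps)
    print(steps, tasks, cheapest_tier(tasks, PLACEHOLDER_TIERS))
# 1 1200 30
# 2 2400 70
```

Under these assumptions, one extra step doubles the task count and moves the owner up a tier. Count steps, not just events.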

---

## 3. Scheduled export

**When:** not in the directory and not on Zapier, but the system can email or drop a file on a schedule.

**Underrated.** No tokens to expire, no rate limits, no API changes to track. For a once-daily need it is often better than a live integration.

Set up:

1. Configure the export in the source system to run daily, to a specific address or folder
2. Watch that inbox or folder for the file
3. Parse the file and use the data
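
A minimal sketch of the parsing step, assuming the export arrives by email as a UTF-8 CSV attachment and the raw message has already been fetched. The column names, the `parse_export` helper, and the sample data are hypothetical; use the headers the source system actually sends.

```python
import csv
import io
from email import policy
from email.message import EmailMessage
from email.parser import BytesParser

# ASSUMPTION: hypothetical column names; match them to the real export.
REQUIRED_COLUMNS = {"customer", "description", "assignee"}


def parse_export(raw_message: bytes) -> list:
    """Hypothetical helper: return rows from the first CSV attachment."""
    msg = BytesParser(policy=policy.default).parsebytes(raw_message)
    for part in msg.iter_attachments():
        if not (part.get_filename() or "").lower().endswith(".csv"):
            continue
        # utf-8-sig drops a leading byte-order mark if the export has one.
        text = part.get_payload(decode=True).decode("utf-8-sig")
        reader = csv.DictReader(io.StringIO(text, newline=""))
        missing = REQUIRED_COLUMNS - set(reader.fieldnames or [])
        if missing:
            # Fail loudly if the vendor renames or drops a column.
            raise ValueError(f"export is missing columns: {sorted(missing)}")
        return list(reader)
    raise ValueError("no CSV attachment in this message")


# Made-up message standing in for one fetched from the inbox.
sample = EmailMessage()
sample.set_content("Daily export attached.")
sample.add_attachment(
    b"customer,description,assignee\nExample Co,Replace filter,Sam\n",
    maintype="text", subtype="csv", filename="export.csv",
)
rows = parse_export(sample.as_bytes())
print(rows[0]["customer"])  # Example Co
```

The column check matters because a changed file layout is the export's version of a vendor API change.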

The main weakness is latency. A daily export cannot support anything needing same-hour data. Say so rather than letting the owner discover it.

**The failure mode is quiet.** If the export stops arriving, nothing raises an error; the data just goes stale. Build in a check: if the last file is older than the expected interval, say so loudly.
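
A minimal sketch of that check, assuming a daily export and that the arrival time of the last file is recorded somewhere. The two-hour grace period, the `staleness_warning` name, and the message wording are illustrative assumptions.

```python
from datetime import datetime, timedelta, timezone
from typing import Optional


def staleness_warning(
    last_arrival: Optional[datetime],
    now: datetime,
    interval: timedelta = timedelta(days=1),
    grace: timedelta = timedelta(hours=2),  # ASSUMPTION: tolerance for late sends
) -> Optional[str]:
    """Hypothetical helper: return a warning if the export is overdue, else None."""
    if last_arrival is None:
        return "STALE: no export has ever arrived."
    age = now - last_arrival
    if age > interval + grace:
        hours = int(age.total_seconds() // 3600)
        return f"STALE: last export arrived {hours} hours ago."
    return None


last = datetime(2025, 1, 1, 6, tzinfo=timezone.utc)
now = datetime(2025, 1, 3, 9, tzinfo=timezone.utc)
print(staleness_warning(last, now))  # STALE: last export arrived 51 hours ago.
```

Run the check on its own schedule, or wherever the data is read. A check triggered by the file's arrival never fires when the file stops coming.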

---

## 4. Screen-level workaround

**When:** everything else failed and the need is real.

Reading data off the vendor's screens is fragile by nature. It breaks whenever the interface changes, and vendors change interfaces without warning.

Only appropriate when:

- The data genuinely cannot be reached another way
- The need is significant enough to justify the maintenance
- The owner understands it will break, and roughly how often

Say it plainly:

```
This would work, but it's held together with tape — any interface change on
their side breaks it, and you'd have no warning beyond the data stopping.

Before we go there: can you export this manually once a week? Less clever,
but it'll still work next year.
```

Recommending the manual export over the fragile automation is usually the right call, and owners respect being told.

---

## Choosing when several work

| Priority | Reasoning |
|---|---|
| Fewest moving parts | Every component is something that can break unmonitored |
| Nothing to maintain | The owner cannot debug it and will not pay someone to |
| Fails loudly | Silent failure is worse than no connector |
| Read-only where possible | Narrower access, smaller consequences |
| No per-task cost | Unless the owner has agreed to it |

**A daily CSV that always works beats a live API that breaks quarterly.** The owner's actual requirement is that their morning brief is right, not that the integration is elegant.
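
One way to make the priorities table concrete is a minimal ranking sketch, assuming the rows are listed in strict order so that a later row only breaks ties on the earlier ones. That ordering, the `Candidate` fields, and the sample scores are assumptions for illustration, not measurements of any real tool.

```python
from dataclasses import dataclass


@dataclass
class Candidate:
    """Hypothetical record: one workable build path, scored per table row."""
    name: str
    moving_parts: int
    needs_maintenance: bool
    fails_loudly: bool
    read_only: bool
    unapproved_task_cost: bool  # False if free, or if the owner agreed to pay


def rank(c: Candidate) -> tuple:
    # ASSUMPTION: strict priority order. Tuples compare left to right and
    # False sorts before True, so the smallest tuple is the preferred path.
    return (
        c.moving_parts,
        c.needs_maintenance,
        not c.fails_loudly,
        not c.read_only,
        c.unapproved_task_cost,
    )


# Made-up scores: the two paths tie until the cost row.
options = [
    Candidate("zapier", 2, False, True, True, True),
    Candidate("scheduled export", 2, False, True, True, False),
]
best = min(options, key=rank)
print(best.name)  # scheduled export
```

Only rank paths that already meet the need. A daily export does not belong in the list when the owner needs same-hour data.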

---

## Scoping the build

Whatever the path, build only what was scoped.

```
Bad:  Connect ServiceTrade.
Good: Pull open work orders daily, with customer, description, and assignee,
      so they appear in the morning brief.
```

The second is buildable this afternoon and testable against a known answer. The first is a project with no definition of done.
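
A minimal sketch of what "testable against a known answer" can look like for the work-order scope. The field names, the `"open"` status value, the `apply_scope` helper, and the sample rows are hypothetical and are not ServiceTrade's schema.

```python
# ASSUMPTION: hypothetical field names and status value.
SCOPED_FIELDS = ("customer", "description", "assignee")


def apply_scope(rows: list) -> list:
    """Hypothetical helper: keep open work orders and only the scoped fields."""
    return [
        {field: row[field] for field in SCOPED_FIELDS}
        for row in rows
        if row["status"] == "open"
    ]


# Made-up rows standing in for whatever the chosen path delivered.
pulled = [
    {"customer": "A", "description": "Leak", "assignee": "Sam", "status": "open"},
    {"customer": "B", "description": "Quote", "assignee": "Lee", "status": "closed"},
    {"customer": "C", "description": "Noise", "assignee": "Sam", "status": "open"},
]
brief = apply_scope(pulled)

# Known answer: the open count the owner reads off the tool's own screen.
owner_count = 2
if len(brief) != owner_count:
    raise SystemExit(f"expected {owner_count} open work orders, got {len(brief)}")
print(len(brief))  # 2
```

When the count matches what the owner sees and each row carries the three fields, the build is done.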

More data and actions can be added when something needs them. Wiring up everything the tool exposes up front means securing and maintaining pieces nothing uses.
