# Use Zapier

The build path when discovery turned up no native Claude connector. This file covers using the Zapier MCP server itself: authenticating, checking whether an app or action exists, connecting the app's account, enabling exactly the actions the scope named, testing against the owner's actual use case from Step 1 of the skill, and the task bill.

---

## Two modes — say which one, out loud

**On-demand actions (the default).** Zapier's MCP server exposes the app's actions, and Claude calls them only when a skill runs. Nothing is scheduled, nothing polls, no Zap exists in the owner's dashboard, and tasks burn only on actual use. This is what most scopes need: a lead pull when the morning brief runs, a record lookup when the owner asks. Every step below assumes this mode.

**A Zap (the exception).** A standing automation on Zapier's side that runs without Claude: an event fires, the Zap acts, around the clock. Build one only when the owner needs something to happen while nobody is talking to Claude. It keeps running and billing on its own, so three rules apply. Call it out explicitly in the consent step. Give it a name the owner can still identify in their dashboard six months from now ("Claude: ServiceTrade open work orders," not "Zap 47"). Turn it on only after a test run passes.

Owners hear "Zapier" and picture Zaps. If the build is on-demand actions, say so — "no Zaps, nothing runs in the background, Zapier is just the pipe" — or the owner will wonder what invisible machinery got installed.
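
The choice comes down to one question, which a minimal sketch can make explicit. `plan_mode` and its dictionary keys are hypothetical names for illustration; the naming pattern and the owner-facing sentence come from the text above.

```python
def plan_mode(must_run_unattended: bool, app: str, scope: str) -> dict:
    """Hypothetical helper: pick the build mode and what to tell the owner."""
    if must_run_unattended:
        # The exception: a standing Zap, named so it stays identifiable.
        return {
            "mode": "zap",
            "zap_name": f"Claude: {app} {scope}",
            "say": "This Zap keeps running and billing on its own.",
        }
    # The default: nothing is scheduled, nothing polls, no Zap exists.
    return {
        "mode": "on-demand",
        "zap_name": None,
        "say": "No Zaps, nothing runs in the background, Zapier is just the pipe.",
    }
```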

---

## Step 1 — Authenticate to Zapier

Before doing anything else, check whether Zapier is already connected: call `ToolSearch` for `discover_zapier_actions`. If it doesn't resolve and only an `authenticate` / `complete_authentication` pair of tools shows up, Zapier isn't connected yet.
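
A minimal sketch of that check, given the names of the Zapier tools that show up. `zapier_state` is a hypothetical helper.

```python
def zapier_state(tool_names: list) -> str:
    """Hypothetical helper: classify the Zapier connection from visible tools."""
    names = set(tool_names)
    if "discover_zapier_actions" in names:
        return "connected"
    if {"authenticate", "complete_authentication"} <= names:
        return "needs_auth"
    # Neither signature is present: stop and look rather than guessing.
    return "unknown"
```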

**If not connected:** call the platform's Zapier authentication tool. It returns an authorization URL — share it with the owner and ask them to complete it in their browser. The rest of the tool set becomes available automatically once they finish. If the redirect page errors out, have the owner retry from the connector's own settings page; never ask them to paste the callback URL or an authorization code into chat — that puts a credential in the transcript, which Step 3 of the skill forbids.

This authenticates the Zapier platform connection only — it is **not** yet the specific app (ServiceTrade, QuickBooks, whatever). That's Step 3, below, and it's a separate step per app.

---

## Step 2 — Check whether the app and action exist

Call `discover_zapier_actions` with the exact product name from Step 1 of the skill, and read back what it returns: the read, write, and search action totals, plus the app's category. If nothing comes back, the app isn't on Zapier; continue with `discovery.md`, section 3. **`selected_api` must come verbatim from this call. Never guess or construct it.** Zapier's own example: Gmail is `GoogleMailV2CLIAPI`, not `GmailCLIAPI`.

Then pick the actions from the scope, not from the app page: find the one search or read action, and the fewest write actions, that deliver exactly what Step 1 of the skill defined, and ignore everything else the app offers. Check each action's fields before promising anything. If the owner's scope needs a field the action doesn't return, that is a deviation to surface before building, not after. An app that is on Zapier but lacks the specific action the scope needs is not a match; say why, plainly, and continue with `discovery.md`, section 3.
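
The field check is a set difference. A minimal sketch, assuming the candidates are already relevant to the scope and their returned fields are known; the helper, action names, and field names are hypothetical.

```python
def best_read_action(needed: set, candidates: dict) -> tuple:
    """Hypothetical helper: return (action, missing fields) for the closest fit."""
    if not candidates:
        return None, sorted(needed)  # No usable action: not a match.
    # Prefer the action that leaves the fewest scope fields uncovered.
    name = min(candidates, key=lambda action: len(needed - candidates[action]))
    return name, sorted(needed - candidates[name])


# Hypothetical action and field names, for illustration only.
needed = {"id", "status", "technician"}
candidates = {"find_work_order": {"id", "status"}, "find_customer": {"id"}}
print(best_read_action(needed, candidates))
# prints ('find_work_order', ['technician'])
```

A non-empty list of missing fields is the deviation to put in front of the owner.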

---

## Step 3 — Connect the app's own account

Call `manage_zapier_connections` with the `selected_api` from Step 2 to check the connection. If none exists yet, it returns an auth URL (Zapier calls it `connectAuthUrl` in its own error text) — share it with the owner and ask them to confirm once they've connected on Zapier's page. The owner signs into their tool on Zapier's page, never in chat; nothing can run until they do, which makes the click the natural consent moment. Then:

1. Call `list_zapier_connections` to find the new `connection_id`.
2. Call `manage_zapier_connections` again with that `connection_id` as `default_connection_id`. **An app requires a default connection before any of its actions can run — even with only one connection.** This is by design: Zapier makes the owner choose consciously rather than picking one silently when multiple accounts exist.
3. **If the owner has multiple accounts for the same app** (two Slack workspaces, a personal and a work Gmail), set one as the default so actions can run, but don't keep switching it. Pass the intended account's `connection_id` on each `execute_zapier_read_action` / `execute_zapier_write_action` call instead.

---

## Step 4 — Enable the action, then trim to the scope

Call `enable_zapier_action` with the `selected_api` and the specific action Step 2 chose, plus `app_display_name` so confirmations read as "Gmail," never a raw API ID.

**Enabling does not behave like a menu.** An enable call with no action named turns on every action the app has, including delete, send-email, and raw API request. Enabling a single action can also switch on a related bundle (asking for one "find" action may enable four). So, every time: enable, then call `inspect_zapier_actions` to read back what is actually on, then call `disable_zapier_action` for everything the scope didn't name. The shipped list must match the approved scope exactly. An owner who approved read-only lead pulls must not end up with a live delete action they never heard about.

If a call still fails with a message like:

```
No default connection is set for Outreach, which is required before running
its actions.
```

then Step 3 above wasn't completed. The error message itself names the fix; follow it rather than treating it as a dead end.
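
A sketch of recognizing that error so it routes back to Step 3. It assumes Zapier keeps this wording, which may change; `app_missing_default` is a hypothetical helper.

```python
import re
from typing import Optional

# Assumption: the wording matches the sample message above.
PATTERN = re.compile(r"No default connection is set for (.+?), which is required")


def app_missing_default(error_text: str) -> Optional[str]:
    """Hypothetical helper: return the app that still needs a default connection."""
    # Collapse line wraps so the pattern matches however the text was broken.
    match = PATTERN.search(" ".join(error_text.split()))
    return match.group(1) if match else None
```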

---

## Step 5 — Test against the owner's actual use case

1. Call `inspect_zapier_actions` with the `tool_name` for the read action Step 2 chose, to get its exact parameter schema.
2. **Resolve ambiguous matches carefully.** If the owner gave partial or ambiguous information — a first name, a search term with several close matches — a lookup returning one result is not proof it's the right one. Enumerate the candidates and let the owner pick rather than guessing.
3. Call `execute_zapier_read_action`, show the owner the real data it pulled, and ask if it's correct. That's the only way to confirm the connection is reading their actual data and that no field was silently left unmapped.
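
The ambiguity rule in the list above can be sketched as a small guard. `resolve_match`, the `searched_by_unique_id` flag, and `ask_owner` are hypothetical names; treating a unique ID as the only safe auto-accept is an assumption.

```python
from typing import Callable, Optional


def resolve_match(candidates: list, searched_by_unique_id: bool,
                  ask_owner: Callable) -> Optional[dict]:
    """Hypothetical helper: accept a match only when the query was unambiguous."""
    if not candidates:
        return None
    # Assumption: only a unique ID makes a single result trustworthy.
    if searched_by_unique_id and len(candidates) == 1:
        return candidates[0]
    # One hit for a first name is still a guess: list what came back and ask.
    return ask_owner(candidates)
```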

**Write actions get the same scrutiny plus a confirmation gate.** They have real, often irreversible side effects. Confirm the target whenever there's any doubt, and put an approval gate on every write regardless of what the owner asked for.
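
A minimal sketch of that gate. `call_tool` and `approve` are hypothetical stand-ins; build `arguments` from the schema that `inspect_zapier_actions` returns.

```python
import json
from typing import Callable


def gated_write(call_tool: Callable, approve: Callable, arguments: dict):
    """Hypothetical helper: run a write only after an explicit yes."""
    # Show the owner the exact payload that would be sent.
    summary = json.dumps(arguments, sort_keys=True)
    if approve(summary) is not True:
        return None  # Anything short of a clear yes means no write.
    return call_tool("execute_zapier_write_action", arguments)
```

There is deliberately no flag to skip the approval.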

---

## Estimating the task bill

Zapier bills per task. For on-demand actions, tasks accrue roughly with every `execute_zapier_*_action` call that runs. The estimate goes in front of the owner before any build.

1. **Volume:** how many calls per month, from the owner's own numbers in Step 1 of the skill. At one call per work order, 40 work orders a day is about 1,200 calls a month.
2. **Tier:** see `zapier.com/pricing.md` for current plans and task allowances. **Never quote pricing from memory** — Zapier changes tiers and allowances regularly.
3. **Overage:** say what happens past the limit — plans differ on whether calls pause or bill as overage. A paused plan is silent; see "How this breaks."
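
The arithmetic behind those three items, as a sketch. The 30-day month and one task per call are assumptions, and the allowance of 1,000 is a placeholder, not a Zapier tier; pull both the allowance and the per-call rate from current pricing.

```python
def estimate_tasks(calls_per_day: int, allowance: int,
                   tasks_per_call: int = 1, days: int = 30) -> dict:
    """Hypothetical helper: monthly task volume and overage for on-demand calls."""
    # Assumption: tasks_per_call=1 and days=30 until pricing says otherwise.
    tasks = calls_per_day * tasks_per_call * days
    return {"tasks": tasks, "over_limit": max(0, tasks - allowance)}


# 1,000 is a placeholder allowance, not a real plan.
print(estimate_tasks(calls_per_day=40, allowance=1000))
# prints {'tasks': 1200, 'over_limit': 200}
```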

**If it is a Zap,** the arithmetic changes: each action step counts as a task for each record that reaches it, so count steps per event. Put a Filter by Zapier step immediately after the trigger, before any action that costs a task, on the narrowest condition the scope defines. Filtered-out runs are cheaper than full runs, and most scopes only want a subset (open work orders, not all work orders). That filter is the single biggest lever on the monthly bill.
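
A sketch of why filter placement matters. It assumes the trigger and the filter cost no tasks (verify against current pricing); the three action steps and the 25% pass rate are made-up inputs, and `zap_tasks` is a hypothetical helper.

```python
def zap_tasks(events: int, pass_rate: float, steps_before_filter: int,
              steps_after_filter: int) -> int:
    """Hypothetical helper: monthly tasks for a Zap with one filter."""
    # Assumption: only action steps cost tasks; trigger and filter are free.
    passed = round(events * pass_rate)
    # Steps before the filter run on every event; later steps only on survivors.
    return events * steps_before_filter + passed * steps_after_filter


# Illustrative inputs: 1,200 events a month, three action steps, 25% in scope.
print(zap_tasks(1200, 1.0, 0, 3))   # no filter: 3600
print(zap_tasks(1200, 0.25, 1, 2))  # filter after the first action: 1800
print(zap_tasks(1200, 0.25, 0, 3))  # filter right after the trigger: 900
```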

If the volume makes per-task billing absurd, stop and say so plainly rather than presenting a bad Zapier bill as the only option. A nightly pull of two thousand records, at one task per record, is about 60,000 tasks a month. This is still not a reason to hand-build against the app's raw API; a scheduled export (`discovery.md`, section 4) is usually the right answer at that volume.

---

## How this breaks

- **The owner disconnects the app account inside Zapier**, which breaks every call using that connection at once.
- **Zapier deprecates a trigger or action version**, usually with notice in their changelog and nowhere the owner looks.
- **The task limit is reached**, which can block calls silently depending on the owner's plan settings.

The failure signature is the same for all three: no error appears, and the call just produces nothing. **Empty output from a Zapier action is broken until proven empty.** Check `inspect_zapier_actions` (or, for a Zap, its run history) before reporting "no records."
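
A minimal sketch of that rule. `describe_result` and the check names are hypothetical, one per failure mode above; how each check gets its answer depends on the app and the owner's plan.

```python
def describe_result(records: list, checks: dict) -> str:
    """Hypothetical helper: say "no records" only after health checks pass."""
    if records:
        return f"{len(records)} record(s)"
    if not checks:
        return "unverified: no checks were run"
    failed = sorted(name for name, ok in checks.items() if not ok)
    if failed:
        return "likely broken: " + ", ".join(failed)
    return "no records"


# Hypothetical check names, one per failure mode.
print(describe_result([], {"account_connected": False,
                           "action_current": True,
                           "under_task_limit": True}))
# prints likely broken: account_connected
```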

---

## The tool set

| Tool | Does |
|---|---|
| `discover_zapier_actions` | Searches Zapier's app catalog — `app` is a free-text query |
| `inspect_zapier_actions` | Inspects currently enabled apps/actions and resolves the exact schema before executing. Call this before every execute call — never guess action names, they aren't intuitive and will fail |
| `enable_zapier_action` | Enables an action for an app, using the `selected_api` from `discover_zapier_actions` |
| `disable_zapier_action` | Removes an action — the trim step after every enable |
| `list_zapier_connections`* | Lists the owner's connected accounts for an app |
| `manage_zapier_connections`* | Connects a new account and/or sets the app's default connection |
| `execute_zapier_read_action` | Runs a search/read action |
| `execute_zapier_write_action` | Runs a write/create action — real, often irreversible side effects |

\* Not documented in `docs.zapier.com/mcp/how-tools-work.md` (see References below), but Step 3 depends on both.

Zapier's own tool descriptions sometimes reference an old name, `list_enabled_zapier_actions` — that tool no longer exists; use `inspect_zapier_actions` instead.

---

## References

**Zapier:**

- `zapier.com/apps/<slug>/integrations.md` — per-app triggers and actions
- `zapier.com/pricing.md` — current plan tiers and task billing
- `zapier.com/llms.txt` — Zapier's machine-readable documentation index
- `zapier.com/.well-known/ai-catalog.json` — Zapier's discovery manifest for its MCP server, SDK, and app directory
- `docs.zapier.com/mcp/how-tools-work.md` — the meta-tools referenced above, markdown mirror

**Claude:**

- `code.claude.com/docs/en/mcp.md` — how Claude Code connects to and manages MCP servers, markdown mirror
- `support.claude.com/en/articles/13837440-use-plugins-in-claude` — how plugins, including bundled connectors, work in Claude Cowork specifically
