---
name: business-pulse
description: >
  Produces a one-page cross-functional business snapshot for SMB owners —
  cash position (the ledger: MYOB, NetSuite, QuickBooks, Xero, or Zoho Books), sales trend
  (PayPal/Square/Stripe), pipeline movement (HubSpot), this week's commitments
  (Calendar), urgent watch-list items (Gmail or M365, Slack), and the single most
  important thing needing attention today.
  Proactively tries every available connector and gracefully scopes to
  whatever is connected — one connector gives a partial pulse; the full stack
  gives the full picture. Trigger when the user asks how the business is
  doing, wants a snapshot, a daily brief, a Friday recap, or says anything
  like "what am I missing" or "catch me up on the business." A start-of-week
  briefing routes to /monday-brief, which runs this skill as its first link.
---

# Business Pulse

One prompt, one page. Pull live data from every connected tool, synthesize it into one scannable brief, and surface the single most important thing to act on today. Do the work yourself; don't ask the user to help find the data.

## Step 1 — Pull data in parallel

**Dispatch all connector calls in a single parallel batch.** See `reference/data_sources.md` for the exact tool-to-metric mapping. Do not pull serially: serial calls add their latencies together and turn a 30-second skill into a painful wait.

Connectors to attempt simultaneously:

- **QuickBooks**: cash balance, month-to-date (MTD) revenue, outstanding receivables, overdue invoices
- **Xero**: the same ledger read for Xero shops (cash position, receivables, P&L trend)
- **Zoho Books**: the same ledger read for Zoho shops (bank balances, invoiced revenue, overdue invoices). There is no P&L endpoint, so the revenue line is invoiced revenue and must say so
- **MYOB / NetSuite**: peer ledgers that feed the same Cash & Finance section (mapping in `reference/v2_sources.md`)
- **PayPal / Square**: 7-day settlements, sales trend, failed/pending transactions; Square also supplies fulfillment issues (if connected)
- **Stripe**: settlements, sales trend, failed payments, and new disputes; a fresh dispute goes straight to the watch list (if connected)
- **Ramp**: company card spend for the week and the account balance, read-only (if connected)
- **Gusto**: next payroll run date and amount, the week's biggest cash commitment (if connected)
- **TikTok Ads**: last week's ad spend, results, and cost per result, so paid spend shows up next to the sales it claims to drive (if connected)
- **Expensify**: last week's card spend and any expenses missing receipts, read-only, so spending surprises surface before the month-end scramble (if connected)
- **HubSpot**: pipeline by stage, deals moved/closed, deals gone cold, new leads
- **Google Calendar**: key meetings, deadlines, and events this week and over the next 7 days
- **Gmail or Microsoft 365**: threads flagged urgent, customer complaints, time-sensitive requests
- **Slack / Teams**: urgent internal signals, threads needing owner attention
- **RingEx Chat**: the same internal-signal read for RingEx shops, meaning urgent team-chat posts needing the owner (if connected)
- **DocuSign**: unsigned envelopes, flagged once they are more than a few days old, since that is money waiting on a signature (if connected)
- **Zoho Desk**: open tickets, escalations (if connected)
- **Shopify**: orders, revenue, sales trend, and fulfillment issues, so a commerce business sees its actual day (if connected)

If a connector errors or returns no data, record it internally and move on. Never block the pulse on a single bad integration.
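
The parallel, non-blocking pull can be sketched as follows. This is a minimal illustration, not how the connectors are actually invoked: `pull_all`, the 20-second timeout, and the two stub connectors (with their made-up values) are all hypothetical.

```python
import asyncio


async def pull_all(connectors, timeout_s=20):  # timeout value is an assumption
    """Run every connector call concurrently; one failure never blocks the rest."""
    names = list(connectors)
    results = await asyncio.gather(
        *(asyncio.wait_for(connectors[name](), timeout_s) for name in names),
        return_exceptions=True,  # errors come back as values instead of raising
    )
    data, unavailable = {}, []
    for name, result in zip(names, results):
        if isinstance(result, BaseException) or not result:
            unavailable.append(name)  # errored, timed out, or returned nothing
        else:
            data[name] = result
    return data, unavailable


# Hypothetical stubs standing in for real connector calls.
async def fake_ledger():
    return {"cash": 18200}


async def fake_mail():
    raise ConnectionError("auth expired")


data, unavailable = asyncio.run(pull_all({"ledger": fake_ledger, "mail": fake_mail}))
print(data, unavailable)  # prints {'ledger': {'cash': 18200}} ['mail']
```

Total wait is roughly the slowest single call rather than the sum of all calls, and `unavailable` is the list the appendix needs.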

**QuickBooks fallback**: if QBO returns an unexpected state (account not connected, sync pending, empty response), mark the Cash section "n/a — QuickBooks unavailable" and proceed. Do not retry or ask the user to reconnect.

**Gmail fallback**: Gmail auth fails intermittently. If the call errors, skip the Watch List section without comment in the body and note "Gmail unavailable" in the appendix. Do not surface an error mid-pulse.

**Nothing connected at all is a supported path, not a failure.** If every connector is unavailable, don't stop and don't tell the owner to go connect things. Ask once, in one short message, for the handful of numbers that carry the pulse:

- Cash in the bank right now, and roughly what it was a week ago
- Anything overdue — invoices owed to them, bills they owe
- Sales this week versus a normal week, even roughly
- Anything already worrying them this week

Build the same one-page pulse from those answers, label the source line "owner-supplied, not pulled," and skip any section they had no number for. If they'd rather not type numbers, point them at the sibling skills that run off a file export (`cash-flow-snapshot` and `report-builder` both take a CSV), and say plainly that this gives a partial picture, not the full one.
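
A minimal sketch of the owner-supplied path, assuming the answers arrive as a dict keyed by question. The function name, the keys, and the sample values are hypothetical; only the source label comes from this skill.

```python
SOURCE_LINE = "owner-supplied, not pulled"


def owner_supplied_pulse(answers):
    """Keep only the questions the owner actually answered."""
    # A reported 0 is a real number and stays; None or "" means no answer.
    sections = {key: value for key, value in answers.items() if value not in (None, "")}
    return {"source": SOURCE_LINE, "sections": sections}


# Hypothetical answers: no sales figure was given, and nothing is overdue.
pulse = owner_supplied_pulse({"cash": 12000, "overdue": 0, "sales": None, "worries": ""})
print(pulse["sections"])  # prints {'cash': 12000, 'overdue': 0}
```

Checking for `None` and the empty string, rather than general falsiness, keeps "zero overdue" from being dropped as if the owner had said nothing.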

## Step 2 — Compute metrics

Read `reference/thresholds.md` for red/yellow/green cutoffs. Compute:

- **AR aging** — open QuickBooks invoices grouped by days since due date (0–30, 31–60, 61+)
- **Pipeline coverage** — HubSpot weighted pipeline ÷ monthly revenue target
- **Revenue trend** — this month's QBO revenue vs. prior month (or 7-day PayPal/Square vs. prior 7 days)
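
The three metrics above might be computed like this. The function names and record fields (`due`, `balance`, `amount`, `probability`) are hypothetical, and two rules are assumptions: invoices not yet due are left out of aging, and "weighted" means amount times stage probability.

```python
from datetime import date


def ar_aging(invoices, today):
    """Sum open balances by days past the due date."""
    buckets = {"0-30": 0, "31-60": 0, "61+": 0}
    for inv in invoices:
        days = (today - inv["due"]).days
        if days < 0:
            continue  # assumption: not yet due, so not aged
        key = "0-30" if days <= 30 else "31-60" if days <= 60 else "61+"
        buckets[key] += inv["balance"]
    return buckets


def pipeline_coverage(deals, monthly_target):
    """Weighted pipeline divided by target; None means report n/a."""
    if not monthly_target:
        return None
    # Assumption: weight = amount * stage probability (0 to 1).
    return sum(d["amount"] * d["probability"] for d in deals) / monthly_target


def pct_change(current, prior):
    """Percent change vs. the prior period; None when there is no usable baseline."""
    if not prior:
        return None
    return 100 * (current - prior) / abs(prior)


# Hypothetical invoice, 47 days past due.
aging = ar_aging([{"due": date(2025, 3, 14), "balance": 3400}], date(2025, 4, 30))
print(aging)  # prints {'0-30': 0, '31-60': 3400, '61+': 0}
```

`pct_change` assumes both periods cover the same span; a partial month compared against a full prior month will read low.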

Assign a 🟢/🟡/🔴 status to each section. If a source returned nothing, mark the metric "n/a" and note it in the appendix.
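
One way to sketch the status step, with cutoffs passed in as arguments because the real values live in `reference/thresholds.md`. The function name and the cutoffs in the example calls are placeholders.

```python
def metric_status(value, green_at, yellow_at, higher_is_better=True):
    """Map one metric to a status; a missing value is n/a, never a guess."""
    if value is None:
        return "n/a"
    if not higher_is_better:
        # Negate everything so one set of comparisons handles both directions.
        value, green_at, yellow_at = -value, -green_at, -yellow_at
    if value >= green_at:
        return "🟢"
    if value >= yellow_at:
        return "🟡"
    return "🔴"


# Hypothetical cutoffs, for illustration only.
coverage = metric_status(2.1, green_at=3, yellow_at=1.5)
overdue_pct = metric_status(5, green_at=10, yellow_at=25, higher_is_better=False)
```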

## Step 3 — Flag risks proactively

Scan for actionable items. Every risk entry must name a specific record and a next step — "some overdue invoices" is useless; "USD 3,400 from Acme Corp, 47 days overdue, no response since Mar 12" is actionable.

- Ledger invoices more than 30 days past due (name the customer, amount, and days overdue)
- HubSpot deals with no activity in 7+ days, or still open past their close date
- Mail threads marked urgent or containing "escalation," "complaint," "cancel," "refund"
- Failed or pending PayPal/Square/Stripe transactions above the threshold in `reference/thresholds.md` (200 in the business's currency)
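
These four rules can be sketched as simple checks. The cutoffs and keywords come from the list above; the function names, record fields, and the suggested next step are hypothetical, and limiting the deal check to open deals is an assumption.

```python
from datetime import date

KEYWORDS = ("escalation", "complaint", "cancel", "refund")
PAYMENT_THRESHOLD = 200  # business currency; see reference/thresholds.md


def invoice_risk(inv, today):
    """Return a specific, actionable line, or None if 30 days overdue or less."""
    days = (today - inv["due"]).days
    if days <= 30:
        return None
    # The next step shown here is only an example.
    return (f"{inv['currency']} {inv['balance']:,.0f} from {inv['customer']}, "
            f"{days} days overdue; send a reminder")


def deal_is_risk(deal, today):
    """Assumption: only open deals can be stale or past their close date."""
    idle_days = (today - deal["last_activity"]).days
    return deal["open"] and (idle_days >= 7 or deal["close_date"] < today)


def thread_is_risk(thread):
    # Substring match, so "cancel" also catches "cancellation".
    text = thread["text"].lower()
    return thread["urgent"] or any(word in text for word in KEYWORDS)


def payment_is_risk(txn):
    return txn["status"] in ("failed", "pending") and txn["amount"] > PAYMENT_THRESHOLD


invoice = {"customer": "Acme Corp", "currency": "USD", "balance": 3400, "due": date(2025, 3, 14)}
line = invoice_risk(invoice, date(2025, 4, 30))
print(line)  # prints USD 3,400 from Acme Corp, 47 days overdue; send a reminder
```

Keyword matching will produce some false positives, so a match is best treated as a prompt to read the thread before listing it.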

## Step 4 — Compose the output

Use the exact template in `reference/output_template.md`. Include only sections where real data exists, and omit headers for connectors that weren't available (the Cash section under the QuickBooks fallback is the exception: it stays, marked n/a). Adapt depth to context: a casual "how are we doing" gets the fuller report; "quick snapshot before a call" gets a tighter one.

Cross-connector synthesis is what makes the pulse more useful than checking each tool separately. If a Slack message connects to a stalled HubSpot deal, surface that link in the #1 Priority section.

Writing rules:

- Numbers lead, words follow. Never write "revenue is healthy"; write "USD 43k this month, ▲ 8% MoM" and let the owner judge.
- Every number carries a delta vs. the prior period where one is available. Point-in-time figures (such as cash balance) still show a week-over-week (WoW) delta.
- Names and amounts, not adjectives. "USD 4,200 from Acme, 23 days overdue" beats "some concerning receivables."
- No filler. If a section has nothing worth reporting, write "No material changes" and move on.
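
A small formatter shows how the number-first and always-a-delta rules might fit together. The function names and the prior-month figure are placeholders; the amount and percentage formats follow `reference/output_template.md`.

```python
def money(currency, amount):
    """Currency code, then the figure: k for thousands, m for millions."""
    if abs(amount) >= 1_000_000:
        return f"{currency} {amount / 1_000_000:.1f}m"
    if abs(amount) >= 1_000:
        return f"{currency} {amount / 1000:.0f}k"
    return f"{currency} {amount:,.0f}"


def metric_line(currency, current, prior, window, delta_label):
    """Number first, then the delta or an explicit note that none exists."""
    if current is None:
        return "n/a"  # never estimate a missing number
    lead = f"{money(currency, current)} {window}"
    if not prior:  # missing prior, or zero, which can't be divided by
        return f"{lead} (no prior baseline)"
    pct = 100 * (current - prior) / abs(prior)
    arrow = "▲" if pct >= 0 else "▼"
    return f"{lead}, {arrow} {abs(pct):.1f}% {delta_label}"


# Hypothetical prior month of 39,800.
revenue = metric_line("USD", 43000, 39800, "this month", "MoM")
# revenue == "USD 43k this month, ▲ 8.0% MoM"
```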

## Step 5 — Deliver the pulse page

Deliver the full pulse in the owner's stored output format, alongside the chat
pulse and never instead of it. Never default to a markdown file. Check
`Output preference` in the `## Business context` block (shared style guide
rule, `../../shared/artifact-style.md`):

- **Visual artifact (the default):** render the pulse as an HTML page in the
  house style. Cash balance, MTD revenue, and weighted pipeline are stat tiles
  with their deltas as context lines; each section's 🟢/🟡/🔴 becomes a status
  pill (good, warn, critical); the watch-list risks are a table with
  tabular-nums amount columns; the #1 Priority gets its own panel at the top;
  unavailable connectors go in one quiet appendix line.
- **docx / md / notion / canva preference:** deliver the same content in that
  form: a DOCX or markdown file, a Notion page created via the connector
  (named destination, never overwriting), or a Canva Doc created via the Canva
  connector (a new design each run, named with the date; tables become
  lists). If Notion or Canva is not connected, fall back to the visual
  artifact and say why.
- **"Best for skill" preference:** use the visual artifact, because a pulse is scanned, not filed.
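
The routing above reduces to a short decision, sketched here assuming the preference is a plain string and `connected` is a set of lowercase connector names. The function name and the wording of the fallback note are hypothetical.

```python
def delivery_format(preference, connected):
    """Return (format, note); note explains a fallback and is None otherwise."""
    pref = (preference or "").strip().lower()
    if pref in ("docx", "md"):
        return pref, None  # plain files, chosen only on an explicit preference
    if pref in ("notion", "canva"):
        if pref in connected:
            return pref, None
        # Connector missing: fall back and tell the owner why.
        return "visual artifact", f"{pref.title()} is not connected"
    # No preference, "best for skill", or an unrecognized value (assumption).
    return "visual artifact", None


print(delivery_format("Notion", {"slack"}))  # prints ('visual artifact', 'Notion is not connected')
```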

## Step 6 — Export and share (once)

After presenting the pulse, offer once:

- "Want me to save this as a file?" Use the Files connector if available. This means a copy in their drive, not a second HTML download beside the artifact.
- "Should I post this to your Slack?" Offer only if Slack is connected, and post only after the user confirms: Slack writes require explicit approval.

If they say yes, do it. If they say no or don't respond, move on — don't ask again.

## After the run

Close with one line on what the pulse covered, then offer the single most
relevant next step and at most two related ones:

- If cash or AR flagged red: "who owes me money" runs `invoice-chase`.
- If growth questions dominate: "is my marketing working" runs `growth-pulse`.
- To make this recurring: "Monday brief" runs `/monday-brief` every week.

Max three offers. Never repeat an offer the owner declined this session.
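
A minimal sketch of the offer rules. The function name and flags are hypothetical.

```python
def next_offers(cash_or_ar_red, growth_focus, already_recurring, declined):
    """Return at most three offers, skipping any declined this session."""
    candidates = [
        ("invoice-chase", cash_or_ar_red),
        ("growth-pulse", growth_focus),
        ("/monday-brief", not already_recurring),
    ]
    offers = [name for name, applies in candidates if applies and name not in declined]
    return offers[:3]  # hard cap, in case more candidates are added later


print(next_offers(True, False, False, declined={"/monday-brief"}))  # prints ['invoice-chase']
```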

## Scope variants

The owner may ask for a narrower cut:

- **"Just cash" / "financial check"** → only Cash & Finance + AR-related risks
- **"Pipeline only" / "deals check"** → only Pipeline section + stalled-deal risks
- **"Watch list" / "anything urgent"** → only Watch List + all risks, no metric sections
- **"Quick snapshot before a call"** → TL;DR + #1 Priority only, no full sections
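
The variants above can be read as a lookup table. This sketch uses plain substring matching as a stand-in for judging the owner's intent; the function name, the risk labels, and the shortened "quick snapshot" trigger are assumptions.

```python
# (trigger phrases, sections to render, which risks to include)
VARIANTS = [
    (("just cash", "financial check"), ["Cash & Finance"], "ar"),
    (("pipeline only", "deals check"), ["Pipeline"], "stalled-deal"),
    (("watch list", "anything urgent"), ["Watch List"], "all"),
    (("quick snapshot",), ["TL;DR", "#1 Priority"], "none"),  # shortened trigger
]


def scope_for(request):
    """Return (sections, risks), or None when the full pulse applies."""
    text = request.lower()
    for phrases, sections, risks in VARIANTS:
        if any(phrase in text for phrase in phrases):
            return sections, risks  # first match wins
    return None


print(scope_for("Anything urgent today?"))  # prints (['Watch List'], 'all')
```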

## What not to do

- **Do not ask permission before pulling data.** If the skill was invoked, run it. Asking "should I check QuickBooks?" defeats the whole point.
- **Do not invent or estimate numbers.** If a source returned nothing, say "n/a" explicitly. Never fill a gap with guesswork.
- **Do not skip the delta.** A number without a comparison is a missed insight. If there's no prior-period baseline, say "(no prior baseline)" rather than omitting the field.
- **Do not surface connector errors mid-pulse.** Log them to the appendix. The pulse leads with what was delivered.
- **Do not trust a QuickBooks summary object.** Expenses, margin, and AP aging buckets come from the rows or the detail call (`../../shared/quickbooks-report-traps.md`).

## More sources, and scheduled presets

Read `reference/v2_sources.md` for how these sources map into the pulse:

- **Shopify**: orders, revenue, and fulfillment status, so a commerce business sees its actual day in the pulse
- **Any ledger**: MYOB, NetSuite, QuickBooks, Xero, or Zoho Books feeds the Cash & Finance section, and all five are peers (`../../shared/connector-neutrality.md`). When two are connected, the owner names one as the source of record for totals
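
The source-of-record rule might look like this. The function name and its return shape are hypothetical; the point is that no ledger wins by default when more than one is connected.

```python
LEDGERS = {"MYOB", "NetSuite", "QuickBooks", "Xero", "Zoho Books"}  # peers, unranked


def totals_source(connected, owner_choice=None):
    """Return (ledger or None, needs_owner_choice)."""
    ledgers = LEDGERS & set(connected)
    if not ledgers:
        return None, False  # no ledger: totals are n/a
    if len(ledgers) == 1:
        return next(iter(ledgers)), False
    if owner_choice in ledgers:
        return owner_choice, False
    return None, True  # several ledgers and no valid choice: the owner decides


print(totals_source(["Xero", "QuickBooks", "HubSpot"]))  # prints (None, True)
```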

The pulse still builds from whatever is connected and degrades gracefully — one connector gives a partial pulse, the full stack gives the full picture.

### Scheduled presets

This skill is schedulable, and the preset decides the shape:

| Preset | When | Shape |
|---|---|---|
| Monday | Start of week | Full pulse, forward-looking. What's coming and what needs attention |
| Friday | End of week | Recap. What moved, what closed, what slipped |

Scheduling is a property of this skill, not a reason for a separate command.

Offer a cadence once, after a pulse the owner found useful. Don't ask twice.

## Reference files

- `reference/data_sources.md`: exact connector tool → metric mapping with fallbacks
- `reference/thresholds.md`: 🟢/🟡/🔴 cutoffs, tunable per owner
- `reference/output_template.md`: exact markdown structure; do not deviate
- `reference/gotchas.md`: known failure modes (QuickBooks states, Gmail auth, Slack write)
- `reference/v2_sources.md`: mapping for Shopify and the peer ledgers

## Using a tool that isn't listed

The connectors named in this skill are the tested paths, not a wall. If the owner wants this flow to use a tool that isn't connected or listed, offer `build-connector` — it checks the connector directory first and connects through Zapier otherwise, never hand-building against a raw API. Once the connection exists, the tool joins this skill like any other optional connector, under the same approval gates.
