# Data Sources

Exact mapping from each pulse section to the MCP tool that produces it. **Dispatch all calls in a single parallel batch** — do not pull serially.

## Cash & Finance (the ledger)

Whichever ledger is connected feeds this section. MYOB, NetSuite, QuickBooks, Xero, and Zoho Books are peers (`../../../shared/connector-neutrality.md`): the QuickBooks table is first only because it is the longest, and the Xero, NetSuite, MYOB, and Zoho Books tables below map the same metrics. Amounts carry the business's currency code (`../../../shared/currency-and-locale.md`); thresholds are in that currency.

### QuickBooks

| Metric | Tool | Notes |
|---|---|---|
| Cash / bank balance | `cash_flow_quickbooks_account` | Current balance; show delta vs. prior week if available |
| MTD revenue | `profit_loss_quickbooks_account` | Current month vs. prior month. Read income and expenses from the report rows or `monthlyBreakdown`. Never read the response's top-level `totalExpenses`, `grossProfit`, or `grossProfitMargin`: they report 0 / 100% even when the rows hold real figures (a defect in the response shape) |
| Outstanding receivables | QuickBooks invoice list | Filter to open/unpaid |
| AR aging | QuickBooks invoice list | Group by days since due: 0–30, 31–60, 61+ |
| Overdue invoices | QuickBooks invoice list | Filter to due_date more than 30 days in the past; name customer + amount + days overdue |

**Ledger state handling**: if the ledger's cash read returns an error, empty response, or "not connected" state, mark the entire Cash section as "n/a — ledger unavailable" (naming which) and continue. Do not retry.
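
A minimal sketch of that rule, collapsing the three failure states into one outcome with a single attempt. The `cash_section` helper and the `read_cash` callable are hypothetical; `read_cash` returns `None` when the ledger is not connected.

```python
from typing import Callable, Optional


def cash_section(ledger: str, read_cash: Callable[[], Optional[dict]]) -> dict:
    """Hypothetical helper: one cash read, no retry."""
    unavailable = {"ok": False, "text": f"n/a \u2014 ledger unavailable ({ledger})"}
    try:
        response = read_cash()  # called exactly once
    except Exception:
        return unavailable  # error state
    if not response:
        return unavailable  # empty response or not connected (None or {})
    return {"ok": True, "data": response}
```

The emptiness check is on the response, not the amount, so a real balance of zero still renders as a number.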

### Xero

| Metric | Tool | Notes |
|---|---|---|
| Cash / bank balance | `get_cash_position` | Same role as the QuickBooks cash read |
| MTD revenue, P&L trend | `get_profit_and_loss` | Current month vs. prior |
| Receivables, AR aging, overdue | `get_aged_receivables` | Name customer + amount + days overdue. (`get_contacts_and_receivables` is deprecated in the Xero server; do not call it) |

### NetSuite

| Metric | Tool | Notes |
|---|---|---|
| Cash, receivables, P&L | `ns_runReport` / `ns_runCustomSuiteQL` | Same metrics, same section |

### MYOB

| Metric | Tool | Notes |
|---|---|---|
| MTD revenue, P&L trend | `myob_get_profit_loss` | Resolve the financial year first with `myob_get_financial_year_dates` |
| Receivables, overdue | `myob_get_outstanding_customer_balances` | No cash balance exists in MYOB; leave the cash line as "not available from MYOB" |

### Zoho Books

Every call takes `organization_id` from `list_organizations`.

| Metric | Tool | Notes |
|---|---|---|
| Cash / bank balance | `list_bank_accounts` with `filter_by=Status.Active` | Sum `current_balance` across bank and cash accounts (`bcy_balance` is the same figure in base currency). There is no history endpoint, so compute the week-over-week delta from the prior pulse's stored figure, or omit it |
| MTD revenue | `list_invoices` with `date_start`/`date_end` for the month and `response_option=3` | Returns the count and the summed `total`. Label it as invoiced revenue, not a P&L figure; Zoho Books exposes no P&L report endpoint |
| Outstanding receivables | `list_invoices` with `status=unpaid` and `response_option=3` | Summed `balance` |
| AR aging, overdue invoices | `list_invoices` with `status=overdue`, sorted by `due_date` | Each carries `due_days` ("Overdue by 323 days"), `customer_name`, `balance`, `email`; bucket by due date yourself |
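
Zoho Books leaves the cash sum and the aging buckets to the caller. One way to sketch both, reusing the 0–30, 31–60, 61+ buckets and the 30-day overdue cutoff from the QuickBooks table. The two helpers are hypothetical; the caller passes only the bank and cash accounts, and invoices whose `due_date` is already parsed into a `date`.

```python
from datetime import date
from decimal import Decimal
from typing import Optional


def cash_balance(accounts: list, prior: Optional[Decimal] = None) -> tuple:
    """Hypothetical helper: (total, delta vs. the prior pulse or None)."""
    # accounts holds only the bank and cash accounts.
    total = sum(
        (Decimal(str(a["current_balance"])) for a in accounts),
        Decimal(0),
    )
    return total, (None if prior is None else total - prior)


def age_receivables(invoices: list, today: date) -> tuple:
    """Hypothetical helper: (bucket totals, named overdue list)."""
    buckets = {"0-30": Decimal(0), "31-60": Decimal(0), "61+": Decimal(0)}
    overdue = []
    for inv in invoices:
        # The caller has already parsed due_date into a date.
        days = (today - inv["due_date"]).days
        balance = Decimal(str(inv["balance"]))
        key = "0-30" if days <= 30 else "31-60" if days <= 60 else "61+"
        buckets[key] += balance
        if days > 30:
            overdue.append((inv["customer_name"], balance, days))
    overdue.sort(key=lambda row: row[2], reverse=True)  # oldest first
    return buckets, overdue
```

Computing days from `due_date` avoids parsing the display string in `due_days`. If the accounts hold different currencies, sum `bcy_balance` instead.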

Zoho Desk is a separate connector with its own organization ID; it feeds the Customer Support section below, not this one.

## Revenue & Sales (PayPal / Square / Stripe)

| Metric | Tool | Notes |
|---|---|---|
| 7-day settlement total | PayPal transactions | Sum completed settlements in window |
| Sales trend | PayPal transactions | This 7 days vs. prior 7 days; compute delta |
| Failed / pending transactions | PayPal transactions | Flag any > 200 (business currency; `thresholds.md`) |
| Square settlements | Square (if connected) | Same as PayPal — sum + trend |
| Stripe revenue | Stripe `list_invoices` (if connected) | Paid invoices in window |
| Stripe failed payments | Stripe API read — charges/payment intents (if connected) | Failed charges in window; flag any > 200 (business currency) |
| Stripe disputes | Stripe API read — disputes (if connected) | Any dispute opened in window goes to the watch list, named |

Use whichever payment connectors are available. If both PayPal and Square are connected, report combined and per-source.
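
A sketch of the window, trend, and flagging arithmetic, assuming each connector's records have already been normalized to `source`, `date`, `status`, and `amount` in the business currency. That record shape, the status names, and `sales_summary` are hypothetical, and counting today inside the current 7-day window is an assumption.

```python
from collections import defaultdict
from datetime import date
from decimal import Decimal

FLAG_THRESHOLD = Decimal(200)  # business currency; see thresholds.md


def sales_summary(txns: list, today: date) -> dict:
    """Hypothetical helper over normalized transaction records."""
    per_source = defaultdict(Decimal)
    prior = Decimal(0)
    flagged = []
    for t in txns:
        age = (today - t["date"]).days
        # Assumption: days 0-6 are the current window, days 7-13 the prior one.
        if t["status"] == "completed":
            if 0 <= age < 7:
                per_source[t["source"]] += t["amount"]
            elif 7 <= age < 14:
                prior += t["amount"]
        elif t["status"] in ("failed", "pending"):
            if 0 <= age < 7 and t["amount"] > FLAG_THRESHOLD:
                flagged.append(t)
    combined = sum(per_source.values(), Decimal(0))
    # No percentage delta is defined when the prior window had no sales.
    delta_pct = None if prior == 0 else (combined - prior) / prior * 100
    return {
        "combined": combined,
        "per_source": dict(per_source),
        "delta_pct": delta_pct,
        "flagged": flagged,
    }
```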

## Pipeline (HubSpot)

| Metric | Tool | Notes |
|---|---|---|
| Pipeline by stage | `search_crm_objects` type=deals (`get_crm_objects` needs explicit IDs; see `../../../shared/connector-call-shapes.md`) | Group by deal stage; sum amount |
| Deals closed this week | `search_crm_objects` | Filter closedate in window, stage = closed-won |
| Deals gone cold | `search_crm_objects` | Filter to open stages with `notes_last_updated` more than 7 days in the past. That property is HubSpot's "Last Activity Date" on deals; there is no `hs_last_activity_date` or `hs_lastactivitydate` property |
| New leads this week | `search_crm_objects` | Filter createdate in window |
| Stalled/slipped deals | `search_crm_objects` | Open deals where closedate < today |
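
The deal rows above can be sketched as one pass over the search results. This assumes the date properties are already parsed to `date` objects; `pipeline_summary` and the `name`, `stage`, and `is_open` keys are hypothetical. It marks a deal cold at 7 full days, following the "7+ days" wording in the risks table, and treats a deal with no recorded activity as cold (also an assumption).

```python
from collections import defaultdict
from datetime import date
from decimal import Decimal


def pipeline_summary(deals: list, today: date) -> dict:
    """Hypothetical helper over normalized deal records."""
    by_stage = defaultdict(Decimal)
    cold, slipped = [], []
    for deal in deals:
        by_stage[deal["stage"]] += deal["amount"]
        if not deal["is_open"]:
            continue  # cold and slipped apply to open deals only
        last_activity = deal.get("notes_last_updated")
        # Assumption: no recorded activity counts as cold.
        if last_activity is None or (today - last_activity).days >= 7:
            cold.append(deal["name"])
        close = deal.get("closedate")
        if close is not None and close < today:
            slipped.append(deal["name"])
    return {"by_stage": dict(by_stage), "cold": cold, "slipped": slipped}
```

The two checks are independent, so one deal can appear as both cold and slipped.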

## Commitments (Google Calendar)

| Metric | Tool | Notes |
|---|---|---|
| This week's key items | `list_events` | Filter to current week; surface meetings with customers, deadlines, important holds |
| Next 7 days | `list_events` | Forward-looking view; highlight anything with external parties |
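
The two rows use overlapping but different windows. A small sketch of the date ranges, assuming a Monday week start; `calendar_windows` is a hypothetical helper, and how the bounds are passed to `list_events` is left to the connector.

```python
from datetime import date, timedelta


def calendar_windows(today: date) -> dict:
    """Hypothetical helper: half-open [start, end) ranges for both rows."""
    # Assumption: the week starts on Monday (weekday() == 0).
    week_start = today - timedelta(days=today.weekday())
    return {
        "this_week": (week_start, week_start + timedelta(days=7)),
        "next_7_days": (today, today + timedelta(days=7)),
    }
```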

## Watch List (Gmail or Microsoft 365)

| Metric | Tool | Notes |
|---|---|---|
| Urgent threads | `search_threads` | Query: `is:important OR is:starred` in last 7 days |
| Customer escalations | `search_threads` | Query: terms like "escalation," "complaint," "cancel," "refund," "urgent" in last 7 days |
| Time-sensitive requests | `search_threads` | Query: `is:unread` + keywords like "deadline," "ASAP," "today" |

**Gmail fallback**: if the Gmail call errors (its auth can be flaky), omit the Watch List section and add "Gmail unavailable" to the appendix. Do not surface the error in the pulse body.
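
The three queries in the table might be assembled as below. This assumes `search_threads` accepts Gmail search syntax unchanged, so that `newer_than:7d` expresses "in last 7 days"; a Microsoft 365 connector would need its own syntax. The `any_of` helper and the dictionary keys are hypothetical.

```python
def any_of(terms: list) -> str:
    """Hypothetical helper: join terms into one parenthesized OR group."""
    return "(" + " OR ".join(terms) + ")"


# Assumption: search_threads passes these strings through as Gmail search syntax.
WATCH_LIST_QUERIES = {
    "urgent": any_of(["is:important", "is:starred"]) + " newer_than:7d",
    "escalations": any_of(["escalation", "complaint", "cancel", "refund", "urgent"])
    + " newer_than:7d",
    "time_sensitive": "is:unread " + any_of(["deadline", "ASAP", "today"]),
}
```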

## Internal Signals (Slack / Teams)

| Metric | Tool | Notes |
|---|---|---|
| Urgent threads | Slack search (if connected) | Threads with @mentions or urgency signals in owner-relevant channels |
| Action items | Slack search | Messages directed at the owner or tagged for follow-up |

Every connector section below, through Customer Support, follows the same rule: include it only if the connector is available; otherwise omit the section entirely.

## Commerce (Shopify, if connected)

| Metric | Tool | Notes |
|---|---|---|
| Orders, revenue, sales trend | `list-orders`, `run-analytics-query` | This 7 days vs. prior 7 |
| Fulfillment issues | `list-orders` filtered to unfulfilled orders past their promised date | Add each order to the watch list, named |

## Fulfillment (Square, if connected)

| Metric | Tool | Notes |
|---|---|---|
| Fulfillment issues | Square orders API via `make_api_request` | Same watch-list treatment as Shopify |

## Payroll (Gusto, if connected)

| Metric | Tool | Notes |
|---|---|---|
| Next payroll run | `list_payrolls` / `list_pay_periods` | Date and expected amount — the week's biggest cash commitment |

## Ads (TikTok Ads, if connected)

| Metric | Tool | Notes |
|---|---|---|
| Ad spend, results, cost per result | TikTok reporting (`report_integrated_get`) | Last 7 days vs. prior 7; sits beside the sales trend |
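
Cost per result is spend divided by results, which is undefined for a window with no results. A minimal sketch, assuming each window's report has been reduced to a spend total and a result count; both helpers and the `spend` / `results` keys are hypothetical.

```python
from decimal import Decimal
from typing import Optional


def cost_per_result(spend: Decimal, results: int) -> Optional[Decimal]:
    """Hypothetical helper: None when the window produced no results."""
    return None if results == 0 else spend / results


def ads_trend(current: dict, prior: dict) -> dict:
    """Hypothetical helper: last 7 days vs. prior 7."""
    # Assumption: each window is {"spend": Decimal, "results": int}.
    now = cost_per_result(current["spend"], current["results"])
    before = cost_per_result(prior["spend"], prior["results"])
    change = None if now is None or before is None else now - before
    return {"cost_per_result": now, "prior": before, "change": change}
```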

## Card Spend (Ramp / Expensify, if connected)

| Metric | Tool | Notes |
|---|---|---|
| Week's card spend | Ramp `ramp_get_transactions` | Sum for window; call out any single transaction > 500 (business currency) |
| Account balance | Ramp `ramp_get_ramp_business_account_balance` | Read-only |
| Card spend + missing receipts | Expensify `Search` | Read-only; count expenses without receipts |
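
A sketch of the card-spend rollup, assuming both reads are already limited to the window and converted to the business currency. `card_spend_summary` and the `amount` and `has_receipt` keys are hypothetical, not Ramp or Expensify field names.

```python
from decimal import Decimal

LARGE_TXN = Decimal(500)  # business currency


def card_spend_summary(transactions: list, expenses: list) -> dict:
    """Hypothetical helper over already-fetched, read-only records."""
    # Assumption: transactions carry "amount"; expenses carry "has_receipt".
    return {
        "total": sum((t["amount"] for t in transactions), Decimal(0)),
        "large": [t for t in transactions if t["amount"] > LARGE_TXN],
        "missing_receipts": sum(1 for e in expenses if not e["has_receipt"]),
    }
```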

## Signatures (DocuSign, if connected)

| Metric | Tool | Notes |
|---|---|---|
| Unsigned envelopes | `getEnvelopes` filtered to sent status | Flag any sitting unsigned > 3 days, named |

## Internal Signals (RingEx Chat, if connected)

| Metric | Tool | Notes |
|---|---|---|
| Urgent team-chat posts | `read_team_chat` | Same role as Slack: escalation keywords, threads needing the owner. Chat only — no call data exists here |

## Customer Support (Zoho Desk, if connected)

| Metric | Tool | Notes |
|---|---|---|
| Open tickets, escalations | `getTickets` (`status`, `priority`, `sortBy=recentThread`) / `getTicketsMetrics` | Count open; flag any > 48h unresolved and any priority High, named. `getTickets` rejects an `include` parameter — request extra fields with `fields` |
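
The flagging rule is an OR of age and priority. A minimal sketch, where `getTickets` was already filtered to open tickets and the caller passes each one as a `(name, open_since, priority)` tuple with a timezone-aware `open_since`; `flag_tickets` is hypothetical.

```python
from datetime import datetime, timedelta, timezone

STALE_AFTER = timedelta(hours=48)


def flag_tickets(open_tickets: list, now: datetime) -> dict:
    """Hypothetical helper; `now` must be timezone-aware, e.g. datetime.now(timezone.utc)."""
    flagged = []
    for name, open_since, priority in open_tickets:
        if now - open_since > STALE_AFTER or priority == "High":
            flagged.append(name)
    return {"open": len(open_tickets), "flagged": flagged}
```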

## Risks Scan

Run these alongside the metric pulls — don't wait for metrics to finish first.

| Risk | Source | Trigger condition |
|---|---|---|
| Overdue AR | Ledger invoices / aged receivables | Unpaid, due_date more than 30 days in the past |
| Stalled deals | HubSpot | Open deal, no activity 7+ days |
| Slipped deals | HubSpot | Open deal, closedate in past |
| Urgent mail threads | Gmail or Microsoft 365 | `is:important` or escalation keywords |
| Failed payments | PayPal / Square / Stripe | Failed or pending > 200 (business currency) |
| New dispute | Stripe / PayPal | Any dispute opened in window — always a watch-list item |
| Stale unsigned envelope | DocuSign | Sent envelope unsigned > 3 days |
| Missing receipts piling up | Expensify | 5+ expenses without receipts in window |
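
The trigger table maps naturally onto a list of predicates. In this sketch every source key and record field is hypothetical, day counts are assumed to be precomputed, and mail threads and disputes are assumed to be filtered by their queries already. Missing receipts is handled separately because it triggers on a count rather than on a single record.

```python
# Hypothetical source keys and record fields; thresholds come from the table.
RISK_RULES = [
    ("Overdue AR", "invoices", lambda r: not r["paid"] and r["days_past_due"] > 30),
    ("Stalled deals", "deals", lambda r: r["open"] and r["days_idle"] >= 7),
    ("Slipped deals", "deals", lambda r: r["open"] and r["days_past_close"] > 0),
    # Assumption: the query or date window already filtered these two sources.
    ("Urgent mail threads", "mail", lambda r: True),
    ("New dispute", "disputes", lambda r: True),
    ("Failed payments", "payments",
     lambda r: r["status"] in ("failed", "pending") and r["amount"] > 200),
    ("Stale unsigned envelope", "envelopes", lambda r: r["days_unsigned"] > 3),
]


def scan_risks(sources: dict) -> dict:
    """Return {risk name: matching records}; absent sources produce no hits."""
    hits = {}
    for risk, source, triggered in RISK_RULES:
        matches = [r for r in sources.get(source, []) if triggered(r)]
        if matches:
            hits[risk] = matches
    missing = [e for e in sources.get("expenses", []) if not e["has_receipt"]]
    if len(missing) >= 5:
        hits["Missing receipts piling up"] = missing
    return hits
```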

## Parallelization

All of the above should fire in a single tool-call batch. A complete pulse is typically 8–15 parallel calls. If one errors, the rest proceed normally and the failed source appears in "Sources unavailable" at the bottom of the pulse.
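
The batch semantics can be illustrated with `asyncio.gather`, used here as a stand-in for the agent's parallel tool calls rather than as the actual dispatch mechanism. The `dispatch` helper and the name-to-coroutine mapping are hypothetical.

```python
import asyncio
from typing import Any, Awaitable, Callable, Dict, List, Tuple


async def dispatch(
    calls: Dict[str, Callable[[], Awaitable[Any]]],
) -> Tuple[Dict[str, Any], List[str]]:
    """Hypothetical helper: run every call concurrently, isolate failures."""
    names = list(calls)
    # return_exceptions=True returns errors as values, so one failed source
    # does not interrupt collection of the others.
    outcomes = await asyncio.gather(
        *(calls[name]() for name in names), return_exceptions=True
    )
    results, unavailable = {}, []
    for name, outcome in zip(names, outcomes):
        if isinstance(outcome, Exception):
            unavailable.append(name)  # feeds "Sources unavailable"; no retry
        else:
            results[name] = outcome
    return results, unavailable
```

A source with a prerequisite, such as the Zoho Books `organization_id`, can chain both steps inside its own coroutine so that it does not hold up the other sources.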
