# Gotchas

Known failure modes for the business-pulse skill, each shown as a Bad / Good pair.

---

## Gotcha: QuickBooks returns unexpected state

**Why it matters:** QuickBooks can return empty results, a sync-in-progress state, or an auth error without throwing a hard exception. Treating any of these as "no data" makes the pulse skip the Cash section without telling the owner, who is left to assume QuickBooks has no data or isn't connected.

### ✗ Bad

```
Claude: [QuickBooks returns empty response]
        → skips Cash section silently
        → pulse presents no cash data; owner assumes QB isn't connected
```

The owner spends 10 minutes reconnecting QuickBooks before realizing it was connected all along and only in a transient state.

### ✓ Good

```
Claude: [QuickBooks returns empty response or error]
        → Cash section header present with: "n/a — QuickBooks unavailable (sync error or auth required)"
        → "Sources unavailable: QuickBooks — returned empty response" in appendix
```

The owner sees the gap explicitly and can decide whether to reconnect or proceed with a partial pulse.
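
A minimal sketch of this rule, assuming the response has already been normalized into `None` or a dict. The `status` and `accounts` keys, their values, and `render_cash_section` are hypothetical names, not QuickBooks fields; the messages paraphrase the Good example.

```python
def render_cash_section(response):
    """Return (section_lines, appendix_notes); the Cash header is always present."""
    # Assumption: `response` is None or a dict with hypothetical keys
    # "status" and "accounts" (a mapping of account name to balance).
    response = response or {}
    status = response.get("status")

    if status == "syncing":
        reason = "sync in progress"
    elif status == "auth_error":
        reason = "auth required"
    elif not response.get("accounts"):
        reason = "returned empty response"
    else:
        reason = None

    lines = ["Cash"]
    if reason is not None:
        # Make the gap visible in both the section and the appendix.
        lines.append("n/a: QuickBooks unavailable (sync error or auth required)")
        return lines, [f"Sources unavailable: QuickBooks, {reason}"]

    for name, balance in response["accounts"].items():
        lines.append(f"{name}: ${balance:,.2f}")
    return lines, []
```

Only a response with account data takes the normal path; every other shape produces a visible "n/a".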

---

## Gotcha: Gmail auth failure mid-pulse

**Why it matters:** Gmail auth fails intermittently. A raw auth error in the middle of the pulse makes the skill look broken and costs the owner's trust.

### ✗ Bad

```
Claude: [Gmail auth error mid-composition]
        → "Error: Gmail authentication failed. Please re-authenticate."
        → pulse output stops or shows raw error in Watch List section
```

The owner sees a broken tool, not a useful briefing.

### ✓ Good

```
Claude: [Gmail auth error]
        → continues pulse without Watch List section
        → appendix: "Gmail — auth error; Watch List unavailable this run"
        → all other sections unaffected
```

The pulse still delivers value. The owner is informed, not alarmed.
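
One way to get this behavior is to catch the failure per section rather than per pulse. In this sketch, `AuthError`, `compose_pulse`, and the builder functions are hypothetical stand-ins for the real connector calls.

```python
class AuthError(Exception):
    """Hypothetical error a connector raises when authentication fails."""


def compose_pulse(builders):
    """Build each section independently and collect auth failures for the appendix."""
    # Assumption: `builders` maps section name to (source name, zero-argument callable).
    sections, appendix = {}, []
    for section, (source, build) in builders.items():
        try:
            sections[section] = build()
        except AuthError:
            # Omit only this section; the raw error text is never shown.
            appendix.append(f"{source}: auth error; {section} unavailable this run")
    return sections, appendix


def build_cash():
    return "cash summary"  # hypothetical stub


def build_watch_list():
    raise AuthError("Gmail authentication failed")  # hypothetical stub


sections, appendix = compose_pulse({
    "Watch List": ("Gmail", build_watch_list),
    "Cash": ("QuickBooks", build_cash),
})
```

Because the `try` sits inside the loop, Cash is still built after Watch List fails.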

---

## Gotcha: Asking permission before pulling data

**Why it matters:** The skill's core value is doing the work without prompting. By invoking the pulse, the owner has implicitly approved the data pull. Asking "should I check QuickBooks?" or "can I read your emails?" defeats the purpose and erodes trust in the skill as an autonomous assistant.

### ✗ Bad

```
Owner: "catch me up on the business"
Claude: "Should I check QuickBooks for your cash balance? And is it okay to look at your HubSpot pipeline?"
```

Three more round trips before anything useful is delivered.

### ✓ Good

```
Owner: "catch me up on the business"
Claude: [immediately dispatches all parallel tool calls]
        → presents pulse in one response
```
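
As a rough analogy for dispatching the tool calls in parallel, this sketch uses `asyncio.gather`. `pull_all` and the `fetch_*` functions are hypothetical stubs, not the skill's actual tools.

```python
import asyncio


async def pull_all(fetchers):
    """Run every read concurrently, with no permission prompt in between."""
    names = list(fetchers)
    # return_exceptions=True hands failures back as values instead of raising,
    # so one failing source does not hide the other results.
    results = await asyncio.gather(
        *(fetchers[name]() for name in names), return_exceptions=True
    )
    return dict(zip(names, results))


# Hypothetical stubs standing in for read-only connector calls.
async def fetch_quickbooks():
    return "cash data"


async def fetch_hubspot():
    return "pipeline data"


async def fetch_gmail():
    raise RuntimeError("auth error")


data = asyncio.run(pull_all({
    "QuickBooks": fetch_quickbooks,
    "HubSpot": fetch_hubspot,
    "Gmail": fetch_gmail,
}))
```

`gather` returns results in argument order, so zipping them back onto the source names is safe.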

---

## Gotcha: Slack write requires explicit confirmation

**Why it matters:** A Slack write posts to channels other people can see. Auto-posting without confirmation could embarrass the owner or spam a team.

### ✗ Bad

```
Claude: [at end of pulse]
        "I've posted this to #general."
```

The owner never asked for a Slack post; now the whole team has the financial data.

### ✓ Good

```
Claude: [at end of pulse]
        "Want me to post this to Slack? If so, which channel?"
```

Post to Slack only after the owner gives an explicit "yes" and names a channel. Never assume either one.
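
A minimal sketch of that gate, assuming the owner's reply is checked against a strict pattern. The accepted phrasing, `post_if_confirmed`, and the `send` callback are hypothetical; `send` is not a Slack API call.

```python
import re

# Assumption: only replies like "yes, #finance" or "yes, post it to #finance" count.
CONFIRMATION = re.compile(
    r"yes[\s,]+(?:post (?:it )?to )?(#[\w-]+)\.?", re.IGNORECASE
)


def post_if_confirmed(reply, text, send):
    """Call send(channel, text) only when the reply has a yes and a channel name."""
    # fullmatch rejects replies with extra words, such as "yes but not #general".
    match = CONFIRMATION.fullmatch(reply.strip())
    if match is None:
        return False
    send(match.group(1), text)  # hypothetical callback that performs the write
    return True
```

The check fails closed: an ambiguous reply posts nothing, and Claude can ask again.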
