# Output Template

This is the exact structure every pulse must follow. Do not reorder sections. Omit a section only if its connector returned no data — never leave an empty header.
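
A minimal sketch of the ordering and omission rule, assuming each `##` section has already been rendered to a string. The key names and the `assemble` helper are hypothetical; only the order and the `---` separators come from the template.

```python
from typing import Mapping, Optional

# Hypothetical keys, listed in the template's section order.
SECTION_ORDER = [
    "tldr", "cash", "revenue", "pipeline",
    "this_week", "watch_list", "priority", "appendix",
]


def assemble(sections: Mapping[str, Optional[str]]) -> str:
    """Join rendered sections in template order, skipping any with no data."""
    # Assumption: a missing key, None, or "" means the connector returned no data.
    kept = [sections[key] for key in SECTION_ORDER if sections.get(key)]
    return "\n\n---\n\n".join(kept)
```

A check that ran and found nothing still counts as content here: the Watch List would be passed in with "No urgent threads detected." rather than as `None`.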

Variables in `{{double braces}}` are placeholders; replace each with its computed value. Arrow convention: ▲ up, ▼ down, ▬ flat (<1% change in either direction). Always show the delta value after the arrow.
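
One way the arrow convention might be computed for a percentage trend is sketched here. The `trend` helper is hypothetical, and two choices are assumptions: the 1% cutoff is applied before rounding, and a zero prior value is rejected because no percentage exists for it.

```python
def trend(current: float, prior: float) -> str:
    """Hypothetical helper: return an arrow, a space, then the percentage delta."""
    if prior == 0:
        # Assumption: the caller falls back to an absolute delta in this case.
        raise ValueError("percentage change is undefined when prior is zero")
    pct = (current - prior) / abs(prior) * 100
    if abs(pct) < 1:  # Assumption: cutoff applies to the unrounded value.
        arrow = "▬"
    else:
        arrow = "▲" if pct > 0 else "▼"
    # The arrow carries the direction, so the figure is printed unsigned.
    return f"{arrow} {abs(pct):.1f}%"


print(trend(84_000, 90_000))  # ▼ 6.7%
```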

`{{CCY}}` is the business's ISO currency code from the `## Business context` block (`../../../shared/currency-and-locale.md`) — `AUD`, `GBP`, `USD`. Never emit a bare `$`.
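
A finished pulse can be checked mechanically for leftover placeholders and bare currency symbols. This is a minimal sketch; the `lint_pulse` name, the message strings, and the symbols beyond `$` are assumptions.

```python
import re


def lint_pulse(text: str) -> list:
    """Hypothetical check: return a list of problems found in a rendered pulse."""
    problems = []
    # Any double brace left in the output means a placeholder was not filled.
    if "{{" in text or "}}" in text:
        problems.append("unfilled placeholder")
    # Assumption: this symbol set is illustrative, not exhaustive.
    if re.search(r"[$£€¥]", text):
        problems.append("bare currency symbol")
    return problems
```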

---

```markdown
# Business Pulse — {{Day, Month Date, Year}}

**Overall: {{🟢|🟡|🔴}} {{one-line status, e.g. "Cash healthy, one overdue invoice needs attention."}}**

## TL;DR

- {{Most important number-backed fact, e.g. "Cash balance USD 84k, down USD 6k WoW — two large vendor payments cleared."}}
- {{Second most important, e.g. "USD 3,400 from Acme Corp is 47 days overdue — no response since Mar 12."}}
- {{Third, e.g. "Pipeline USD 128k weighted; two deals gone cold this week."}}

---

## 💰 Cash & Finance — {{🟢|🟡|🔴}}

- **Cash balance**: {{CCY}} {{BALANCE}} ({{▲|▼|▬}} {{CCY}} {{DELTA}} WoW)
- **MTD revenue**: {{CCY}} {{MTD}} vs. {{CCY}} {{PRIOR_MTD}} last month ({{▲|▼|▬}} {{PCT}}%)
- **Outstanding AR**: {{CCY}} {{AR_TOTAL}} across {{N}} open invoices

**AR aging**
- 0–30 days: {{CCY}} {{AR_0_30}}
- 31–60 days: {{CCY}} {{AR_31_60}} {{🟡 if nonzero}}
- 61+ days: {{CCY}} {{AR_61}} {{🔴 if nonzero}}

**Overdue > 30 days**
- {{customer}} — {{CCY}} {{amount}} ({{days}} days overdue)
- {{customer}} — {{CCY}} {{amount}} ({{days}} days)

---

## 📈 Revenue & Sales — {{🟢|🟡|🔴}}

- **7-day settlements**: {{CCY}} {{SETTLEMENTS}} ({{▲|▼|▬}} {{PCT}}% vs. prior 7 days)
- **PayPal**: {{CCY}} {{PAYPAL_TOTAL}} | **Square**: {{CCY}} {{SQUARE_TOTAL}} {{omit if not connected}}

**Unusual transactions**
- {{amount}} — {{counterparty}} — {{status: failed/pending/large}}
- {{or "No unusual transactions this week."}}

---

## 🔮 Pipeline — {{🟢|🟡|🔴}}

- **Weighted pipeline**: {{CCY}} {{WEIGHTED}} ({{▲|▼|▬}} {{CCY}} {{DELTA}} WoW)
- **Coverage vs. target**: {{RATIO}}x monthly target {{🟢|🟡|🔴}}
- **Closed-won this week**: {{CCY}} {{CW}} across {{N}} deals
- **New deals created**: {{N}} ({{CCY}} {{TOTAL}})

**Deals needing attention**
- {{deal name}} — {{stage}} — {{why: gone cold / slipped / stalled}}
- {{or "No deals flagged this week."}}

---

## 📅 This Week

- {{Meeting/deadline — external party, why it matters}}
- {{Meeting/deadline}}
- {{Meeting/deadline}}
{{3–5 items max. Omit internal-only calendar noise.}}

---

## ✉️ Watch List

- {{sender / source}} — {{one-line summary of what needs attention}}
- {{sender / source}} — {{summary}}
{{Or: "No urgent threads detected." — include this explicitly so the owner knows the check ran.}}

---

## ⚠️ #1 Priority

{{One specific thing to act on today. Name amounts, people, deadlines.
Not "review cash flow" — say "The USD 4,200 invoice from Acme Corp is 23 days
overdue. Call Sarah Chen at 415-555-0192 today."}}

---

## Appendix

**Window**: {{date range}}

**Sources pulled**: {{list of connectors that returned data}}

**Sources unavailable**: {{list with reason, e.g. "Gmail — auth error" or "Zoho Desk — not connected"}}

**Thresholds used**: {{note any TODO thresholds that are still defaults}}
```
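
The **AR aging** and **Overdue > 30 days** blocks can be filled from one pass over open invoices, as in this sketch. The tuple shape, the `age_receivables` helper, and the sample invoices are hypothetical. It also assumes age is counted from the due date and that invoices not yet due fall in the first bucket.

```python
from datetime import date


def age_receivables(invoices, today: date):
    """Hypothetical helper: invoices are (customer, amount, due_date) tuples."""
    buckets = {"AR_0_30": 0, "AR_31_60": 0, "AR_61": 0}
    overdue = []
    for customer, amount, due in invoices:
        # Assumption: age is days past due; not-yet-due invoices land in 0-30.
        days = (today - due).days
        if days <= 30:
            buckets["AR_0_30"] += amount
        elif days <= 60:
            buckets["AR_31_60"] += amount
        else:
            buckets["AR_61"] += amount
        if days > 30:
            overdue.append((customer, amount, days))
    # Assumption: list the oldest invoices first.
    overdue.sort(key=lambda row: row[2], reverse=True)
    return buckets, overdue


# Illustrative data only.
sample = [
    ("Customer A", 1_000, date(2026, 4, 1)),
    ("Customer B", 3_400, date(2026, 2, 26)),
    ("Customer C", 500, date(2026, 1, 15)),
]
buckets, overdue = age_receivables(sample, date(2026, 4, 14))
```

Because every invoice lands in exactly one bucket, the three bucket totals should sum to `{{AR_TOTAL}}`, which makes a cheap consistency check.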

---

## Formatting rules

1. **Amounts**: the business's currency code, then the figure — `AUD 43k` for thousands, `GBP 1.2m` for millions. No unnecessary decimals, never a bare symbol.
2. **Percentages**: one decimal for trends (e.g. "▲ 8.3%"), integers elsewhere.
3. **Dates**: human-readable in prose, using the owner's country convention ("14 Apr" for most countries, "Apr 14" for the US; see `../../../shared/currency-and-locale.md`); ISO 8601 in metadata ("2026-04-14").
4. **Arrow spacing**: `▲ USD 2k` not `▲USD 2k`.
5. **Length**: aim for one page. Two pages max. If a section balloons, tighten prose.
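
Rules 1 and 3 might be implemented as follows. This is a sketch: both helper names are hypothetical, the rounding points are assumptions, and the `exact` flag is an assumption added because the template's examples quote individual invoices in full (`USD 3,400`).

```python
from datetime import date


def fmt_amount(ccy: str, value: float, exact: bool = False) -> str:
    """Hypothetical helper: currency code, a space, then the figure."""
    size = abs(value)
    # Assumption: exact=True is used for individual invoices.
    if exact or size < 1_000:
        return f"{ccy} {value:,.0f}"
    # Assumption: switch to millions where thousands would round to "1000k".
    if size >= 999_500:
        # One decimal place, dropped when it is zero ("2.0" becomes "2").
        millions = f"{value / 1_000_000:.1f}".rstrip("0").rstrip(".")
        return f"{ccy} {millions}m"
    return f"{ccy} {value / 1_000:.0f}k"


def fmt_date(day: date, country: str) -> str:
    """Hypothetical helper for prose dates; use day.isoformat() in metadata."""
    # Assumption: country is a two-letter code and %b runs in an English locale.
    if country == "US":
        return f"{day:%b} {day.day}"
    return f"{day.day} {day:%b}"


print(fmt_amount("AUD", 43_200))             # AUD 43k
print(fmt_amount("GBP", 1_200_000))          # GBP 1.2m
print(fmt_amount("USD", 3_400, exact=True))  # USD 3,400
print(fmt_date(date(2026, 4, 14), "AU"))     # 14 Apr
```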
