# Thresholds

Red/yellow/green cutoffs for each section of the pulse. These are SMB defaults; edit them to match the owner's actual targets and plan.

Any threshold marked `# TODO: confirm with owner` should produce a note at the top of the first pulse output so the owner knows to tune it.
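
One way to collect those notes is to scan this file for the markers. This is a minimal sketch that matches the trailing `# TODO: confirm with owner` marker and assigns it to the most recent bold metric name. The function name `pending_todos` is hypothetical.

```python
import re

# Assumption: metric names are bold text at the start of a line.
METRIC = re.compile(r"^\*\*(.+?)\*\*")
# Whitespace must precede the hash, so markers quoted in backticks are skipped.
TODO = re.compile(r"\s# TODO: (confirm with owner)\s*$")


def pending_todos(text: str) -> list[tuple[str, str]]:
    """Hypothetical helper: return (metric, note) pairs still awaiting the owner."""
    metric = None
    found = []
    for line in text.splitlines():
        heading = METRIC.match(line)
        if heading:
            metric = heading.group(1)  # remember the metric for the lines below it
        todo = TODO.search(line)
        if todo and metric:
            found.append((metric, todo.group(1).strip()))
    return found
```

Tracking the last metric name matters because a marker can sit on a bullet below the name rather than on the same line.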

Amount thresholds are in the business's own currency (`../../../shared/currency-and-locale.md`): "200" means 200 of whatever the business invoices in. They mark where to pay attention, not legal limits, and do not need converting.

---

## Cash & Finance

**Cash runway**
- 🟢 ≥ 6 months  # TODO: confirm with owner
- 🟡 ≥ 3 and < 6 months
- 🔴 < 3 months
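
The runway cutoffs can be sketched as follows, assuming runway is cash on hand divided by monthly net burn (a common definition, not one this file specifies). It treats exactly 6 months as 🟢 and exactly 3 months as 🟡. The function names are hypothetical.

```python
import math


def runway_months(cash: float, monthly_net_burn: float) -> float:
    """Assumed definition: cash on hand / monthly net burn."""
    if monthly_net_burn <= 0:
        return math.inf  # assumption: no net burn means unlimited runway
    return cash / monthly_net_burn


def runway_status(months: float) -> str:
    """Hypothetical helper: map months of runway to a color."""
    if months >= 6:
        return "green"
    if months >= 3:
        return "yellow"
    return "red"


print(runway_status(runway_months(45_000, 10_000)))  # 4.5 months -> yellow
```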

**Revenue trend (MoM)**
- 🟢 ≥ 0% (flat or growing)
- 🟡 ≥ -5% and < 0%
- 🔴 < -5%
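
A minimal sketch of the month-over-month check, assuming the trend is the percent change from the prior month's revenue. Exactly 0% is 🟢 and exactly -5% is 🟡. Returning no status when the prior month had no revenue is also an assumption, and `revenue_trend_status` is a hypothetical name.

```python
from typing import Optional


def revenue_trend_status(current: float, prior: float) -> Optional[str]:
    """Hypothetical helper: color the month-over-month revenue change."""
    if prior <= 0:
        return None  # assumption: no baseline, so no trend to report
    change_pct = (current - prior) * 100 / prior
    if change_pct >= 0:
        return "green"
    if change_pct >= -5:
        return "yellow"
    return "red"


print(revenue_trend_status(current=9_700, prior=10_000))  # -3% -> yellow
```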

**AR aging**
- 🟢 No invoices past 31 days
- 🟡 Any invoice 31–60 days past due
- 🔴 Any invoice 60+ days past due OR total 61+ bucket > 10% of AR

**Overdue threshold**: any single invoice more than 30 days past due is named explicitly in the pulse, not just counted.
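
The AR aging colors and the naming rule can be sketched together. This assumes invoice-level data is available and checks the 🔴 line (60+ days past due) before the 🟡 line (31–60 days past due). The `Invoice` fields and function names are hypothetical.

```python
from dataclasses import dataclass


@dataclass
class Invoice:  # hypothetical shape for one open receivable
    number: str
    amount: float
    days_past_due: int


def ar_status(invoices: list[Invoice]) -> str:
    """Color AR aging from the open invoices."""
    total = sum(i.amount for i in invoices)
    bucket_61_plus = sum(i.amount for i in invoices if i.days_past_due >= 61)
    oldest = max((i.days_past_due for i in invoices), default=0)
    # Red: any invoice 60+ days past due, or the 61+ bucket above 10% of AR.
    if oldest >= 60 or bucket_61_plus > 0.10 * total:
        return "red"
    if oldest >= 31:
        return "yellow"
    return "green"


def invoices_to_name(invoices: list[Invoice]) -> list[str]:
    """Invoices more than 30 days past due are listed individually."""
    return [i.number for i in invoices if i.days_past_due > 30]


open_ar = [Invoice("A-1", 800, 12), Invoice("A-2", 450, 45)]
print(ar_status(open_ar), invoices_to_name(open_ar))  # yellow ['A-2']
```

With invoice-level data, a non-empty 61+ bucket already means some invoice is 60+ days past due, so the 10% test never fires on its own.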

---

## Revenue & Sales

**7-day sales trend (vs. prior 7 days)**
- 🟢 ≥ 0%
- 🟡 ≥ -10% and < 0%
- 🔴 < -10%
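
A minimal sketch of the two-window comparison, assuming the input is one sales total per day, oldest first, with at least 14 days. Exactly 0% is 🟢 and exactly -10% is 🟡. The name `weekly_sales_status` and the no-status fallback are assumptions.

```python
from typing import Optional


def weekly_sales_status(daily_totals: list[float]) -> Optional[str]:
    """Hypothetical helper: compare the last 7 days with the 7 days before them."""
    if len(daily_totals) < 14:
        return None  # assumption: skip the trend without two full windows
    recent = sum(daily_totals[-7:])
    prior = sum(daily_totals[-14:-7])
    if prior <= 0:
        return None  # assumption: no baseline, so no trend to report
    change_pct = (recent - prior) * 100 / prior
    if change_pct >= 0:
        return "green"
    if change_pct >= -10:
        return "yellow"
    return "red"


print(weekly_sales_status([100] * 7 + [90] * 7))  # 700 -> 630 is -10% -> yellow
```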

**Failed transactions**
- 🟡 Any failed transaction > 200
- 🔴 Any failed transaction > 1,000, or 3+ failures in the week
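
These rules combine an amount test with a count test, so 🔴 has to be checked first. A minimal sketch, assuming the input is the amounts of this week's failed transactions in the business's currency and that anything below both cutoffs is 🟢. The function name is hypothetical.

```python
def failed_txn_status(failed_amounts: list[float]) -> str:
    """Hypothetical helper: color one week of failed transactions."""
    largest = max(failed_amounts, default=0)
    # Red first: three small failures outrank one mid-sized failure.
    if largest > 1_000 or len(failed_amounts) >= 3:
        return "red"
    if largest > 200:
        return "yellow"
    return "green"  # assumption: below both cutoffs


print(failed_txn_status([40, 25, 60]))  # three failures -> red
```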

---

## Pipeline

**Pipeline coverage** (weighted pipeline ÷ monthly revenue target)  # TODO: confirm target with owner
- 🟢 ≥ 2x monthly target
- 🟡 ≥ 1x and < 2x
- 🔴 < 1x
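
The coverage ratio can be sketched as follows, assuming "weighted pipeline" means each open deal's amount times its win probability (a common definition, not one this file specifies). Exactly 2x is 🟢 and exactly 1x is 🟡. The function names are hypothetical.

```python
def pipeline_coverage(deals: list[tuple[float, float]], monthly_target: float) -> float:
    """Weighted pipeline / monthly revenue target.

    Assumption: each deal is (amount, win probability between 0 and 1).
    """
    if monthly_target <= 0:
        raise ValueError("monthly_target must be positive")
    weighted = sum(amount * probability for amount, probability in deals)
    return weighted / monthly_target


def coverage_status(ratio: float) -> str:
    """Hypothetical helper: map the coverage ratio to a color."""
    if ratio >= 2:
        return "green"
    if ratio >= 1:
        return "yellow"
    return "red"


ratio = pipeline_coverage([(40_000, 0.5), (20_000, 0.25)], monthly_target=20_000)
print(ratio, coverage_status(ratio))  # 1.25 yellow
```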

**Stale deal**: no activity in 7+ days → flag  # TODO: owner may prefer 14 days

**Slipped deal**: open deal with a close date in the past → always flag
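
Both flags are date comparisons, and a deal can carry both. A minimal sketch, assuming the stale check applies only to open deals and that a deal closing today has not slipped yet. The function and parameter names are hypothetical.

```python
from datetime import date


def deal_flags(
    is_open: bool,
    last_activity: date,
    close_date: date,
    today: date,
    stale_days: int = 7,  # pass 14 if the owner prefers the longer window
) -> list[str]:
    """Hypothetical helper: return the flags that apply to one deal."""
    if not is_open:
        return []  # assumption: closed deals are never flagged
    flags = []
    if (today - last_activity).days >= stale_days:
        flags.append("stale")
    if close_date < today:  # a close date of today is not yet in the past
        flags.append("slipped")
    return flags


print(deal_flags(True, date(2024, 5, 1), date(2024, 5, 9), today=date(2024, 5, 10)))
# ['stale', 'slipped']
```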

---

## Watch List

No numeric thresholds: surface every escalation or complaint found in mail or Slack. Severity depends on context, so let the owner judge it.

---

## Overall status rollup

The pulse's overall status is the worst section status. Override: if any individual risk names a specific customer, a monetary amount, and a deadline within 7 days, roll up to 🔴 regardless of section colors.
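
A minimal sketch of the rollup, where "within 7 days" runs from today through day 7. The `Risk` fields and `overall_status` are hypothetical names.

```python
from dataclasses import dataclass
from datetime import date, timedelta
from typing import Optional

SEVERITY = {"green": 0, "yellow": 1, "red": 2}


@dataclass
class Risk:  # hypothetical shape; unknown details stay None
    customer: Optional[str] = None
    amount: Optional[float] = None
    deadline: Optional[date] = None


def overall_status(sections: list[str], risks: list[Risk], today: date) -> str:
    """Worst section color, unless a specific and urgent risk forces red."""
    cutoff = today + timedelta(days=7)
    for risk in risks:
        is_specific = bool(risk.customer) and risk.amount is not None
        # Urgent: the deadline falls within the next 7 days.
        is_urgent = risk.deadline is not None and today <= risk.deadline <= cutoff
        if is_specific and is_urgent:
            return "red"
    return max(sections, key=lambda color: SEVERITY[color], default="green")


risks = [Risk("Example Co", 1_200, date(2024, 5, 14))]
print(overall_status(["green", "yellow"], risks, today=date(2024, 5, 10)))  # red
```

The override needs all three details; a risk missing the customer, the amount, or the deadline leaves the result to the section colors.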

---

## When to tune

Revisit these thresholds after 4 weeks of use. The defaults are starting points that are conservative about raising alarms, so a healthy business will see 🟢 nearly all the time. Tighten them to reflect where the owner actually wants to act.
