# More sources

Two more sources feed the same pulse: Shopify and the ledger. The pulse still builds from whatever is connected and degrades gracefully when a source is missing.

---

## Shopify

For a commerce business, Shopify data is the difference between a pulse that describes the owner's day and one that doesn't.

| Pull | Section it feeds |
|---|---|
| Orders and revenue, today and trailing 7 days | Revenue & Sales |
| Fulfillment status | Watch List — unfulfilled past SLA is the most actionable thing in the pulse |
| Refunds and returns | Watch List |
| Low-stock alerts on moving products | Watch List |

Unfulfilled orders past their promised window belong near the top. They are time-sensitive, they turn into complaints, and no other section surfaces them.
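
A minimal sketch of that Watch List check, assuming orders have already been pulled and normalized. The `Order` shape, its field names, and `overdue_orders` are hypothetical, not Shopify's own fields, and the sample orders are made up.

```python
from dataclasses import dataclass
from datetime import datetime


@dataclass
class Order:
    # Hypothetical normalized shape; map the real Shopify fields onto it.
    order_id: str
    promised_by: datetime
    fulfilled: bool


def overdue_orders(orders, now):
    """Return unfulfilled orders past their promised window, most overdue first."""
    late = [o for o in orders if not o.fulfilled and o.promised_by < now]
    # The earliest promise is the most overdue, so sort ascending.
    return sorted(late, key=lambda o: o.promised_by)


# Illustrative data only.
now = datetime(2025, 3, 10, 9, 0)
orders = [
    Order("A", datetime(2025, 3, 9), fulfilled=False),   # late
    Order("B", datetime(2025, 3, 7), fulfilled=False),   # later still
    Order("C", datetime(2025, 3, 6), fulfilled=True),    # already shipped
    Order("D", datetime(2025, 3, 12), fulfilled=False),  # still inside its window
]
watch_list = [o.order_id for o in overdue_orders(orders, now)]  # ['B', 'A']
```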

---

## The ledger — MYOB, NetSuite, QuickBooks, Xero, or Zoho Books

Whichever is connected is the system of record for cash, revenue, and AR, and the pulse reports the number the owner's bookkeeper or controller sees. Ledgers are peers (`../../../shared/connector-neutrality.md`): none takes precedence over another. Same metrics, same sections; only the tool names change (`data_sources.md`).

**Two ledgers connected: read both, total from one.** Ask which is the source of record, say which in the Appendix, and take cash, revenue, and AR totals from that one. The other supplies only what it uniquely holds.
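
One way to read "read both, total from one" in code, assuming each ledger's pull has been flattened into a dict of metrics. The function name, the metric keys, and the figures are hypothetical.

```python
# Totals that may only come from the source of record (hypothetical keys).
TOTALS = {"cash", "revenue", "ar"}


def merge_ledgers(ledgers, source_of_record):
    """Return (metrics, appendix_note) for the connected ledgers."""
    if source_of_record not in ledgers:
        raise ValueError("Ask the owner which ledger is the source of record")

    merged = dict(ledgers[source_of_record])
    for name, metrics in ledgers.items():
        if name == source_of_record:
            continue
        for key, value in metrics.items():
            # The other ledger never supplies a total, and never overrides
            # something the source of record already holds.
            if key not in TOTALS and key not in merged:
                merged[key] = value
    return merged, f"Cash, revenue, and AR totals from {source_of_record}."


# Illustrative figures only.
ledgers = {
    "Xero": {"cash": 12000, "revenue": 43200, "ar": 8000},
    "MYOB": {"revenue": 41000, "ap": 6000},
}
metrics, note = merge_ledgers(ledgers, "Xero")
```

Raising instead of defaulting keeps the ledgers peers: with no named source of record, the sketch has no basis for preferring either one.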

---

## The double-count rule

The pulse can see the same revenue in up to four places: the ledger, a processor, a storefront, and a POS.

**Pick one revenue source and say which.** Summing sources inflates the number, sometimes more than doubling it, and an owner who spots that stops trusting the whole pulse.

Order of precedence: the ledger first (whichever is connected; if two, the owner's named source of record), then the processor, then the storefront. Everything below the chosen source supplies detail (channel splits, product splits, settlement timing), not totals.

```
Revenue — AUD 43,200 MTD (source: Xero; Shopify used for product mix)
```
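
The precedence order can be sketched as a lookup. The function name and the `name`/`kind`/`mtd` keys are hypothetical, and the sketch assumes at most one processor and one storefront. The order does not rank a POS, so it is treated here as detail only. The Shopify figure is made up.

```python
# POS is absent because the precedence order does not rank it.
PRECEDENCE = ("ledger", "processor", "storefront")


def pick_revenue_source(connected, source_of_record=None):
    """Return (chosen source or None, names of detail-only sources)."""
    for kind in PRECEDENCE:
        candidates = [s for s in connected if s["kind"] == kind]
        if not candidates:
            continue
        if kind == "ledger" and len(candidates) > 1:
            # Ledgers are peers: only the owner's answer breaks the tie.
            candidates = [s for s in candidates if s["name"] == source_of_record]
            if not candidates:
                raise ValueError("Ask the owner which ledger is the source of record")
        # Assumption: at most one processor and one storefront are connected.
        chosen = candidates[0]
        return chosen, [s["name"] for s in connected if s is not chosen]
    return None, [s["name"] for s in connected]


connected = [
    {"name": "Shopify", "kind": "storefront", "mtd": 39000},  # illustrative
    {"name": "Xero", "kind": "ledger", "mtd": 43200},
]
chosen, detail = pick_revenue_source(connected)
revenue = chosen["mtd"]  # 43200, not the 82200 a sum of both would give
```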

### One source double-counts too

Picking a single source is not enough. QuickBooks' own sales-by-customer summary returns two rows for any customer that has sub-customers or jobs beneath it: a summary row for the parent, and a separate total row carrying the identical figure. The report's built-in top-customer list includes both.

So that customer appears twice in any ranking built straight off those rows (once under its own name, once as "Total for" that name), and every concentration figure computed from them is overstated.

Before ranking or summing, drop rows whose metadata type marks them as a total. Keep the parent summary row. Skipping this step guarantees the error on any book that uses jobs or sub-customers, which in the trades is most of them.
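
A minimal sketch of the filter and what it does to a concentration figure. The `type` key and its values, the helper names, the customers, and the amounts are all hypothetical; check the actual report metadata for how a total row is marked.

```python
def drop_total_rows(rows):
    """Keep parent summary rows and plain rows; drop duplicate total rows."""
    # Assumption: total rows are marked type == "total" after normalization.
    return [r for r in rows if r["type"] != "total"]


def top_n_share(rows, n, revenue):
    """Share of revenue held by the n largest rows."""
    ranked = sorted(rows, key=lambda r: r["amount"], reverse=True)
    return sum(r["amount"] for r in ranked[:n]) / revenue


# Illustrative rows: Acme has jobs beneath it, so it shows up twice.
rows = [
    {"name": "Acme", "type": "summary", "amount": 5000},
    {"name": "Total for Acme", "type": "total", "amount": 5000},
    {"name": "Birch", "type": "data", "amount": 3000},
    {"name": "Cedar", "type": "data", "amount": 2000},
]
clean = drop_total_rows(rows)
revenue = sum(r["amount"] for r in clean)   # 10000

raw_share = top_n_share(rows, 2, revenue)     # 1.0: Acme counted twice
clean_share = top_n_share(clean, 2, revenue)  # 0.8: Acme and Birch
```

Filtering on the type rather than on the "Total for" text avoids dropping a real customer whose name happens to start that way.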

---

## Scheduled presets

| Preset | When | Shape |
|---|---|---|
| Monday | Start of week | Full pulse, forward-looking. What's coming, what needs attention |
| Friday | End of week | Recap. What moved, what closed, what slipped |

Same skill, different framing.

**The two are genuinely different documents.** Monday should lead with the week's commitments and the single most important thing to act on. Friday should lead with what actually happened against what was expected. A Friday recap that reads like a Monday brief is a Monday brief sent on the wrong day.

Offer a cadence once, after a pulse the owner found useful. Don't ask twice.
