---
name: call-list
description: Builds today's call list. Runs lead-triage to rank the top-5 leads most worth calling, supplies talking points from email history, blocks time on the calendar, and drafts follow-up messages. Trigger on "call list," "who am I calling today," "top five to call today," or "block time for calls." An owner who wants leads scored or ranked with no calendar blocks routes to lead-triage directly. Accepts optional count and date arguments.
---

Run the lead prioritization. Scan the pipeline, rank by urgency and opportunity, pull relevant email context, and get the owner ready to make calls.

Parse arguments:
- `--n` (default: `5`) — number of leads to surface (1–10)
- `--date` (default: today) — date to build the call list for (`YYYY-MM-DD`)
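
A minimal sketch of these argument rules using Python's `argparse`. The helper names are hypothetical, and rejecting an out-of-range `--n` (rather than clamping it) is an assumption.

```python
import argparse
from datetime import date


def lead_count(value: str) -> int:
    """Hypothetical validator for the 1-10 range on --n."""
    n = int(value)
    # Assumption: out-of-range values are rejected, not clamped.
    if not 1 <= n <= 10:
        raise argparse.ArgumentTypeError("--n must be between 1 and 10")
    return n


def parse_args(argv: list[str]) -> argparse.Namespace:
    """Hypothetical parser for the two optional arguments."""
    parser = argparse.ArgumentParser(prog="call-list")
    parser.add_argument("--n", type=lead_count, default=5)
    # fromisoformat turns YYYY-MM-DD into a date; the default is today.
    parser.add_argument("--date", type=date.fromisoformat, default=date.today())
    return parser.parse_args(argv)
```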

## Step 1 — Pipeline scan (lead-triage)

Run the `lead-triage` skill workflow for the pull and the scoring. It owns the HubSpot field list, the four-dimension model, the note-body urgency fetch, the flat-score guard, and the enrichment leg; do not rebuild any of that here. With Apollo or Clay connected, the enrichment leg supplies company fit for leads that have no company on file. It is metered, so lead-triage asks once about the credit cost; pass that question through to the owner rather than answering it.

Then, for each lead that lead-triage keeps, pull the last 3 emails per contact from Mail and use them for the talking points.
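
The email-context trim could look like this minimal sketch. It assumes messages are already fetched; the `contact` and `sent_at` fields and the function name are hypothetical, not the Mail connector's schema.

```python
def recent_emails(emails: list[dict], contacts: list[str], per_contact: int = 3) -> dict:
    """Hypothetical helper: keep the newest `per_contact` emails per lead."""
    by_contact = {contact: [] for contact in contacts}
    # Assumed fields: "contact" (lead key) and "sent_at" (sortable timestamp).
    for email in sorted(emails, key=lambda e: e["sent_at"], reverse=True):
        bucket = by_contact.get(email["contact"])
        # Skip contacts that are not in the list and buckets that are full.
        if bucket is not None and len(bucket) < per_contact:
            bucket.append(email)
    return by_contact
```

A lead with no email history keeps an empty list, so it can still get a call card built from deal context.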

## Step 2 — Rank and select top N

Take lead-triage's ranking and select the top `--n`. Return exactly `--n` leads whenever that many exist, regardless of pipeline size. Break ties in favor of leads with unanswered inbound signals. If lead-triage reports flat scores, present its CRM-fact ladder order instead and say so.
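
A minimal sketch of the selection rule. The `Lead` fields and the `ladder` argument are hypothetical stand-ins for lead-triage's output, and returning every lead when fewer than `--n` exist is an assumption.

```python
from dataclasses import dataclass
from typing import Optional


@dataclass
class Lead:
    # Hypothetical shape; lead-triage owns the real fields and scores.
    name: str
    score: float
    unanswered_inbound: bool


def select_top(
    leads: list[Lead], n: int, ladder: Optional[list[Lead]] = None
) -> tuple[list[Lead], bool]:
    """Return (selected leads, used_ladder). Pass `ladder` only on flat scores."""
    if ladder is not None:
        return ladder[:n], True
    # Highest score first; on a tie, unanswered inbound sorts earlier.
    ranked = sorted(leads, key=lambda l: (-l.score, not l.unanswered_inbound))
    # Assumption: with fewer than n leads, all of them are returned.
    return ranked[:n], False
```

Because `sorted` is stable, any remaining ties keep lead-triage's original order. The `used_ladder` flag is the cue to tell the owner which order they are seeing.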

For each selected lead, produce a call card:

```
{Rank}. {Contact Name} — {Company}
Deal: {currency code} {amount} | Stage: {stage} | Last contact: {X days ago}
Signal: {most recent activity}

TALKING POINTS
• {point from email/deal context}
• {point from email/deal context}
• {open question to ask}

GOAL FOR THIS CALL: {one sentence — advance to next stage / re-engage / close}
```
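
One way to fill the card template, as a sketch. The dictionary keys are hypothetical.

```python
from datetime import date


def call_card(rank: int, lead: dict, today: date) -> str:
    """Hypothetical renderer; the keys on `lead` are assumed, not HubSpot names."""
    days = (today - lead["last_contact"]).days
    lines = [
        f"{rank}. {lead['name']} \u2014 {lead['company']}",
        f"Deal: {lead['currency']} {lead['amount']} | Stage: {lead['stage']}"
        f" | Last contact: {days} days ago",
        f"Signal: {lead['signal']}",
        "",
        "TALKING POINTS",
        *(f"\u2022 {point}" for point in lead["points"]),
        "",
        f"GOAL FOR THIS CALL: {lead['goal']}",
    ]
    return "\n".join(lines)
```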

## Step 3 — Calendar block

For each lead on the list, offer to block 20 minutes on the owner's calendar for the target date.

Show the proposed calendar entries:
```
{time slot} — Call: {Contact Name} ({Company})
```

Wait for the owner to confirm which calls to block before creating calendar events.
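
A minimal sketch of finding 20-minute slots, assuming a first-fit walk through the day. The working window (`day_start`, `day_end`), the `busy` list of intervals, and back-to-back placement are assumptions; the function only proposes times and creates nothing.

```python
from datetime import datetime, timedelta

BLOCK = timedelta(minutes=20)


def propose_slots(
    count: int,
    busy: list[tuple[datetime, datetime]],
    day_start: datetime,
    day_end: datetime,
) -> list[datetime]:
    """Hypothetical first-fit planner: return up to `count` free start times."""
    slots = []
    cursor = day_start
    # The sentinel interval makes the loop fill the gap after the last event.
    for start, end in sorted(busy) + [(day_end, day_end)]:
        # Assumption: calls are placed back to back with no buffer.
        while len(slots) < count and cursor + BLOCK <= min(start, day_end):
            slots.append(cursor)
            cursor += BLOCK
        cursor = max(cursor, end)
    return slots
```

On a full day the result can be shorter than `count`, so some leads may have no proposed slot.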

## Step 4 — Draft follow-ups

For any lead that has an unanswered email older than 3 days, draft a brief follow-up:
```
Subject: Re: {thread subject}

Hi {first name},

{One sentence referencing prior conversation}. {One sentence with a clear next step or question}.

{Sign-off}
```
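
The eligibility check and subject line might be sketched as follows. The `awaiting_reply` flag is a hypothetical input (this skill does not say which side owes the reply).

```python
from datetime import date


def needs_follow_up(awaiting_reply: bool, last_email: date, today: date) -> bool:
    """Hypothetical check: unanswered and strictly older than 3 days."""
    return awaiting_reply and (today - last_email).days > 3


def reply_subject(thread_subject: str) -> str:
    """Build the subject line."""
    return f"Re: {thread_subject}"
```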

## Connector failures

- **HubSpot unreachable:** stop and tell the owner; lead scoring requires CRM data.
- **Mail unreachable:** skip the email-context pull in Step 1 and the follow-up drafts in Step 4, and note "Mail not connected — email context and follow-up drafts skipped" in the output. Calendar blocking in Step 3 still runs.
- **Google Calendar unreachable:** skip calendar blocking and note it.
- **Lead-data connector unreachable, or the owner declines the enrichment spend:** company fit stays flat for leads with no company on file. Say so in the output rather than presenting the order as fit-ranked.
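
These failure rules can be sketched as a small planner. The connector keys, step names, and every note except the Mail one are hypothetical labels.

```python
def plan_run(reachable: set[str], enrichment_approved: bool) -> tuple[list[str], list[str]]:
    """Hypothetical planner: return (steps to run, notes for the owner)."""
    # HubSpot is the only hard dependency.
    if "hubspot" not in reachable:
        return [], ["Stopped: lead scoring requires CRM data"]
    steps = ["score", "email_context", "select", "calendar", "follow_ups"]
    notes = []
    if "mail" not in reachable:
        steps = [s for s in steps if s not in ("email_context", "follow_ups")]
        notes.append("Mail not connected \u2014 email context and follow-up drafts skipped")
    if "calendar" not in reachable:
        steps.remove("calendar")
        notes.append("Calendar blocking skipped")
    # "lead_data" is an assumed key covering Apollo or Clay.
    if "lead_data" not in reachable or not enrichment_approved:
        notes.append("Company fit is flat for leads with no company on file")
    return steps, notes
```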

## Approval gates

- **Never send emails automatically.** Present drafts for owner approval only.
- **Never create calendar blocks without owner confirmation.** Show the proposed list first.
- **Never update HubSpot deal stages automatically.**
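
A minimal sketch of the three gates as one deny-by-default filter. The action kinds and the `id` field are hypothetical, and per-item approval is an assumption.

```python
# Hypothetical action kinds, one per gate.
GATED = {"send_email", "create_calendar_block", "update_deal_stage"}


def cleared_actions(proposed: list[dict], approved_ids: set[str]) -> list[dict]:
    """Keep ungated actions, plus gated ones the owner approved by id."""
    return [
        action
        for action in proposed
        if action["kind"] not in GATED or action["id"] in approved_ids
    ]
```

With no approvals, nothing gated passes, so silence from the owner never counts as consent.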

## Output

Present the ranked call list with talking points. Then show the proposed calendar blocks and ask for confirmation. Finally, show the follow-up drafts and ask which to send.

Alongside the chat summary (never replacing it), render the list as a CALL SHEET artifact using the house style (`../../shared/artifact-style.md`): something the owner prints and works from while dialing. Use print-friendly rows, one per lead, each with the call goal, two or three short talking points, and a blank outcome line to scribble on. This is a work sheet, not a dashboard: no stat tiles, no charts.

## Closing offer

Close with one line on what got built, then the single most relevant next step with its trigger phrase, usually "write this outreach" (`outreach-composer`) for the leads that need email instead of a call. Add up to two others: "fill my funnel" (`/grow-pipeline`) or "update the CRM" (`crm-autopilot`). Offer three at most, and skip anything the owner declined earlier this session.
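
As a sketch, assuming candidates arrive in relevance order and declines are tracked by target name (both assumptions; the function name is hypothetical):

```python
# Trigger phrase and target pairs; the order is the assumed default relevance.
OFFERS = [
    ("write this outreach", "outreach-composer"),
    ("fill my funnel", "/grow-pipeline"),
    ("update the CRM", "crm-autopilot"),
]


def closing_offers(candidates: list[tuple[str, str]], declined: set[str]) -> list[tuple[str, str]]:
    """Hypothetical helper: drop declined targets, then cap at three."""
    return [offer for offer in candidates if offer[1] not in declined][:3]
```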

## Using a tool that isn't listed

The connectors named in this skill are the tested paths, not a hard limit. If the owner wants this flow to use a tool that isn't connected or listed, offer `build-connector`. It checks the connector directory first, falls back to Zapier, and never hand-builds against a raw API. Once the connection exists, the tool joins this skill like any other optional connector, under the same approval gates.
