---
name: canva-creator
description: >
  Takes an approved content brief and executes a campaign end-to-end: builds
  the posting calendar, generates Canva designs for social posts, drafts
  caption and email copy, and stages social sends in HubSpot. Canva is used
  for social posts only (Instagram, Facebook, X, LinkedIn) — email content
  is drafted as plain text and surfaced inline for the owner to send from
  their own tool. Every step requires explicit owner approval. This is the
  one-shot campaign executor: a finished brief goes in, a complete campaign
  comes out. Use when the owner hands off an approved brief or points at one
  — "run this brief," "execute the campaign," "turn this brief into posts,"
  "build the campaign from the plan we approved." For day-to-day posting with
  no brief — "I need to post more," "what should we post" — use
  social-content-engine instead; it owns the standing calendar.
---

# Canva Creator

## Scope

This skill takes an approved brief through five sequential stages, each gated
by owner approval:

```
brief → calendar → asset inventory → Canva designs → copy → HubSpot staging
```

| Path | Channels | What this skill produces |
|------|----------|--------------------------|
| Canva (social) | Instagram, Facebook, X/Twitter, LinkedIn | Canva design + caption + scheduled HubSpot post |
| Text-only | Email (newsletter, marketing, drip) | Subject + preheader + body, surfaced inline for the owner to send |

**Canva is not used for email rows under any circumstance**: no templates,
no autofill, no design copies, no asset uploads, no exports. Email graphics
are out of scope for two reasons: email-template autofill produces
placeholder graphics when image slots exceed available photos, and variation
thumbnails fail to render in chat previews. If the owner asks for a Canva
email design, see `reference/gotchas.md` for the redirect language.

---

## Pre-flight

Before Stage 1, confirm:

1. **Brief.** The user has referenced or pasted an approved brief. If not:
   "I'll need the content brief before I can build the campaign. Do you
   have one from the content-strategy skill, or would you like to write
   one now?"

2. **Canva tier.** Pro/Teams require manual template selection from the
   user's library (no autofill API). Enterprise can autofill from brand
   templates.

3. **HubSpot tier.** Social staging requires Marketing Hub Professional.
   Starter or Free → skip Stage 5 and export a CSV instead
   (see [reference/hubspot-staging.md](reference/hubspot-staging.md)).

4. **Brand assets.** If a storefront is connected (Shopify or Square, treated
   as peers per `../../shared/connector-neutrality.md`), read the product
   list first: titles, image URLs, and prices for every product the brief
   names. This is read-only: nothing is uploaded to Canva until Stage 2
   step 5, and then only the images the approved calendar's slots need.
   That list is the starting photo inventory; ask only about products the
   store has no image for. The pull rules (which fields to read, the
   price-claim rule) are in
   [../social-content-engine/reference/shopify-assets.md](../social-content-engine/reference/shopify-assets.md)
   (written for Shopify; Square's catalog images follow the same steps
   from the tool inventory). With no storefront, confirm either the path
   to product photos on disk or that the brand kit is live in Canva.

5. **Generation budget.** Estimate the campaign's Canva volume and surface
   it before Stage 1 begins. Default is 3 candidates per Canva-bound row;
   each design costs ~5 API calls (autofill + export + polling).

   ```
   Generation budget for this campaign:
     Canva (social) rows: 8
     Candidates per row:  3   (default — say "single candidate" to use 1)
     Total designs:       24
     API calls (approx):  ~120  (autofill + export + polling)

   Canva limit: 100 requests/minute. This will take ~2-3 minutes of
   generation, well within your tier limits. Proceed?
   ```

   If the projected total designs exceeds 30, recommend single-candidate
   mode upfront — large campaigns run out of headroom fast. The owner can
   override the default to 1, 2, or 3 candidates per row before Stage 1
   starts. Lock the chosen value for the entire session.
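
The budget arithmetic in step 5 can be sketched as follows. This is a minimal
sketch: the constants (3 candidates, ~5 calls per design, the 30-design
threshold) come from the pre-flight rules, while `Budget` and
`estimate_budget` are hypothetical names.

```python
from dataclasses import dataclass

CALLS_PER_DESIGN = 5        # approximate: autofill + export + polling
SINGLE_MODE_THRESHOLD = 30  # recommend 1 candidate above this many designs


@dataclass(frozen=True)
class Budget:
    """Hypothetical container for the numbers shown to the owner."""
    designs: int
    api_calls: int
    recommend_single: bool


def estimate_budget(canva_rows: int, candidates: int = 3) -> Budget:
    """Hypothetical helper: project Canva volume for the campaign."""
    if candidates not in (1, 2, 3):
        raise ValueError("candidates per row must be 1, 2, or 3")
    designs = canva_rows * candidates
    return Budget(
        designs=designs,
        api_calls=designs * CALLS_PER_DESIGN,
        # Nothing to recommend if the owner is already on 1 candidate.
        recommend_single=designs > SINGLE_MODE_THRESHOLD and candidates > 1,
    )
```

Eight rows at the default give 24 designs and ~120 calls. Eleven rows give 33
designs, which crosses the threshold.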

---

## Workflow

### Stage 1 — Posting calendar

Pull from the brief: content themes, channels, cadence, hard dates
(launches, sales, holidays).

Build a calendar table with a `Path` column that routes every row to either
Canva or text-only drafting:

| Date | Channel | Path | Theme | Asset type | Caption/Subject angle |
|------|---------|------|-------|------------|-----------------------|
| Jun 2 | Instagram feed | Canva (social) | Linen launch | Square post | "finally, a dress…" |
| Jun 5 | Email | Text-only | Linen launch | Email body | "Linen that actually breathes" |

Tag every email-channel row as `Text-only` before presenting. Cap at 30
days unless the brief specifies otherwise. Flag scheduling conflicts (two
posts same day for the same product) up front.
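
A minimal sketch of the routing, cap, and conflict checks. It assumes each row
is a dict with `date`, `channel`, and `product` keys, and that a channel name
starts with its platform (as in "Instagram feed"). The function names and row
shape are hypothetical.

```python
from collections import Counter
from datetime import date

SOCIAL_PLATFORMS = {"instagram", "facebook", "x", "x/twitter", "linkedin"}


def assign_path(channel: str) -> str:
    """Hypothetical router. Assumes the first word names the platform."""
    platform = channel.lower().split()[0]
    if platform == "email":
        return "Text-only"
    if platform in SOCIAL_PLATFORMS:
        return "Canva (social)"
    # Never default an unknown channel to Canva; ask the owner instead.
    raise ValueError(f"unknown channel: {channel}")


def find_conflicts(rows: list) -> list:
    """Return (date, product) pairs that appear on more than one row."""
    counts = Counter((row["date"], row["product"]) for row in rows)
    return [pair for pair, count in counts.items() if count > 1]


def rows_past_cap(rows: list, start: date, cap_days: int = 30) -> list:
    """Return rows outside the window. Assumes the start date is day 1."""
    return [row for row in rows if (row["date"] - start).days >= cap_days]
```

Raising on an unknown channel is deliberate: a silent default could send an
email row down the Canva path.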

**Checkpoint 1.** Present the calendar. Ask: "Does this match the plan?
Any dates to shift, channels to add, or themes to swap?" Iterate until
approved, then restate the split out loud — "N rows go through Canva, M
rows go through text-only drafting" — before moving on. Catching a
miscategorization here is free; catching it after generating designs
isn't.

---

### Stage 2 — Asset inventory (Canva rows only)

Email rows skip this stage entirely. For each `Canva (social)` row, build
a manifest of what the template needs and what's already available.

1. **Enumerate every image slot by name.** Square Instagram posts usually
   have 1-2 image slots; carousels and product grids can have 5+. List
   them individually (`Header_Image`, `Product1_Image`, `Product2_Image`,
   …) — never roll them up as "product images."
   - Enterprise: read field names from `dataset[].label` on the brand
     template (`GET /v1/brand-templates/{id}`).
   - Pro/Teams: count every distinct image rectangle in the template.

2. **Inventory available assets.**
   - Text content from the brief (product names, offer copy, taglines,
     pricing).
   - Product image URLs read from the connected storefront at pre-flight
     (uploaded in step 5, only for the slots the gap table needs, and
     recorded by `asset.id` then).
   - Product photos already uploaded to Canva (`GET /v1/assets`) or on the
     owner's disk.
   - Brand kit colors and fonts (Enterprise).

   A price in a caption comes from the storefront's returned value or the
   brief, never from memory.

3. **Build the slot-by-slot gap table.** One table row for every slot in
   every design, not one row per design.

   | Date | Slot name | Slot kind | Available asset | Status |
   |------|-----------|-----------|-----------------|--------|
   | Jun 2 | Hero_Image | image | bloom_summer.jpg → asset_id pending | upload |
   | Jun 2 | Headline | text | "Summer linen, finally" | ready |
   | Jun 9 | Product1_Image | image | — | **MISSING** |

4. **Resolve slot/asset mismatches with the owner.** If the template has
   more image slots than the brief provides photos, pause and ask:

   ```
   The "Summer Carousel" template has 5 image slots. The brief gave me 1
   photo (bloom_summer.jpg). How should I fill the other 4?

     1. Reuse the same photo across all 5 slots
     2. You send me 4 more photos (file paths)
     3. Pick a simpler template with fewer slots
   ```

   No generation calls until the owner picks. Generating with empty slots
   produces designs full of Canva's default landscape placeholders.

5. **Upload missing photos and capture verified asset IDs.** Upload via
   `POST /v1/asset-uploads`, then poll `GET /v1/asset-uploads/{job_id}`
   until `status == "success"`. Record `asset.id` from the response — this
   is the only value that works in an autofill image field. Passing an
   empty string, a URL, a file path, or a stale ID silently renders
   Canva's stock landscape graphic instead of the photo.

6. **Confirm the manifest.** Show the owner the completed slot-by-slot
   table with every slot resolved and every image `asset.id` confirmed.
   This is the last stop before Canva API calls.
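
The gap table and the manifest check can be sketched as below. The statuses
(`ready`, `upload`, `MISSING`) mirror the table in step 3. The function names
are hypothetical, and the asset ID test is an assumed heuristic, not Canva's
ID format.

```python
IMAGE_SUFFIXES = (".jpg", ".jpeg", ".png", ".webp")


def looks_like_asset_id(value: str) -> bool:
    """Assumed heuristic: reject empty strings, URLs, and file paths."""
    if not value or "/" in value or "\\" in value:
        return False
    return not value.lower().endswith(IMAGE_SUFFIXES)


def build_gap_table(slots: dict, values: dict, pending_files: dict) -> list:
    """Hypothetical helper: one (slot, kind, status) row per slot.

    slots maps slot name to "image" or "text"; values holds brief text or
    uploaded asset IDs; pending_files holds photos not yet uploaded.
    """
    table = []
    for name, kind in slots.items():
        value = values.get(name, "")
        if kind == "text":
            status = "ready" if value.strip() else "MISSING"
        elif looks_like_asset_id(value):
            status = "ready"
        elif name in pending_files:
            status = "upload"
        else:
            status = "MISSING"
        table.append((name, kind, status))
    return table


def manifest_ready(table: list) -> bool:
    """Generation may start only when every slot is resolved."""
    return all(status == "ready" for _, _, status in table)
```

The heuristic cannot detect a stale ID, so the visual check in Stage 3 is
still required.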

---

### Stage 3 — Canva design generation

Before any Canva API call, re-read the calendar and drop any row whose
`Path` is not `Canva (social)`. Email rows do not pass through this
stage.

Generate designs **one calendar row at a time**, with 3 candidates per row
(or the value chosen at pre-flight). Each row follows the same loop:
generate candidates → verify → export → visually check → retry failures
→ present → wait for owner pick → next row. Pause 30 seconds between
rows. This caps the burst at 3 generations + 3 exports per ~30s — well
under Canva's 100 req/min rate limit. Do not parallelize multiple rows;
one row at a time is the protection that keeps the owner from hitting
quota mid-campaign.
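
A minimal sketch of that pacing: parallel within a row, sequential across
rows. `generate` and `present` are hypothetical callbacks standing in for the
Canva calls and the owner's pick, and the row dict shape is an assumption.

```python
import time
from concurrent.futures import ThreadPoolExecutor
from functools import partial


def run_rows(rows, generate, present, candidates=3, pause=30, sleep=time.sleep):
    """Hypothetical driver.

    generate(row, n) builds candidate n for a row; present(row, results)
    blocks until the owner picks one and returns the pick.
    """
    # Email rows are dropped before any Canva work starts.
    canva_rows = [row for row in rows if row["path"] == "Canva (social)"]
    picks = []
    for index, row in enumerate(canva_rows):
        if index > 0:
            sleep(pause)  # gap between rows, not before the first one
        # The pool closes before the next row opens, so rows never overlap.
        with ThreadPoolExecutor(max_workers=candidates) as pool:
            results = list(pool.map(partial(generate, row), range(candidates)))
        picks.append((row, present(row, results)))
    return picks
```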

**Polling cadence.** Poll job status every 3-5 seconds, not faster.
Tighter intervals burn quota without speeding up completion.
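
One way to hold that cadence for upload, autofill, and export jobs alike.
`poll_job` and `fetch_job` are hypothetical names; the 120-second timeout is
this example's own choice.

```python
import time


def poll_job(fetch_job, interval=4.0, timeout=120.0,
             sleep=time.sleep, clock=time.monotonic):
    """Hypothetical poller. fetch_job() returns a dict with a "status" key."""
    if not 3 <= interval <= 5:
        raise ValueError("poll every 3-5 seconds")
    deadline = clock() + timeout  # the example's own timeout, not a Canva limit
    while True:
        job = fetch_job()
        # Stop on success, or when the job carries an error.
        if job["status"] == "success" or job.get("error"):
            return job
        if clock() + interval > deadline:
            raise TimeoutError("job still running at the deadline")
        sleep(interval)
```

The caller still has to check that the returned status is `"success"`, since
a failed job also ends the loop.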

**Preview URLs — only one type is safe to embed.** Autofill responses
return `design.canva.ai` thumbnails that expire within minutes; embedding
them as markdown images produces broken "Show Image" placeholders.
Permanent export URLs (hosted on `export-download.canva.com` or returned by
the `export-design` MCP tool) do not expire. Native Cowork carousels render
the autofill
result directly using the connector's authenticated session — let them
render on their own, don't re-embed.
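
A small guard for that rule, sketched as an allowlist. `safe_to_embed` is a
hypothetical name, and it checks only for the `export-download.canva.com`
host; URLs returned by the `export-design` MCP tool are also safe to embed.

```python
from urllib.parse import urlparse

# The export host named above.
EXPORT_HOSTS = {"export-download.canva.com"}


def safe_to_embed(url: str) -> bool:
    """Hypothetical check: True only for HTTPS URLs on an export host."""
    parsed = urlparse(url)
    # Compare the parsed hostname, not a substring of the whole URL.
    return parsed.scheme == "https" and parsed.hostname in EXPORT_HOSTS
```

An allowlist fails closed: an unfamiliar thumbnail host is rejected along with
`design.canva.ai`.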

#### Row loop

1. **Resolve template.** (Once per session — same template across rows
   unless the calendar mixes asset types.)
   - Enterprise: `GET /v1/brand-templates` filtered by asset type.
   - Pro/Teams: `GET /v1/designs?ownership=any&query={template name}`,
     surface top 3 to the owner, confirm one before generating.

2. **Generate the row's candidates in parallel.** Fire the row's 3
   candidates simultaneously (or N from pre-flight).
   - Enterprise: `POST /v1/autofills` per candidate with the template ID
     and field values. Poll all jobs concurrently.
   - Pro/Teams: `POST /v1/designs` to create copies. Describe the text and
     image edits the owner applies in Canva; collect design IDs back.

3. **Verify job status.** For each candidate, confirm
   `GET /autofills/{job_id}` returned `status == "success"` and
   `result.design.id` is present. Handle errors per-design:
   - `JOB_FAILED` → read `job.error.message`, fix the field values or
     asset IDs, retry once.
   - `RATE_LIMIT_EXCEEDED` (first hit this session) → wait 60s, retry
     that one candidate once. This handles transient spikes.
   - `RATE_LIMIT_EXCEEDED` (second hit this session) **or** any
     `quota_exceeded` / daily-cap error → stop generation immediately.
     Do not retry. Surface progress and ask:

     ```
     Canva is rate-limiting the campaign. Status so far:
       ✓ Generated:  Posts 1-4 (12 designs)
       ⏸ Remaining:  Posts 5-8 (12 designs not yet generated)

     How should I proceed?
       1. Switch to 1 candidate per remaining row (4 designs total) — finishes now
       2. Pause campaign — resume in 60 minutes when quota refills
       3. Stop generation — work with what we have, move to captions
     ```

     Wait for the owner's choice. Do not loop on retry.

4. **Export each successful candidate to a permanent PNG.** Fire the
   row's exports in parallel.
   - REST: `POST /v1/exports` with `format.type: "png"`, poll
     `GET /v1/exports/{job_id}` until success, capture `urls[0]`.
   - Canva MCP: `export-design` with the design ID.

   These permanent URLs are what get embedded in previews and attached to
   the HubSpot post later. The autofill response thumbnail is never used
   downstream.

5. **Visually verify each export.** Look at the image and reject any of
   these — they all indicate an unfilled slot or wrong asset:
   - Generic landscape with clouds and green hills (Canva's default
     placeholder)
   - Solid gray rectangles where a photo should be
   - Lorem-ipsum or template-default text
   - Subject that doesn't match the brief (wrong product, wrong brand)

   If a candidate fails verification: re-check the manifest for the
   affected slot, fix the `asset.id`, regenerate that single candidate,
   re-export, re-verify.

6. **Retry per-candidate on partial failure.** If 1 of N candidates in
   the row failed at Step 3 or 5, regenerate just that one — don't redo
   the whole row and don't present a partial broken carousel. If the
   second attempt also fails:

   ```
   The third candidate for the Jun 9 post keeps failing — Canva returned
   [error / rendered placeholder]. How should I proceed?

     1. Skip it — present the other 2 and move on
     2. Swap to a simpler template for just this candidate
     3. Try once more with a different photo
   ```

7. **Present the row's candidates.** Let the native Cowork carousel
   render the autofill tool result. Below it, add a text prompt:

   ```
   Jun 9 candidates are ready — scroll through the carousel above.
   Which one should I use for the Jun 9 post?
   ```

   If the carousel doesn't render or one position is broken, embed the
   permanent export PNG URLs from Step 4 instead. Final fallback: link to
   the design's Canva edit URL (`https://www.canva.com/d/{design_id}`).
   Never re-embed `design.canva.ai` URLs.

8. **Once the owner picks, pause 30 seconds, then move to the next row.**
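
The failure handling in steps 3, 5, and 6 can be sketched as one policy object
that lives for the whole session. The class, the action names, and the
`VISUAL_CHECK_FAILED` code are hypothetical. Stopping on an unrecognized code
is an assumption that also covers daily-cap errors.

```python
class RetryPolicy:
    """Hypothetical policy: maps a candidate failure to the next action."""

    def __init__(self):
        self.rate_limit_hits = 0  # counted per session, not per row
        self.retried = set()      # candidates that already used their retry

    def decide(self, candidate_id: str, code: str) -> str:
        if code == "RATE_LIMIT_EXCEEDED":
            self.rate_limit_hits += 1
            if self.rate_limit_hits == 1:
                return "wait_60s_then_retry"
            return "stop_and_ask"
        # VISUAL_CHECK_FAILED is a hypothetical local code for step 5.
        if code in ("JOB_FAILED", "VISUAL_CHECK_FAILED"):
            if candidate_id in self.retried:
                return "ask_about_candidate"
            self.retried.add(candidate_id)
            return "fix_then_retry"
        # quota_exceeded, daily caps, and unknown codes are never retried.
        return "stop_and_ask"
```

Keying retries by candidate means one bad candidate never triggers a
regeneration of its siblings.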

**Checkpoint 2.** Satisfied once the owner has picked one design per
`Canva (social)` row. If they ask to regenerate a candidate, regenerate
only that one.

---

### Stage 4 — Copy drafting

For each calendar row, draft the copy. Social rows get a caption; email
rows get a full email.

**Social captions** — Instagram, Facebook, X, LinkedIn:

- Length: channel-appropriate (Instagram ≤ 2,200 chars; Facebook ≤ 500
  recommended; X ≤ 280).
- Structure: hook → one product benefit → CTA → 3-5 hashtags (not 30).
- Voice: match the brief's tone markers. If the brief says "casual and
  friendly," don't write corporate copy.
- No filler. No "Exciting news!" or "We're thrilled to announce." Open
  with the value.
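
The mechanical caption rules can be checked with a short lint pass. This is a
sketch: `lint_caption` is a hypothetical name, `len()` only approximates how
each platform counts characters, and channels with no limit listed here skip
the length check.

```python
import re

MAX_CHARS = {"instagram": 2200, "facebook": 500, "x": 280}  # Facebook is advisory
FILLER = ("exciting news", "we're thrilled to announce")


def lint_caption(channel: str, caption: str) -> list:
    """Hypothetical lint: return a list of problems, empty if none found."""
    problems = []
    limit = MAX_CHARS.get(channel.lower())
    # Assumption: len() is close enough to the platform's own count.
    if limit is not None and len(caption) > limit:
        problems.append(f"over {limit} chars")
    hashtags = re.findall(r"(?<!\w)#\w+", caption)
    if not 3 <= len(hashtags) <= 5:
        problems.append(f"{len(hashtags)} hashtags (want 3-5)")
    # Normalize curly apostrophes before matching filler phrases.
    text = caption.lower().replace("\u2019", "'")
    problems.extend(f"filler: {phrase}" for phrase in FILLER if phrase in text)
    return problems
```

Voice and structure still need a read-through against the brief.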

**Email content** — Claude writes the entire email; no Canva:

- Subject: ≤ 50 chars, specific, no clickbait. "Spring projects are
  booking up" beats "Don't miss out!"
- Preheader: ≤ 90 chars, complements the subject without repeating it.
- Body: plain prose, 100-250 words. Opening line that earns the read →
  1-2 paragraphs of substance → single clear CTA → sign-off.
- Voice: same tone markers as social. Owners want their emails to sound
  like them, not like a templated newsletter.
- No image references. Don't write "see image above." If the owner wants
  visuals, they add them in their email tool.
- One CTA per email. Pick the most important action and lead with it.
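
A minimal sketch of the measurable email limits. `lint_email` is a
hypothetical name and the image-reference pattern is an assumed starter list,
not an exhaustive one.

```python
import re

# Assumed pattern: catches phrases such as "image above" or "photo below".
IMAGE_REF = re.compile(r"\b(image|photo|picture)s?\s+(above|below)\b", re.IGNORECASE)


def lint_email(subject: str, preheader: str, body: str) -> list:
    """Hypothetical lint: return a list of problems, empty if none found."""
    problems = []
    if len(subject) > 50:
        problems.append("subject over 50 chars")
    if len(preheader) > 90:
        problems.append("preheader over 90 chars")
    # Only catches a preheader that contains the whole subject verbatim.
    if subject.strip().lower() in preheader.lower():
        problems.append("preheader repeats subject")
    words = len(body.split())
    if not 100 <= words <= 250:
        problems.append(f"body is {words} words (want 100-250)")
    if IMAGE_REF.search(body):
        problems.append("body references an image")
    return problems
```

The single-CTA rule is left out because counting calls to action is a
judgment call, not a pattern match.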

Present captions inline below each social row. Present full emails
inline below each email row:

```
Subject: <subject line>
Preheader: <preheader text>

<body text>
```

For worked examples, see
[reference/examples/boutique-brief-campaign.md](reference/examples/boutique-brief-campaign.md).

**Checkpoint 3.** "Any captions or emails to rewrite? Flag the date and
what to change." Iterate until approved.

---

### Stage 5 — HubSpot staging + email handoff

Stage social posts in HubSpot. Email content is not staged — it's
surfaced inline for the owner to copy into their email tool. For API
field reference, see
[reference/hubspot-staging.md](reference/hubspot-staging.md).

1. **Create the campaign.** `POST /marketing/v3/campaigns` with the
   campaign name and start/end dates from the calendar.

2. **Stage each social post.** `POST` to the HubSpot Social API per
   `Canva (social)` row:
   - `channel`: map calendar channel to HubSpot account ID
   - `scheduledAt`: ISO 8601 datetime — confirm it's in the future before
     calling
   - `content.body`: approved caption
   - `attachments`: permanent Canva export PNG URL from Stage 3
   - `status`: `SCHEDULED` (never `PUBLISHED`)

3. **Confirm the queue.** Call
   `GET /marketing/v3/social/posts?status=SCHEDULED`, surface the list,
   provide a direct link to the HubSpot campaign view.

4. **Surface email content for handoff.** For each email row, present the
   approved subject + preheader + body inline, grouped by send date. The
   owner copies these into their email tool (HubSpot Marketing Email,
   Mailchimp, Gmail or M365).
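
The field mapping in step 2 can be sketched as a payload builder. The field
names come from the list in that step; the JSON nesting and the
`attachments[].url` form come from `reference/hubspot-staging.md`. The row
keys and `build_post` itself are hypothetical names.

```python
from datetime import datetime, timezone


def build_post(row: dict, account_ids: dict, now=None) -> dict:
    """Hypothetical builder for one staged social post. Sends nothing."""
    if row["path"] != "Canva (social)":
        raise ValueError("email rows are handed off, not staged")
    when = datetime.fromisoformat(row["scheduled_at"])
    if when.tzinfo is None:
        raise ValueError("scheduledAt needs a UTC offset")
    if when <= (now or datetime.now(timezone.utc)):
        raise ValueError("scheduledAt must be in the future")
    return {
        "channel": account_ids[row["channel"]],
        "scheduledAt": when.isoformat(),
        "content": {"body": row["caption"]},
        "attachments": [{"url": row["export_url"]}],
        "status": "SCHEDULED",  # fixed value, so PUBLISHED cannot be passed in
    }
```

Requiring an offset keeps the "in the future" check unambiguous across time
zones.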

**Final checkpoint.**

```
Your social posts are scheduled in HubSpot: [link]
They'll go out as scheduled — you can cancel or edit any post in HubSpot.

Email content is drafted below — copy each into your email tool when
you're ready to send:

  Jun 5 — "Spring projects are booking up"
  Jul 15 — "Summer maintenance windows are filling"

Anything to change before we're done?
```

Alongside that summary — never replacing it — render the campaign as an
HTML artifact per the house style (`../../shared/artifact-style.md`): the
posting calendar as a table, a per-channel status pill on each row
(scheduled / drafted / handoff), and a staged-post panel per row with the
approved caption or email copy and its export PNG link.

**Closing offer.** One line on what the campaign now contains, then the
single most relevant next step with its trigger phrase — usually "is my
marketing working?" (`growth-pulse`) once posts start going out. Up to
two others: "make the content" (`social-content-engine`) for the standing
calendar, or "my ads" (`ad-manager`). Max three; never re-offer something
the owner declined this session.

---

## Approval gates

- **No Canva calls for email rows.** Re-check the `Path` column before
  every API call.
- **No immediate publishing.** Every HubSpot post is staged as `SCHEDULED`;
  the owner can edit or cancel it in HubSpot before it goes out.
- **Always surface the generation budget at pre-flight.** Owner sees the
  total design count and approves before Stage 1 begins.
- **One row at a time in Stage 3.** Candidates within a row fire in
  parallel, but rows are sequential with a 30s gap — this is the quota
  protection.
- **On the second rate-limit error, or any quota or daily-cap error, stop
  and ask.** Never loop on retry.
- **Always export to a permanent PNG and check it visually before
  presenting.** Job success doesn't mean the design rendered correctly.
- **Never embed `design.canva.ai` URLs in messages.** They expire.
- **Never regenerate the whole row when one candidate fails.**
  Per-candidate retry only.
- **Never auto-select a template for Pro/Teams users.** Always confirm.
- **Never skip slot-by-slot inventory.** Multi-slot templates render
  placeholder landscapes when any slot is empty.
- **Never skip Checkpoint 1.** Generating before the calendar is approved
  is the largest source of wasted work in this skill.

---

## Reference

- [reference/canva-api.md](reference/canva-api.md) — Canva Connect API
  endpoints, asset upload, export formats, MCP equivalents
- [reference/hubspot-staging.md](reference/hubspot-staging.md) — HubSpot
  Social API and CSV fallback for tiers below Marketing Hub Professional
- [reference/gotchas.md](reference/gotchas.md) — Good / Bad patterns for
  common failure modes
- [reference/examples/boutique-brief-campaign.md](reference/examples/boutique-brief-campaign.md)
  — full worked examples (single-slot social, multi-slot template)

## Using a tool that isn't listed

The connectors named in this skill are the tested paths, not a wall. If the
owner wants this flow to use a tool that isn't connected or listed, offer
`build-connector`: it checks the connector directory first and connects
through Zapier otherwise, never hand-building against a raw API. Once the
connection exists, the tool joins this skill like any other optional
connector, under the same approval gates.
