# Canva Connect API Reference

Base URL: `https://api.canva.com/rest/v1`  
Auth: Bearer token (OAuth 2.0). Scopes needed: `design:content:read`, `design:content:write`, `asset:read`, `asset:write`, `brandtemplate:content:read` (Enterprise only).
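
A minimal sketch of how the base URL and bearer token combine into a request, using only the Python standard library. `build_request` and `send` are hypothetical helper names, and the sketch assumes JSON request and response bodies and a 30-second timeout.

```python
import json
import urllib.parse
import urllib.request

BASE_URL = "https://api.canva.com/rest/v1"


def build_request(method, path, token, params=None, body=None):
    """Hypothetical helper: build an authenticated request without sending it."""
    url = BASE_URL + path
    if params:
        # Encode query values so keywords containing spaces stay valid.
        url += "?" + urllib.parse.urlencode(params)
    headers = {"Authorization": f"Bearer {token}"}
    data = None
    if body is not None:
        # Assumption: the endpoint accepts a JSON body.
        data = json.dumps(body).encode("utf-8")
        headers["Content-Type"] = "application/json"
    return urllib.request.Request(url, data=data, headers=headers, method=method)


def send(request):
    """Hypothetical helper: send the request and decode the JSON response."""
    # Assumption: 30 seconds is an acceptable network timeout.
    with urllib.request.urlopen(request, timeout=30) as response:
        return json.load(response)
```

Keeping construction separate from sending makes each request easy to inspect before it spends quota.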

---

## Table of contents

1. [Tier requirements](#tier-requirements)
2. [Brand templates (Enterprise)](#brand-templates-enterprise)
3. [Autofill (Enterprise)](#autofill-enterprise)
4. [Design copy (Pro/Teams)](#design-copy-proteams)
5. [Asset upload](#asset-upload)
6. [Export](#export)
7. [Rate limits & generation budgeting](#rate-limits--generation-budgeting)
8. [Error codes](#error-codes)

---

## Tier requirements

| Feature | Free | Pro | Teams | Enterprise |
|---------|------|-----|-------|------------|
| Create designs | ✓ | ✓ | ✓ | ✓ |
| List own designs | ✓ | ✓ | ✓ | ✓ |
| Brand templates (read) | — | — | — | ✓ |
| Autofill brand templates | — | — | — | ✓ |
| Asset upload (brand kit) | — | — | — | ✓ |
| Asset upload (user) | — | ✓ | ✓ | ✓ |
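
One way to turn the table into a routing decision is sketched here. The function name and return labels are hypothetical, and the Free fallback is an assumption, since this reference only describes workflows for Enterprise and Pro/Teams.

```python
KNOWN_TIERS = {"free", "pro", "teams", "enterprise"}


def choose_workflow(tier):
    """Hypothetical helper: pick a generation path from the account tier."""
    tier = tier.strip().lower()
    if tier not in KNOWN_TIERS:
        raise ValueError(f"unknown tier: {tier!r}")
    if tier == "enterprise":
        return "autofill"  # brand templates and autofill are Enterprise only
    if tier in {"pro", "teams"}:
        return "design-copy"  # semi-manual path, user asset upload available
    # Assumption: Free can create designs but cannot upload assets.
    return "blank-design-only"
```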

---

## Brand templates (Enterprise)

**List brand templates:**
```
GET /brand-templates?query={keyword}&ownership=organization
```
Response fields of interest:
- `id` — pass this to autofill
- `title` — human-readable name
- `thumbnail.url` — preview image
- `dataset[].label` — autofill field labels (e.g., "Headline", "ProductName")

Keep only templates whose `title` contains the asset-type keyword (e.g., "square post", "story", "email header").
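
A minimal sketch of that filter, assuming the templates have already been decoded into a list of dicts with the `id` and `title` fields listed above. `filter_templates` and the sample data are hypothetical, and case-insensitive matching is an assumption.

```python
def filter_templates(templates, keyword):
    """Hypothetical helper: keep templates whose title contains the keyword."""
    # Assumption: matching ignores case, so "Story" matches "story".
    needle = keyword.casefold()
    return [t for t in templates if needle in t.get("title", "").casefold()]


# Hypothetical sample data for illustration.
templates = [
    {"id": "t1", "title": "Brand Square Post"},
    {"id": "t2", "title": "Brand Story"},
]
matches = filter_templates(templates, "square post")
```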

---

## Autofill (Enterprise)

Populates a brand template's variable fields and creates a new design:

```
POST /autofills
{
  "brand_template_id": "<template_id>",
  "title": "Summer Sale — Post 1",
  "data": {
    "Headline": { "type": "text", "text": "Summer Sale: 30% off candles" },
    "ProductImage": { "type": "image", "asset_id": "<uploaded_asset_id>" }
  }
}
```

Response: `{ "job": { "id": "<job_id>", "status": "queued" } }`
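
Field names in `data` must match the template's fields, so it can pay to check them before spending a request. A minimal sketch, assuming the template's field names are already in hand; `build_autofill_body` and its parameters are hypothetical.

```python
def build_autofill_body(template_id, title, field_names, texts, images):
    """Hypothetical helper: build the POST /autofills body.

    texts maps field name to string; images maps field name to asset ID.
    """
    # Fail locally on a name mismatch instead of waiting for the API to reject it.
    unknown = (set(texts) | set(images)) - set(field_names)
    if unknown:
        raise ValueError(f"fields not in template: {sorted(unknown)}")
    data = {name: {"type": "text", "text": text} for name, text in texts.items()}
    for name, asset_id in images.items():
        data[name] = {"type": "image", "asset_id": asset_id}
    return {"brand_template_id": template_id, "title": title, "data": data}
```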

Poll `GET /autofills/{job_id}` until `status == "success"`. The response
includes `result.design.id` — use this for export.
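
The polling loop can be sketched as follows, and the same shape should work for upload and export jobs. `poll_job` is a hypothetical helper; it assumes each poll returns a `job` object and that 30 attempts is a reasonable cap.

```python
import time


def poll_job(fetch, interval=4.0, max_attempts=30, sleep=time.sleep):
    """Hypothetical helper: call fetch() until the job finishes.

    fetch is a zero-argument callable returning the decoded poll response.
    """
    for _ in range(max_attempts):  # assumption: 30 attempts is enough
        job = fetch()["job"]  # assumption: the response wraps a "job" object
        if job["status"] == "success":
            return job
        if job.get("error"):  # failed job: check job.error.message
            message = job["error"].get("message", "unknown error")
            raise RuntimeError(f"job failed: {message}")
        # No success and no error yet: wait and poll again.
        sleep(interval)
    raise TimeoutError(f"job still pending after {max_attempts} polls")
```

The attempt cap keeps a stuck job from polling forever, and the 4-second default sits inside the recommended 3-5 second cadence.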

---

## Design copy (Pro/Teams)

There is no direct "copy template" endpoint for Pro/Teams users. Workflow:

1. `GET /designs?ownership=any&query={template name}` — list designs by name
2. Show top 3 to user; get confirmation
3. `POST /designs` with `asset_type` to create a blank design of the right
   dimensions, then describe what the user needs to update manually in Canva.

Pro/Teams asset generation is semi-manual: Claude creates the design shell and
populates what the API allows; the user applies brand-specific edits in Canva
and returns the design ID for export.
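
Steps 1 and 2 of the workflow can be sketched as below. Both helper names are hypothetical, and `shortlist` takes the list of designs found in step 1.

```python
from urllib.parse import urlencode


def design_search_path(template_name):
    """Hypothetical helper: path for step 1, with the name URL-encoded."""
    return "/designs?" + urlencode({"ownership": "any", "query": template_name})


def shortlist(designs, count=3):
    """Hypothetical helper: (id, title) pairs to show the user in step 2."""
    return [(d["id"], d.get("title", "Untitled")) for d in designs[:count]]
```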

---

## Asset upload

Use when the brief references product photos stored on the user's Desktop or
file system.

**Step 1 — Initialize upload:**
```
POST /asset-uploads
{ "name_base64": "<base64(filename)>", "types": ["image/jpeg"] }
```
Response: `{ "job": { "id": "<job_id>" }, "upload_url": "<presigned_s3_url>" }` 

**Step 2 — Upload file:**
```
PUT <upload_url>
Content-Type: image/jpeg
Body: <raw file bytes>
```

**Step 3 — Poll until ready:**
`GET /asset-uploads/{job_id}` → wait for `status == "success"` → capture `asset.id`.

Maximum file size: 100 MB. Supported types: `image/jpeg`, `image/png`, `image/webp`.
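
These limits can be checked locally before any upload call. A minimal sketch that also produces the `name_base64` value for Step 1; `prepare_upload` is hypothetical, and it assumes 100 MB means 100,000,000 bytes and that the file extension reflects the real type.

```python
import base64
from pathlib import PurePath

MAX_BYTES = 100_000_000  # assumption: decimal megabytes (the stricter reading)
MIME_BY_SUFFIX = {
    ".jpg": "image/jpeg",
    ".jpeg": "image/jpeg",
    ".png": "image/png",
    ".webp": "image/webp",
}


def prepare_upload(path, size_bytes):
    """Hypothetical helper: validate a file, return (name_base64, mime_type)."""
    file = PurePath(path)
    # Assumption: the extension is a reliable indicator of the file type.
    mime = MIME_BY_SUFFIX.get(file.suffix.lower())
    if mime is None:
        raise ValueError(f"unsupported file type: {file.suffix or file.name}")
    if size_bytes > MAX_BYTES:
        raise ValueError(f"file too large: {size_bytes} bytes")
    # Encode only the filename, not the full local path.
    name_base64 = base64.b64encode(file.name.encode("utf-8")).decode("ascii")
    return name_base64, mime
```

For a file on disk, `os.path.getsize(path)` supplies `size_bytes`.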

---

## Export

**Why export every design:** the autofill response thumbnail returned at
`design.canva.ai/...` is a short-lived authenticated CDN URL — it expires
within minutes and renders as a broken "Show Image" placeholder if embedded
in a markdown image after expiry. The `POST /exports` output is a
**permanent URL** that's safe to embed in chat previews, attach to HubSpot
posts, and share with the owner.

Always export each design after generation, before showing previews.

```
POST /exports
{
  "design_id": "<design_id>",
  "format": {
    "type": "png",
    "export_quality": "regular",
    "pages": [1]
  }
}
```

Poll `GET /exports/{job_id}` until `status == "success"`. Response includes
`urls[]` — use `urls[0]` as the preview link and HubSpot attachment URL.

**Canva MCP equivalents** (when using Cowork's Canva connector instead of
direct REST):

| Need | MCP tool | Returns |
|------|---------|---------|
| Permanent preview URL | `export-design` | Permanent download URL (safe to embed) |
| Per-page thumbnail (more stable than autofill response, not permanent) | `get-design-thumbnail` | Page thumbnail URL |
| Design metadata only | `get-design` | Title, owner, page count, thumbnail |
| Upload from owner's machine | `upload-asset-from-url` | `asset_id` (one URL per call) |

**Format guidance by channel:**

| Channel | Type | Dimensions |
|---------|------|-----------|
| Instagram feed | `png` | 1080×1080 (square) |
| Instagram story / Reels cover | `png` | 1080×1920 |
| Facebook feed | `png` | 1200×630 |
| Email header | `png` | 600×200 |
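
To confirm an export fits its channel, the downloaded PNG's size can be read straight from its header. A minimal sketch; the channel keys and helper names are hypothetical, and it assumes the export is expected to match the table's dimensions exactly.

```python
import struct

PNG_SIGNATURE = b"\x89PNG\r\n\x1a\n"
# Hypothetical keys; (width, height) values come from the channel table.
CHANNEL_SIZES = {
    "instagram_feed": (1080, 1080),
    "instagram_story": (1080, 1920),
    "facebook_feed": (1200, 630),
    "email_header": (600, 200),
}


def png_size(data):
    """Return (width, height) from the IHDR chunk of a PNG file."""
    if len(data) < 24 or data[:8] != PNG_SIGNATURE or data[12:16] != b"IHDR":
        raise ValueError("not a PNG file")
    # Width and height are big-endian 32-bit integers at byte offsets 16 and 20.
    return struct.unpack(">II", data[16:24])


def fits_channel(data, channel):
    """Hypothetical check. Assumption: only an exact size match counts."""
    return png_size(data) == CHANNEL_SIZES[channel]
```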

---

## Rate limits & generation budgeting

**Hard limit:** 100 requests per minute per token.

**Cost per design:** ~5 API calls: 1 `POST /autofills`, 1 `POST /exports`, and
~3 polls in total (`GET /autofills/{job_id}`, `GET /exports/{job_id}`).
Poll every 3-5 seconds; faster polling burns quota without speeding up
completion.
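
The hard limit can also be enforced client-side. A minimal sketch using a sliding-window limiter; the `RateLimiter` class is hypothetical, and it assumes a single thread is the only user of the token.

```python
import time
from collections import deque


class RateLimiter:
    """Hypothetical sliding-window limiter. Assumption: single-threaded use."""

    def __init__(self, limit=100, window=60.0, clock=time.monotonic, sleep=time.sleep):
        self._limit = limit
        self._window = window
        self._clock = clock
        self._sleep = sleep
        self._sent = deque()  # timestamps of requests inside the window

    def acquire(self):
        """Block until one more request fits, then record it."""
        now = self._clock()
        # Forget requests that have aged out of the window.
        while self._sent and now - self._sent[0] >= self._window:
            self._sent.popleft()
        if len(self._sent) >= self._limit:
            # Wait for the oldest request to expire, then reuse its slot.
            self._sleep(self._window - (now - self._sent[0]))
            self._sent.popleft()
            now = self._clock()
        self._sent.append(now)
```

Call `acquire()` before every request, polls included, since polls count against the same quota.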

**Safe ceiling:** ~15-20 designs per minute leaves comfortable headroom
under the 100 req/min cap.

**Recommended pacing (used by Stage 3):**

```
3 candidates per row × 1 row at a time × 30s gap between rows
= 6 designs (~30 API calls) per 30 seconds
= 12 designs / minute, about half the ceiling
```

**Pre-flight budget formula:**

```
total_designs = (Canva-bound rows) × (candidates per row, default 3)
total_api_calls ≈ total_designs × 5
generation_time ≈ (total_designs / 12) minutes
```
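
A minimal sketch of the same formula in code. `plan_budget` and its parameter names are hypothetical; the pacing rate is passed in rather than hard-coded so the estimate tracks whatever pacing is in use.

```python
CALLS_PER_DESIGN = 5  # 1 autofill + 1 export + ~3 polls


def plan_budget(rows, designs_per_minute, candidates_per_row=3):
    """Hypothetical helper: estimate designs, API calls, and minutes for a run."""
    total_designs = rows * candidates_per_row
    return {
        "designs": total_designs,
        "api_calls": total_designs * CALLS_PER_DESIGN,
        "minutes": total_designs / designs_per_minute,
    }
```

For example, 8 Canva-bound rows at 3 candidates each come to 24 designs and about 120 API calls.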

**Back-off pattern for `RATE_LIMIT_EXCEEDED`:**

1. First hit in a session → treat it as a transient spike: wait 60s, then
   retry that one candidate.
2. Second hit in the same session, or any `quota_exceeded` / daily-cap
   error → stop generation and surface progress to the owner. Do not
   retry. The skill asks the owner whether to (a) drop to 1 candidate
   per remaining row, (b) pause and resume in 60 minutes, or (c) stop
   and move to captions with what's already generated.
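
The two rules above can be sketched as a small per-session policy. The class name and action labels are hypothetical; the daily-cap error code is not specified here, so the sketch lets the caller supply it through `stop_codes`.

```python
class BackoffPolicy:
    """Hypothetical per-session policy: create one instance per session."""

    def __init__(self, stop_codes=("quota_exceeded",)):
        # Assumption: the caller adds any daily-cap code to stop_codes.
        self._stop_codes = set(stop_codes)
        self._rate_limit_hits = 0

    def on_error(self, code):
        """Return (action, seconds_to_wait) for an error code."""
        if code in self._stop_codes:
            return "stop_and_ask_owner", 0
        if code == "RATE_LIMIT_EXCEEDED":
            self._rate_limit_hits += 1
            if self._rate_limit_hits == 1:
                return "retry_candidate", 60
            return "stop_and_ask_owner", 0
        # Not a rate-limit problem; handle it per the error code table.
        return "other", 0
```

The hit counter is never reset after a successful retry, because the second-hit rule applies to the whole session.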

---

## Error codes

| Code | Meaning | What to do |
|------|---------|-----------|
| `PERMISSION_DENIED` | Scope missing or wrong tier | Check tier; ask user to reconnect Canva with correct scopes |
| `DESIGN_NOT_FOUND` | Wrong design ID | Re-list designs and confirm ID |
| `AUTOFILL_FIELD_NOT_FOUND` | Template field name mismatch | Call `GET /brand-templates/{id}` and re-read `dataset[].label` |
| `RATE_LIMIT_EXCEEDED` | Too many requests | First hit: wait 60s, retry once. Second hit: stop and ask owner (see Rate limits above) |
| `JOB_FAILED` | Async job failed | Check `job.error.message`; common cause is oversized asset |
