# Worked Example: Retail Boutique Brief → Campaign

**Business:** Bloom & Thread — women's clothing boutique, Charleston SC  
**Canva tier:** Teams (no Enterprise)  
**HubSpot tier:** Marketing Hub Professional  
**Brief source:** content-strategy skill output (approved by owner)

---

## Input: Approved brief (summary)

```
Push hard: Linen summer dresses (top seller, trending +22% MoM)
Hold steady: Accessories
Seasonal opportunity: Back-to-school transition (Aug 15 pivot)
Offer: Buy 2 dresses, get 1 accessory free (runs June 1–July 31)
Channels: Instagram feed, Instagram story, Facebook feed
Cadence: 3× per week, Mon/Wed/Fri, 10 AM ET
Voice: Warm, conversational, light humor. No corporate copy.
```

---

## Stage 1: Posting calendar (presented for approval)

| Date | Channel | Theme | Asset type | Caption angle |
|------|---------|-------|------------|---------------|
| Jun 2 | Instagram feed | Linen dresses launch | Square post | Product intro — "finally, a dress you can wear to both places" |
| Jun 4 | Facebook feed | Linen dresses | Landscape post | Social proof — "our most-reached-for item this spring" |
| Jun 6 | Instagram story | Buy 2 get 1 offer | Story (16:9) | Offer urgency — swipe up |
| Jun 9 | Instagram feed | Linen styling tip | Square post | Education — "3 ways to style the linen midi" |
| Jun 11 | Facebook feed | Behind the scenes | Landscape post | Brand story — how they're made |
| Jun 13 | Instagram story | Weekend outfit inspo | Story (16:9) | Lifestyle — "your Saturday, sorted" |
| … | … | … | … | … |

*Owner approved — "move Jun 11 to Jun 12, I'm posting about the sale that day. Otherwise great."*  
*(Calendar updated; proceeding to Stage 2.)*
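
One way to produce the date and channel columns for the six rows shown, and to apply the owner's change, is sketched here. It takes the dates and the channel order from those rows, with the campaign's year, 2026. The names `build_calendar` and `move_post` are hypothetical.

```python
from datetime import date
from itertools import cycle

# Order copied from the calendar rows above.
ROTATION = ["Instagram feed", "Facebook feed", "Instagram story"]


def build_calendar(days, rotation):
    """Hypothetical helper: one row per posting day, cycling through channels."""
    channels = cycle(rotation)
    return [{"date": day, "channel": next(channels)} for day in days]


def move_post(rows, old, new):
    """Hypothetical helper: reschedule the post on `old` and keep its channel."""
    if not any(row["date"] == old for row in rows):
        raise ValueError(f"no post scheduled on {old}")
    moved = [{**row, "date": new} if row["date"] == old else row for row in rows]
    return sorted(moved, key=lambda row: row["date"])


posts = build_calendar([date(2026, 6, d) for d in (2, 4, 6, 9, 11, 13)], ROTATION)
posts = move_post(posts, date(2026, 6, 11), date(2026, 6, 12))  # owner's edit
```

Applying the move after the calendar is built keeps the rotation intact, so the other rows keep the channels the owner approved.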

---

## Stage 2: Canva asset generation (Pro/Teams path)

**Template selection exchange:**

```
Claude: I found 3 square-post templates in your Canva library:
  1. Boutique Square - Cream  (last edited Apr 2026)
  2. Summer Promo - Sand      (last edited Mar 2026)
  3. Product Feature Bold     (last edited Feb 2026)
  Which should I use for the feed posts?

Owner: The cream one, #1.

Claude: Got it. I'll use "Boutique Square - Cream" for all feed posts.
        Creating design shells now — I'll give you the links to fill in
        the product photos and text in Canva, then come back so I can export.
```

*[Designs created; owner adds photos and text in Canva, then returns the design IDs.]*

**Export output:**
```
Exporting previews...
✓ Jun 2 feed post    → https://canva.com/export/abc123.png
✓ Jun 4 Facebook     → https://canva.com/export/def456.png
✓ Jun 6 story        → https://canva.com/export/ghi789.png
[…]
```

*Owner: "These look great. Go ahead."*

---

## Stage 3: Caption drafts

**Jun 2 — Instagram feed (linen dresses launch)**
```
Finally, a dress you can wear to the farmer's market *and* to dinner. 🌿

Our linen midi just landed and it's already our most-requested piece this
summer. Breathable, effortless, and yes — it has pockets.

Grab yours before the sizes go → link in bio.

#LinenDress #CharlestonStyle #SummerFashion #BloomAndThread
```

**Jun 4 — Facebook feed (social proof)**
```
"I've worn it four times this week and I'm not even sorry."

That's a real review from a real customer about our linen midi. Between
you and us, we're not surprised. Shop the collection at the link below.
```

**Jun 6 — Instagram story (offer)**
```
👗 Buy 2 dresses → get 1 accessory FREE

Offer runs June 1–July 31. Don't sleep on it.

Swipe up to shop →
```

*Owner approved with one change: "Jun 4 caption — add the price at the end. 'USD 88, link below.'"*  
*Caption updated.*

---

## Stage 4: HubSpot staging

**Campaign created:**
```
Campaign: "Bloom & Thread — Summer Linen 2026"
Start: Jun 2, 2026 | End: Jul 31, 2026
Campaign ID: 8a72c1f4...
```

**Scheduled queue (first 3):**

| Scheduled | Channel | Caption preview | Status |
|-----------|---------|-----------------|--------|
| Jun 2, 10:00 AM ET | Instagram | "Finally, a dress you can wear…" | SCHEDULED |
| Jun 4, 10:00 AM ET | Facebook | "I've worn it four times…" | SCHEDULED |
| Jun 6, 10:00 AM ET | Instagram story | "Buy 2 dresses → get 1 accessory FREE…" | SCHEDULED |
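
To express the 10 AM ET slots as UTC timestamps, convert them from Eastern time. A minimal sketch, using a hypothetical `publish_time_utc` helper and a fixed UTC-4 offset because Eastern Daylight Time covers the whole Jun 2 to Jul 31 window:

```python
from datetime import date, datetime, time, timedelta, timezone

# Fixed offset is valid only while Eastern Daylight Time is in effect.
EDT = timezone(timedelta(hours=-4))
POST_TIME = time(10, 0)  # 10 AM ET, from the brief


def publish_time_utc(day):
    """Hypothetical helper: 10 AM Eastern on `day` as an ISO 8601 UTC string."""
    local = datetime.combine(day, POST_TIME, tzinfo=EDT)
    return local.astimezone(timezone.utc).isoformat()


queue = [publish_time_utc(date(2026, 6, d)) for d in (2, 4, 6)]
print(queue[0])  # 2026-06-02T14:00:00+00:00
```

For a campaign that crosses a daylight saving change, `zoneinfo.ZoneInfo("America/New_York")` would be the safer choice in place of the fixed offset.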

**Final message to owner:**
```
Your campaign is staged in HubSpot:
https://app.hubspot.com/content/12345/social/campaigns/8a72c1f4

Posts will publish automatically on schedule. You can cancel or edit
any post in HubSpot before it goes out. Anything to change before we're done?
```

---

## Email content example (text-only — no Canva)

Email rows skip Canva entirely. Claude writes the email subject, preheader,
and body as plain prose in Stage 3, and the owner copies the content into
their email tool when they're ready to send.
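
The branching rule could be sketched as a small routing function. The row shape, the step labels, and the name `steps_for` are hypothetical; the sketch only restates which stages each kind of calendar row passes through.

```python
# Step labels are illustrative, not identifiers used by Canva or HubSpot.
SOCIAL_STEPS = ["canva_asset", "caption_draft", "hubspot_staging"]
EMAIL_STEPS = ["email_draft", "owner_handoff"]  # no Canva, no HubSpot staging


def steps_for(row):
    """Hypothetical helper: pick the remaining steps from a row's channel."""
    if row["channel"].strip().lower() == "email":
        return EMAIL_STEPS
    return SOCIAL_STEPS


rows = [
    {"date": "Jun 4", "channel": "Facebook feed"},
    {"date": "Jun 5", "channel": "Email"},
]
plan = {row["date"]: steps_for(row) for row in rows}
```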

**Calendar row:**

| Date | Channel | Theme | Asset type | Angle |
|------|---------|-------|------------|-------|
| Jun 5 | Email | Summer linen launch | Email (text) | Hero customer benefit + offer |

**Stage 3 output (inline, no Canva involved):**

```
Subject: Linen that actually breathes
Preheader: New summer styles in — plus a small gift if you grab two.

The first batch of linen midis just hit the floor. They're the kind of
dress you can wear to brunch, to a wedding, or to the school pickup line
without feeling like you've made a wardrobe decision.

A few things worth knowing:
  • Sizes XS–XL, four colorways
  • Pockets (real ones)
  • Buy 2 dresses through July 31 and we'll throw in a free accessory

Stop by 412 King Street this weekend, or shop online below.

Shop the linen collection →

— Maya
Bloom & Thread
```

**Stage 4 handoff:**

```
Your social posts are scheduled in HubSpot: [link]

Email content for June 5 is drafted above — copy it into your email tool
when you're ready to send. We don't stage emails directly; that lets you
preview the formatting in your sending platform first.
```
