# Gotchas

Common failure modes for the canva-creator skill.

---

## Gotcha: Generating ANY Canva design for an email row

**Why it matters:** Canva is out of scope for the email path entirely.
Canva email-template autofill produces placeholder graphics (stock
landscapes, blank rectangles) in service-grid tiles, and variation
thumbnails fail to render in chat. This skill produces emails as text only,
so generating even one Canva email design breaks the rule.

### ✗ Bad

```
Calendar has 6 social rows + 2 email rows.
→ Stage 2 generates 6 social designs + 2 email designs.
→ Email designs ship with placeholder service tiles.
```

Or any variation: "I'll generate the email template just to give you a
visual reference," "I found an email template that might work, want to
preview it?", "Here's a Canva design for the Jun 5 email…" — all
forbidden.

### ✓ Good

```
Stage 1: Calendar built with Path column.
  - 6 rows tagged Canva (social)
  - 2 rows tagged Text-only (no Canva)
Stage 2: Generates exactly 6 Canva designs. Email rows are not passed
         to any Canva endpoint.
Stage 3: Drafts 6 social captions + 2 full emails (subject + preheader +
         body) as plain text.
Stage 4: Stages 6 social posts in HubSpot. Surfaces 2 emails inline for
         owner to copy into their email tool.
```

If the owner explicitly asks for a Canva email design ("can you make me
a Canva version of the Jun 5 email?"), redirect: "This skill keeps emails
as text-only because the Canva email path produces placeholder graphics.
If you want a Canva-designed email, build it directly in Canva and I can
help you write the copy here."
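
One way to enforce the rule is to split the calendar on its Path column before
any generation starts. This is a minimal sketch: the two Path labels come from
the example above, while `Row` and `split_by_path` are hypothetical names.

```python
from dataclasses import dataclass

CANVA = "Canva (social)"
TEXT_ONLY = "Text-only (no Canva)"


@dataclass(frozen=True)
class Row:
    """Hypothetical calendar row: a title plus its Path column value."""
    title: str
    path: str


def split_by_path(rows):
    """Return (canva_rows, text_rows); raise on any unknown Path value."""
    canva_rows, text_rows = [], []
    for row in rows:
        if row.path == CANVA:
            canva_rows.append(row)
        elif row.path == TEXT_ONLY:
            text_rows.append(row)
        else:
            raise ValueError(f"Unknown Path {row.path!r} on {row.title!r}")
    return canva_rows, text_rows


calendar = [Row(f"Social {n}", CANVA) for n in range(1, 7)]
calendar += [Row(f"Email {n}", TEXT_ONLY) for n in range(1, 3)]
canva_rows, text_rows = split_by_path(calendar)
print(len(canva_rows), len(text_rows))  # 6 2
```

Only `canva_rows` is handed to the generation step. Raising on an unknown label
keeps an untagged email row from falling into the Canva path by default.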

---

## Gotcha: Generating without a budget plan

**Why it matters:** Canva caps API usage at 100 requests/minute per token,
and each design costs ~5 calls (autofill + export + polling). A 10-row
campaign with 4 candidates per row generates 40 designs and ~200 API
calls — and the math gets worse with parallelism. Without a pre-flight
budget, the owner hits quota mid-campaign with no clear recovery path
and four already-generated posts sitting unused.

### ✗ Bad

```
Calendar approved → immediately fire 4 candidates × 8 rows in parallel
→ ~160 API calls in 90 seconds → RATE_LIMIT_EXCEEDED on post 5 → loop
on retry → owner blocked.
```

### ✓ Good

```
Pre-flight: "8 Canva rows × 3 candidates = 24 designs, ~120 API calls.
Proceed at default 3 candidates per row?"

Stage 3: row 1's 3 candidates fire in parallel → 30s pause → row 2 →
30s pause → row 3 → … finishes at ~12 designs/minute, well under the
quota.

If quota does hit anyway: stop, surface progress, ask the owner
whether to drop to single candidates, pause an hour, or move to
captions with what's done.
```
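
The pre-flight arithmetic can be sketched as below. The 100 requests/minute cap,
~5 calls per design, and ~12 designs/minute paced rate come from this section;
`plan_budget` is a hypothetical helper.

```python
RATE_LIMIT_PER_MIN = 100    # per token
CALLS_PER_DESIGN = 5        # approximate: autofill + export + polling
PACED_DESIGNS_PER_MIN = 12  # 3 candidates per row, 30s pause between rows


def plan_budget(rows, candidates, paced):
    """Hypothetical helper: estimate totals and the worst-case minute."""
    designs = rows * candidates
    if paced:
        designs_per_min = min(designs, PACED_DESIGNS_PER_MIN)
    else:
        designs_per_min = designs  # no pacing: every row fires at once
    peak = designs_per_min * CALLS_PER_DESIGN
    return {
        "designs": designs,
        "total_calls": designs * CALLS_PER_DESIGN,
        "peak_calls_per_min": peak,
        "fits": peak <= RATE_LIMIT_PER_MIN,
    }


paced = plan_budget(rows=8, candidates=3, paced=True)
burst = plan_budget(rows=8, candidates=4, paced=False)
print(paced["peak_calls_per_min"], paced["fits"])  # 60 True
print(burst["peak_calls_per_min"], burst["fits"])  # 160 False
```

The total alone does not decide whether a plan fits: 120 calls is over 100, but
spread across paced rows it stays well under the per-minute cap.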

---

## Gotcha: Skipping Checkpoint 1 (calendar approval) before generating assets

**Why it matters:** Generating 10+ Canva designs takes API calls, time, and
the owner's attention. If the calendar has the wrong dates or channels, or the
owner changes their mind about a theme, all that work is discarded. The
calendar checkpoint is the cheapest place to catch misalignment.

### ✗ Bad

Receive the brief → immediately start calling `POST /autofills` for all 12
posts → present designs before the owner has agreed on the schedule.

Owner: "Oh wait, I didn't want any posts the week of the 15th, I'm traveling."

### ✓ Good

Present the calendar table first. Wait for an explicit "looks good" before making
a single Canva API call.
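
The checkpoint amounts to a guard in front of generation. A minimal sketch,
assuming a hypothetical `Campaign` object and a `create_design` callable that
stands in for the Canva call:

```python
class ApprovalRequired(Exception):
    """Raised when generation starts before Checkpoint 1 passes."""


class Campaign:
    """Hypothetical holder for the calendar and its approval state."""

    def __init__(self, rows):
        self.set_calendar(rows)

    def set_calendar(self, rows):
        self.rows = list(rows)
        self.approved = False  # assumption: any edit needs a fresh approval

    def approve(self):
        self.approved = True  # call only after an explicit "looks good"

    def generate(self, create_design):
        if not self.approved:
            raise ApprovalRequired("Present the calendar and wait for approval.")
        return [create_design(row) for row in self.rows]


campaign = Campaign(["Post 1", "Post 2"])
campaign.approve()
designs = campaign.generate(lambda row: f"design for {row}")
```

Resetting approval on every edit is a design choice in this sketch: it keeps a
"looks good" for one schedule from carrying over to a revised one.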

---

## Gotcha: Template has more image slots than the brief provides photos for

**Why it matters:** Multi-image social templates (Instagram carousels,
product grids) can have 3+ image slots. When the brief gives you 1 photo
and the template demands 3, the unfilled slots silently render Canva's
stock landscape graphic — generic clouds and green hills where product
photos should be. The design looks "complete" until the owner opens it.

(Note: email rows skip Canva entirely in this skill — see SKILL.md Stage 3.
This gotcha applies only to social templates with multiple image slots.)

### ✗ Bad

Build manifest with one row per design ("Carousel — needs Hero_Image").
Upload the one photo. Generate. Carousel ships with slide 1 populated
and slides 2-3 both showing identical generic landscapes.

### ✓ Good

Build manifest slot-by-slot. Surface the gap explicitly:

```
The "3-product carousel" template has 3 image slots. The brief gave me
1 photo. How should I fill the other 2?

1. Reuse the same photo across all 3 slots
2. I'll send you 2 more photos
3. Pick a single-image template
```

Wait for the owner's choice before generating. Don't let placeholder
graphics ship.
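
A slot-by-slot manifest makes the gap visible as data. This is a sketch only;
the slot names, file name, and `build_slot_manifest` helper are hypothetical.

```python
def build_slot_manifest(slots, photos):
    """Map each image slot to a photo in order; unfilled slots get None."""
    manifest = {
        slot: photos[i] if i < len(photos) else None
        for i, slot in enumerate(slots)
    }
    gaps = [slot for slot, photo in manifest.items() if photo is None]
    return manifest, gaps


# Hypothetical slot names for the "3-product carousel" template.
slots = ["Image_1", "Image_2", "Image_3"]
manifest, gaps = build_slot_manifest(slots, ["candle.jpg"])
print(gaps)  # ['Image_2', 'Image_3']
```

A non-empty `gaps` list is the cue to ask the owner rather than generate.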

---

## Gotcha: Trusting `status: success` without exporting and visually verifying

**Why it matters:** A successful autofill job means Canva accepted the
request and produced a design — not that the design contains the right
images. If an `asset_id` was empty, stale, or wrong-typed, the job still
returns `status: success` and the design renders with default placeholder
graphics. The only way to know is to look at the rendered output.

### ✗ Bad

```
Job status: success ✓
result.design.id: present ✓
→ Present to owner
```

Result: owner opens the carousel and sees stock landscape graphics in 3 of
4 designs.

### ✓ Good

After the job succeeds, export each design to a permanent PNG via
`POST /exports` (or `export-design` MCP). Look at each PNG and confirm it
contains real assets — not Canva's default landscape, not gray rectangles,
not lorem-ipsum text. Only present to the owner after visual verification
passes.
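
The order of checks can be sketched as below. The `status` and
`result.design.id` fields come from the example above; `export_png` and
`find_problems` are hypothetical stand-ins for the export call and the visual
inspection, which this sketch does not implement.

```python
def ready_to_present(job, export_png, find_problems):
    """Return (ok, problems). Job success only allows the export to start."""
    if job.get("status") != "success":
        return False, ["job did not succeed"]
    png = export_png(job["result"]["design"]["id"])
    problems = find_problems(png)  # hypothetical visual inspection
    return not problems, problems


# Fakes: design D2 "succeeded" but rendered the default landscape.
renders = {"D1": "product photo", "D2": "default landscape"}


def fake_find_problems(png):
    return [] if png == "product photo" else [png]


def succeeded(design_id):
    return {"status": "success", "result": {"design": {"id": design_id}}}


good = ready_to_present(succeeded("D1"), renders.get, fake_find_problems)
bad = ready_to_present(succeeded("D2"), renders.get, fake_find_problems)
print(good)  # (True, [])
print(bad)   # (False, ['default landscape'])
```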

---

## Gotcha: One design in a batch fails to render

**Why it matters:** When 1 of 4 designs in a batch fails (job error, expired
preview URL, placeholder rendered) and you present the partial carousel
anyway, the owner sees three real designs and one "Show Image" gray
rectangle. They lose trust in the rest of the carousel even though it's
fine.

### ✗ Bad

```
Week 1 designs are ready:
[Option A — real preview]
[Option B — real preview]
[Option C — real preview]
[Option D — Show Image placeholder]
Which one should I use?
```

### ✓ Good

When you detect the broken design at Step 6 verification, regenerate just
that one design with the correct `asset_id`. Re-export, re-verify. Only
present once all four designs in the batch have permanent, verified
previews. If the second attempt also fails, ask the owner whether to skip,
swap template, or try a different photo.
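
A minimal sketch of the retry-once rule, assuming hypothetical `is_verified`
and `regenerate` callables (the latter covering regeneration and re-export):

```python
def repair_batch(batch, is_verified, regenerate):
    """Retry each broken design once; return (batch, unresolved options)."""
    repaired, unresolved = {}, []
    for option, preview in batch.items():
        if not is_verified(preview):
            preview = regenerate(option)  # only the broken design is redone
            if not is_verified(preview):
                unresolved.append(option)  # second failure: ask the owner
        repaired[option] = preview
    return repaired, unresolved


# Hypothetical batch in which option D rendered a placeholder.
batch = {"A": "real", "B": "real", "C": "real", "D": "placeholder"}
retried = []


def fake_regenerate(option):
    retried.append(option)
    return "real"


repaired, unresolved = repair_batch(batch, lambda p: p == "real", fake_regenerate)
print(retried, unresolved)  # ['D'] []
```

Present the batch only when `unresolved` is empty; otherwise offer the owner
the skip, swap, or new-photo choice for those options.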

---

## Gotcha: Generating assets without confirming all autofill fields have values

**Why it matters:** Canva autofill silently renders empty placeholders when a
field value is missing or the referenced `asset_id` doesn't exist. The result
is a professional-looking template with blank white rectangles where the
product photo and headline should be.

### ✗ Bad

Build calendar → immediately fire all `POST /autofills` in parallel → half
the designs come back with empty image placeholders because product photos
weren't uploaded first.

### ✓ Good

Build calendar → inventory every autofill field slot-by-slot → upload missing
product images → confirm all field values with owner → then generate designs
in parallel within each batch, with every field pre-populated.
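
The inventory step can be sketched as a check over every design and field. The
design names, field names, and `unfilled_fields` helper below are hypothetical.

```python
def unfilled_fields(designs):
    """Return {design: [fields]} for fields that are absent or blank."""
    report = {}
    for name, design in designs.items():
        values = design["values"]
        missing = [
            field for field in design["required"]
            if not (values.get(field) or "").strip()
        ]
        if missing:
            report[name] = missing
    return report


# Hypothetical inventory; values are assumed to be strings or None.
designs = {
    "Post 1": {
        "required": ["Headline", "Hero_Image"],
        "values": {"Headline": "Summer sale", "Hero_Image": "asset-1"},
    },
    "Post 2": {
        "required": ["Headline", "Hero_Image"],
        "values": {"Headline": "  "},
    },
}
report = unfilled_fields(designs)
print(report)  # {'Post 2': ['Headline', 'Hero_Image']}
```

An empty report means every field has some value; it does not prove that an
`asset_id` exists in Canva.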

---

## Gotcha: Passing invalid values to image autofill fields

**Why it matters:** When an autofill image field receives an empty string, a
file path, a URL, or a stale/invalid `asset_id`, Canva does not error — it
silently renders the template's default placeholder graphic (e.g., a generic
landscape with clouds and hills). The design looks "finished" but the hero
image is stock art, not the owner's product photo.

### ✗ Bad

Upload product photo → don't wait for the upload job to complete → pass the
`job_id` (not the `asset.id`) into the autofill data → design renders with
a placeholder landscape instead of the product photo.

### ✓ Good

Upload product photo via `POST /v1/asset-uploads` → poll
`GET /v1/asset-uploads/{job_id}` until `status == "success"` → extract
`asset.id` from the response → pass that exact ID into the autofill image
field. Verify every image field has a confirmed `asset.id` before calling
`POST /autofills`.
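
A minimal sketch of the poll-then-verify sequence. `get_job` is a hypothetical
stand-in for `GET /v1/asset-uploads/{job_id}` that returns the job's `status`
and `asset.id`; the number of attempts is the example's own choice.

```python
import time


def wait_for_asset_id(job_id, get_job, attempts=10, delay_s=3.0):
    """Poll an upload job and return asset.id, never the job_id."""
    for _ in range(attempts):
        job = get_job(job_id)
        if job["status"] == "success":
            return job["asset"]["id"]
        time.sleep(delay_s)
    raise TimeoutError(f"Upload {job_id} did not finish")


def unconfirmed_fields(image_fields, confirmed_ids):
    """List image fields whose value is not a confirmed asset.id."""
    return [name for name, value in image_fields.items()
            if value not in confirmed_ids]


# Fake responses with hypothetical IDs: one pending poll, then success.
responses = iter([
    {"status": "<not success yet>"},
    {"status": "success", "asset": {"id": "asset-1"}},
])
asset_id = wait_for_asset_id("job-1", lambda _: next(responses), delay_s=0)
fields = {"Hero": asset_id, "Detail": "job-1", "Extra": ""}
rejected = unconfirmed_fields(fields, {asset_id})
print(rejected)  # ['Detail', 'Extra']
```

Checking against an allowlist of confirmed IDs catches empty strings, file
paths, URLs, and job IDs with one rule, with no need to guess the ID format.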

---

## Gotcha: Embedding Canva CDN thumbnail URLs in markdown

**Why it matters:** Canva's autofill response returns short-lived,
authenticated CDN URLs from `design.canva.ai`. These expire within minutes.
If Claude embeds them as markdown images (`![](design.canva.ai/...)`), they
render as broken "Show Image" placeholders by the time the message is shown.

### ✗ Bad

Generate 8 designs → manually embed each CDN thumbnail URL in the response
as `![Hero 1](https://design.canva.ai/xxx)` → all images show as broken
gray placeholders because the URLs expired before render.

### ✓ Good

Either let the native Cowork carousel render the tool result automatically,
or export each design via `POST /exports` and embed the **permanent** export
URL. As a final fallback, link to the design's permanent edit URL
(`https://www.canva.com/d/{design_id}`). Never re-embed `design.canva.ai`
URLs.
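
When the carousel is not doing the rendering, the fallback order can be
sketched as below. The blocked host and edit URL pattern come from this
section; `design_markdown`, the design ID, and the `example.com` export URL are
hypothetical.

```python
from urllib.parse import urlparse

SHORT_LIVED_HOST = "design.canva.ai"


def design_markdown(label, design_id, export_url=None):
    """Embed an export URL if it is usable; otherwise link to the editor."""
    if export_url:
        parsed = urlparse(export_url)
        if parsed.scheme == "https" and parsed.hostname != SHORT_LIVED_HOST:
            return f"![{label}]({export_url})"
    # Fallback is a plain link, so no broken image can appear.
    return f"[{label}](https://www.canva.com/d/{design_id})"


embedded = design_markdown("Hero 1", "abc", "https://example.com/hero1.png")
fallback = design_markdown("Hero 1", "abc", "https://design.canva.ai/xxx")
print(embedded)  # ![Hero 1](https://example.com/hero1.png)
print(fallback)  # [Hero 1](https://www.canva.com/d/abc)
```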

---

## Gotcha: Listing designs one-by-one as individual image blocks

**Why it matters:** When Claude lists each design as a separate block
("Hero 1 / [image] / Hero 2 / [image]"), the images render as broken
gray "Show Image" placeholders. Presenting all designs together in a
single grouped batch triggers Cowork's side-by-side carousel, which
renders correctly.

### ✗ Bad

```
Hero 1 — Multi-property portfolio
[Show Image]
View in Canva: https://canva.com/d/xxx

Hero 2 — Coastal market case study
[Show Image]
View in Canva: https://canva.com/d/yyy
```

### ✓ Good

Present all designs in one grouped response so they render as a
side-by-side carousel. Below the carousel, add a single prompt:

```
Here are 4 hero designs for Week 1. Scroll through the carousel
above and let me know which one to keep.
```

---

## Gotcha: Generating designs sequentially instead of in parallel

**Why it matters:** Generating designs one at a time means the owner waits
through N round trips instead of one. Fire all generation requests within a
batch at once, keep the batch small enough to stay under the 100
requests/minute cap, and present the selection after all jobs complete.

### ✗ Bad

Generate design 1 → wait → show it → generate design 2 → wait → show it →
… × 8 designs. Owner watches a slow drip for 10 minutes.

### ✓ Good

Fire all designs in the current batch at once → poll all jobs concurrently →
once all complete, export each → verify visually → then present.
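
A minimal sketch of one batch using a thread pool. `generate_and_wait` (submit
plus poll) and `export` are hypothetical stand-ins for the Canva calls, and
visual verification is left to the caller.

```python
from concurrent.futures import ThreadPoolExecutor


def run_batch(specs, generate_and_wait, export):
    """Generate one batch concurrently, then export it concurrently."""
    if not specs:
        return []
    with ThreadPoolExecutor(max_workers=len(specs)) as pool:
        # list() blocks until every generation job has finished.
        design_ids = list(pool.map(generate_and_wait, specs))
        # map() returns results in input order, not completion order.
        return list(pool.map(export, design_ids))


# Fakes standing in for the real network calls.
exports = run_batch(
    ["A", "B", "C"],
    generate_and_wait=lambda spec: f"design-{spec}",
    export=lambda design_id: f"{design_id}.png",
)
print(exports)  # ['design-A.png', 'design-B.png', 'design-C.png']
```

Parallelism stays inside the batch; pacing between batches still applies.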

---

## Gotcha: Auto-selecting a brand template for Pro/Teams users

**Why it matters:** Pro/Teams users have no brand-template API access. If
Claude guesses a template by name and generates with the wrong one, the owner
gets designs in the wrong colors/fonts and has to redo the work in Canva
manually.

### ✗ Bad

```
Found template "Square Post - Blue". Using this for all feed posts.
```

…followed by 8 designs in blue when the brand is green.

### ✓ Good

```
I found 3 templates in your Canva library that could work for feed posts:
1. Square Post - Blue  (last edited March 2026)
2. Summer Promo - Green  (last edited April 2026)
3. Product Feature Card  (last edited Jan 2026)

Which one should I use?
```
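
The point is that an unclear reply never resolves to a default template. A
minimal sketch, assuming the owner answers with a list number;
`resolve_choice` is a hypothetical helper.

```python
def resolve_choice(templates, reply):
    """Return the chosen template, or None if the owner must be asked again."""
    reply = reply.strip()
    # Assumption: a valid reply is the 1-based number from the list shown.
    if reply.isdecimal() and 1 <= int(reply) <= len(templates):
        return templates[int(reply) - 1]
    return None  # no guessing and no fallback to the first match


templates = ["Square Post - Blue", "Summer Promo - Green", "Product Feature Card"]
print(resolve_choice(templates, "2"))          # Summer Promo - Green
print(resolve_choice(templates, "whichever"))  # None
```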

---

## Gotcha: Caption voice drift across a long calendar

**Why it matters:** When drafting 12–20 captions in one pass, the tone tends
to drift — early captions follow the brief's voice markers, later ones slip
into generic marketing copy. Owners notice immediately.

### ✗ Bad

Post 1: "Our handmade candles are the perfect summer gift 🌿" (matches brief: "warm, conversational")  
Post 10: "Elevate your ambiance with our artisanal fragrance collection." (corporate drift)

### ✓ Good

Before drafting, anchor on 2–3 voice markers from the brief (e.g., "casual,
friendly, uses light humor"). Re-read the first caption before writing each
new one. If the owner flags a voice mismatch on any caption, re-read it against
the voice markers and use it as the recalibration point for the remaining drafts.

---

## Gotcha: Staging HubSpot posts without verifying `scheduledAt` is in the future

**Why it matters:** HubSpot returns a validation error for any post whose
`scheduledAt` is in the past. If time has elapsed between building the calendar
and staging it, some dates may have passed.

### ✗ Bad

Build calendar on April 1st for June posts → owner approves May 15th → try to
stage without checking → post for "April 30th 10:00 AM" returns 400.

### ✓ Good

Before calling `POST /social/posts`, compare each `scheduledAt` against the
current UTC time. If any post date has passed, surface it: "The post scheduled
for April 30th has already passed. Should I skip it, or reschedule it to next
week?"
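
The comparison can be sketched as below, assuming each `scheduledAt` is an
ISO 8601 string with an explicit UTC offset. `split_by_schedule`, the post
shape, and the sample dates are hypothetical.

```python
from datetime import datetime, timezone


def split_by_schedule(posts, now=None):
    """Return (stageable, past_due) by comparing scheduledAt to UTC now."""
    now = now or datetime.now(timezone.utc)
    stageable, past_due = [], []
    for post in posts:
        when = datetime.fromisoformat(post["scheduledAt"])
        if when.tzinfo is None:
            # Assumption: a missing offset is an error, not local time.
            raise ValueError(f"{post['title']}: scheduledAt has no UTC offset")
        (stageable if when > now else past_due).append(post)
    return stageable, past_due


posts = [
    {"title": "Spring", "scheduledAt": "2026-04-30T10:00:00+00:00"},
    {"title": "Summer", "scheduledAt": "2026-06-05T10:00:00+00:00"},
]
approved_on = datetime(2026, 5, 15, tzinfo=timezone.utc)
stageable, past_due = split_by_schedule(posts, now=approved_on)
print([p["title"] for p in past_due])  # ['Spring']
```

Run the check at staging time, not at calendar time, and raise each `past_due`
post with the owner before calling HubSpot.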
