# HubSpot Campaign Staging Reference

Requires: **HubSpot Marketing Hub Professional** (or higher).  
Base URL: `https://api.hubapi.com`  
Auth: Bearer token (OAuth 2.0 or private app token).

---

## Table of contents

1. [Tier check](#tier-check)
2. [Create a campaign](#create-a-campaign)
3. [Create a social post](#create-a-social-post)
4. [Verify the scheduled queue](#verify-the-scheduled-queue)
5. [CSV fallback (non-Professional users)](#csv-fallback-non-professional-users)
6. [Field reference](#field-reference)

---

## Tier check

If you're unsure whether the user has Marketing Hub Professional:

```
GET /crm/v3/objects/companies?limit=1
```

Check the `subscriptionType` on the account. If the API returns a 403 on
social endpoints, tell the user: "HubSpot campaign staging requires Marketing
Hub Professional. Your current plan doesn't include it. I can export a
scheduling CSV instead — would that work?"
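
A minimal sketch of the 403 check, assuming the channels endpoint from this
page is a suitable social endpoint to probe. The helper name
`has_social_access`, the injectable `opener`, and the 10-second timeout are
hypothetical.

```python
import urllib.error
import urllib.request

BASE_URL = "https://api.hubapi.com"


def has_social_access(token, opener=urllib.request.urlopen):
    """Hypothetical helper: True if the probe succeeds, False on a 403."""
    # Assumption: the channels endpoint is representative of social access.
    request = urllib.request.Request(
        f"{BASE_URL}/marketing/v3/social/channels",
        headers={"Authorization": f"Bearer {token}"},
    )
    try:
        with opener(request, timeout=10):
            return True
    except urllib.error.HTTPError as err:
        if err.code == 403:
            return False  # offer the CSV fallback
        raise  # 401, 429, 5xx and others say nothing about the plan tier
```

A 403 can also come from a token that lacks the required scopes, so it is worth
confirming the app's scopes before blaming the plan.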

---

## Create a campaign

```
POST /marketing/v3/campaigns
{
  "name": "Summer Sale 2026 — Social",
  "startDate": "2026-06-01",
  "endDate":   "2026-06-30",
  "currencyCode": "<Currency from the Business context block, e.g. AUD>",
  "utm": {
    "source": "social",
    "medium": "owned",
    "campaign": "summer-sale-2026"
  }
}
```

Response: `{ "id": "<campaign_id>", ... }`. Save the `id`; each social post references it as `campaignId`.
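
One way to assemble this request in code, as a sketch. The path and field names
are copied from the request above and should be checked against HubSpot's
current Campaigns API reference; the helper name `campaign_request` and the
date-order check are assumptions.

```python
import json
import urllib.request

BASE_URL = "https://api.hubapi.com"


def campaign_request(token, name, start, end, currency, utm_campaign):
    """Hypothetical helper: build (but do not send) the campaign POST.

    `start` and `end` are datetime.date values.
    """
    # Assumption: reject a reversed date range before calling the API.
    if end < start:
        raise ValueError("endDate is before startDate")
    body = {
        "name": name,
        "startDate": start.isoformat(),  # YYYY-MM-DD
        "endDate": end.isoformat(),
        "currencyCode": currency,  # from the Business context block
        "utm": {"source": "social", "medium": "owned", "campaign": utm_campaign},
    }
    return urllib.request.Request(
        f"{BASE_URL}/marketing/v3/campaigns",
        data=json.dumps(body).encode("utf-8"),
        headers={
            "Authorization": f"Bearer {token}",
            "Content-Type": "application/json",
        },
        method="POST",
    )
```

Pass the result to `urllib.request.urlopen` and read `id` from the JSON response.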

---

## Create a social post

One call per calendar row. Stage as `SCHEDULED`, never `PUBLISHED`.

```
POST /marketing/v3/social/posts
{
  "campaignId": "<campaign_id>",
  "channelId":  "<hubspot_channel_id>",
  "content": {
    "body": "<approved caption text>"
  },
  "scheduledAt": "2026-06-03T10:00:00Z",
  "attachments": [
    {
      "url": "<canva_export_png_url>"
    }
  ],
  "status": "SCHEDULED"
}
```
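
The one-call-per-row rule can be sketched as a mapping from calendar rows to
request bodies. The helper name `post_bodies`, the row keys (`channel`,
`caption`, `scheduled_at`, `image_url`), and the `channel_ids` dict (channel
type to `channelId`) are hypothetical.

```python
def post_bodies(rows, campaign_id, channel_ids):
    """Hypothetical helper: return one request body per calendar row."""
    return [
        {
            "campaignId": campaign_id,
            # Assumption: channel_ids is keyed by upper-case channel type.
            "channelId": channel_ids[row["channel"].upper()],
            "content": {"body": row["caption"]},
            "scheduledAt": row["scheduled_at"],
            "attachments": [{"url": row["image_url"]}],
            # Hard-coded so a row can never request PUBLISHED.
            "status": "SCHEDULED",
        }
        for row in rows
    ]
```

Building every body before sending the first one means an unknown channel fails
the whole batch up front instead of leaving it half staged.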

**`channelId`**: the ID of the connected HubSpot Social account (not the
platform name). Retrieve the connected accounts:

```
GET /marketing/v3/social/channels
```

Match on `type` (`INSTAGRAM`, `FACEBOOK`, `TWITTER`, `LINKEDIN`) and use that account's `id` as `channelId`.
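
A sketch of the match, assuming the response has already been parsed into a
list of dicts with `type` and `id` keys. The helper name `channel_id_for` and
the choice to stop on zero or multiple matches are assumptions.

```python
def channel_id_for(channels, channel_type):
    """Hypothetical helper: return the id of the single account of this type."""
    wanted = channel_type.upper()
    ids = [channel["id"] for channel in channels if channel["type"] == wanted]
    if not ids:
        raise LookupError(f"no connected {wanted} account")
    if len(ids) > 1:
        # Assumption: ask the owner which account to use instead of guessing.
        raise LookupError(f"multiple {wanted} accounts: {ids}")
    return ids[0]
```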

**`scheduledAt`**: must be later than the time of the API call. Default to
noon in the owner's timezone unless they specify otherwise.
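
A minimal sketch of both rules (noon default, future-only), producing an ISO
8601 string with an offset. The helper name `scheduled_at` and its parameters
are hypothetical; `tz` is assumed to be a `tzinfo` for the owner's timezone.

```python
from datetime import datetime, time, timezone


def scheduled_at(day, tz, at=time(12, 0), now=None):
    """Hypothetical helper: ISO 8601 send time for `day` in timezone `tz`."""
    when = datetime.combine(day, at, tzinfo=tz)  # defaults to local noon
    if now is None:
        now = datetime.now(timezone.utc)
    # Aware datetimes compare by absolute instant, whatever their offsets.
    if when <= now:
        raise ValueError(f"{when.isoformat()} is not in the future")
    return when.isoformat()
```

Passing a named zone such as `zoneinfo.ZoneInfo("America/Chicago")` (an example
zone) keeps the offset correct across daylight saving changes, which a fixed
offset would not.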

---

## Verify the scheduled queue

After staging all posts:

```
GET /marketing/v3/social/posts?status=SCHEDULED&campaignId=<campaign_id>
```

Show the results in a table: date, channel, first 60 characters of the caption,
status. Also provide the direct HubSpot campaign URL, where `{portalId}` is the
HubSpot account ID:
`https://app.hubspot.com/content/{portalId}/social/campaigns/{campaign_id}`

Tell the user: "Posts are scheduled and will publish automatically. You can
cancel or edit any post in HubSpot before the send time."

---

## CSV fallback (non-Professional users)

When HubSpot staging is not available, export a CSV the user can import into
Buffer, Later, or their scheduler of choice.

Column headers:

```
Date,Time,Channel,Caption,ImageURL,Status
```

Example row:

```
2026-06-03,10:00 AM CDT,Instagram,"Summer Sale: 30% off candles ☀️ ...",https://canva.com/export/...,Scheduled
```
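
Captions often contain commas, quotes, or line breaks, so a CSV writer is safer
than joining strings by hand. A minimal sketch; the helper name
`scheduling_csv` and the row keys (`when`, `channel`, `caption`, `image_url`)
are hypothetical, and `when` is assumed to be a timezone-aware `datetime`.

```python
import csv
import io

HEADERS = ["Date", "Time", "Channel", "Caption", "ImageURL", "Status"]


def scheduling_csv(rows):
    """Hypothetical helper: return the scheduling CSV as a string."""
    buffer = io.StringIO()
    writer = csv.writer(buffer)  # quotes a field only when it needs quoting
    writer.writerow(HEADERS)
    for row in rows:
        when = row["when"]  # assumption: aware datetime with a named zone
        writer.writerow([
            when.strftime("%Y-%m-%d"),
            when.strftime("%I:%M %p %Z"),  # 12-hour time plus zone name
            row["channel"],
            row["caption"],
            row["image_url"],
            "Scheduled",
        ])
    return buffer.getvalue()
```

Write the result with `open(path, "w", newline="", encoding="utf-8")` so emoji
and line endings survive. Each scheduler may expect its own column layout, so
check its import template.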

Tell the user: "I've prepared a scheduling CSV since your HubSpot plan doesn't
include social staging. You can import this into Buffer or Later. [file path]"

---

## Field reference

| Field | Type | Notes |
|-------|------|-------|
| `campaignId` | string | UUID from campaign creation |
| `channelId` | string | From `GET /social/channels` |
| `content.body` | string | Caption text; max 2,000 chars |
| `scheduledAt` | ISO 8601 | Must be future time; include timezone offset |
| `attachments[].url` | string | Public URL (Canva export URL works) |
| `status` | enum | Always `"SCHEDULED"` — never `"PUBLISHED"` |
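
The table's constraints can be checked before each call. A sketch; the helper
name `validate_post` is hypothetical, and treating any `http` or `https` URL as
public is an assumption (the check does not fetch the URL).

```python
from datetime import datetime
from urllib.parse import urlparse

MAX_BODY_CHARS = 2000


def validate_post(post, now):
    """Hypothetical helper: list problems; `now` is an aware datetime."""
    problems = []
    for key in ("campaignId", "channelId"):
        if not post.get(key):
            problems.append(f"{key} is missing")
    if len(post["content"]["body"]) > MAX_BODY_CHARS:
        problems.append("content.body is too long")
    when = datetime.fromisoformat(post["scheduledAt"].replace("Z", "+00:00"))
    if when.tzinfo is None:
        problems.append("scheduledAt has no timezone offset")
    elif when <= now:
        problems.append("scheduledAt is not in the future")
    for attachment in post.get("attachments", []):
        # Assumption: scheme check only; reachability is not tested.
        if urlparse(attachment["url"]).scheme not in ("http", "https"):
            problems.append("attachment url is not http(s)")
    if post.get("status") != "SCHEDULED":
        problems.append("status must be SCHEDULED")
    return problems
```

Returning a list instead of raising lets you report every problem in a row at
once.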
