---
name: cash-flow-snapshot
description: >
  Reads AR/AP, historical cash timing, and known fixed costs from the ledger
  (MYOB, NetSuite, QuickBooks, Xero, or Zoho Books), from PayPal, Shopify,
  Square, or Stripe, or from a CSV upload, and produces a 30/60/90-day cash
  flow forecast with percentage-variance confidence bands and named risk
  flags. Delivers a chat summary, a forecast page, and a downloadable XLSX.
  Use when the user asks "forecast my cash flow," "will I make payroll,"
  mentions "runway," or says "cash crunch."
  Falls back to CSV upload when no connector is live.
compatibility: "Requires one or more of: a ledger MCP (MYOB, NetSuite, QuickBooks, Xero, Zoho Books), PayPal MCP, Shopify MCP, Square MCP, Stripe MCP, file upload (CSV fallback). Output uses xlsx skill."
---

# Cash Flow Snapshot

Produces a 30/60/90-day cash flow forecast with percentage-variance confidence
bands and named risk flags. Delivers a two-part output: a concise chat summary
and a downloadable XLSX workbook.

**Quick start**

> "Will I make payroll next month?"

Claude pulls the current bank balance, AR/AP, and fixed costs from connected
sources, calculates expected inflows and outflows across 30, 60, and 90-day
windows, applies confidence bands from each customer's payment variance, and
flags specific risks by name.

---

## Workflow

### Step 1 — Identify available data sources

Check which connectors are live. Pull from every one that is, in one batch:

1. The ledger (MYOB, NetSuite, QuickBooks, Xero, or Zoho Books, whichever is connected): AR aging, AP, fixed costs, and the cash balance. Ledgers are peers (`../../shared/connector-neutrality.md`); if two are connected, ask which is the source of record and take totals from that one only
2. PayPal: transaction history and settlement timing
3. Square: sales and payout history
4. Stripe: charge and payout history
5. Shopify: orders (`list-orders`) as the inflow, plus payout timing. Shopify on its own is enough to run, since for a commerce business it is often the largest inflow. The payout read may fail because the connector's scopes exclude Shopify Payments. If it does, ask the owner for their payout schedule and model from that; never infer a lag (`reference/v2_sources.md`)
6. CSV upload: the fallback when no connector is live

If no connector is live and no file is attached, ask the user to either connect
a source or upload a CSV (income/expense tabular data, any reasonable format).
Note which sources were used in the output — this affects confidence band width.
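
The selection rules above can be sketched as one decision function. This is a
minimal sketch, assuming live connectors arrive as a list of display names;
`plan_sources` and its parameters are hypothetical, not part of any connector.

```python
LEDGERS = {"MYOB", "NetSuite", "QuickBooks", "Xero", "Zoho Books"}
PAYMENT_SOURCES = {"PayPal", "Square", "Stripe", "Shopify"}


def plan_sources(live, has_csv, source_of_record=None):
    """Hypothetical helper. Returns (sources_to_pull, question_for_owner)."""
    ledgers = sorted(LEDGERS & set(live))
    payments = sorted(PAYMENT_SOURCES & set(live))

    if len(ledgers) > 1:
        # Ledgers are peers: ask instead of picking one silently.
        if source_of_record not in ledgers:
            return [], f"Which is the source of record: {' or '.join(ledgers)}?"
        ledgers = [source_of_record]

    sources = ledgers + payments
    if sources:
        return sources, None
    if has_csv:
        # CSV is used only when no connector is live.
        return ["CSV"], None
    return [], "Connect a source or upload a CSV."
```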

**Always establish the starting cash balance** — "will I make payroll" is a
question about the balance, not the net. Pull it in Step 2, or ask: "What's in
the business account right now, and as of what date?" **Never assume one.** If
nobody knows, head the output "no opening balance — net change only" and drop
cash-on-hand from the risk flags.

### Step 2 — Pull the data

**From the ledger:**
- Balance sheet: bank and cash balances with the as-of date — the opening balance
  (MYOB holds none; see `reference/v2_sources.md`)
- AR aging report: customer name, invoice amount, invoice date, due date, days outstanding
- AP: vendor name, amount due, due date
- Recurring fixed costs: rent, payroll, subscriptions (look for recurring transactions)

**From Gusto, when connected:**
- The next payroll run's date and expected amount, plus the regular pay-schedule
  cadence. These give real numbers for the biggest fixed cost instead of
  inferring payroll from recurring transactions. When Gusto and the ledger
  disagree on payroll, trust Gusto for timing and amount and say so in the output
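
One way to turn the next run and the cadence into dated outflows is sketched
here. It assumes a fixed interval in days (7 for weekly, 14 for biweekly);
semi-monthly and monthly schedules would need calendar logic instead. Both
function names are hypothetical and neither reflects Gusto's API.

```python
from datetime import date, timedelta


def project_payroll(next_run, amount, cadence_days, today, horizon_days=90):
    """Hypothetical helper. Lists (date, amount) for runs inside the horizon."""
    if cadence_days <= 0:
        raise ValueError("cadence_days must be positive")
    end = today + timedelta(days=horizon_days)
    runs = []
    run = next_run
    while run <= end:
        # Assumption: every run repeats the next run's expected amount.
        runs.append((run, amount))
        run += timedelta(days=cadence_days)
    return runs


def choose_payroll(gusto, ledger):
    """Hypothetical helper. Prefers Gusto and returns a note on disagreement."""
    if gusto is None:
        return ledger, None
    if ledger is not None and ledger != gusto:
        return gusto, "Gusto and the ledger disagree on payroll; using Gusto."
    return gusto, None


# Illustrative figures: biweekly payroll starting April 15.
runs = project_payroll(date(2025, 4, 15), 22000, 14, date(2025, 4, 1))
```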

**From PayPal / Stripe / Square:**
- Settlement history: transaction date, amount, settlement date
- Use settlement lag (transaction date → payout date) to compute the mean and
  standard deviation of each source's payment delay
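
A minimal sketch of the per-source lag calculation, assuming settlements have
already been normalized to `(source, transaction_date, payout_date)` tuples.
That shape and the function name are hypothetical; each processor returns its
own fields.

```python
from collections import defaultdict
from datetime import date
from statistics import mean, stdev


def settlement_lag_stats(settlements):
    """Hypothetical helper. Maps source -> (mean_lag_days, stddev_days)."""
    lags = defaultdict(list)
    for source, txn_date, payout_date in settlements:
        lags[source].append((payout_date - txn_date).days)
    return {
        # Sample stddev needs two or more points; report None otherwise.
        source: (mean(days), stdev(days) if len(days) > 1 else None)
        for source, days in lags.items()
    }


# Illustrative settlements only.
stats = settlement_lag_stats([
    ("Stripe", date(2025, 3, 3), date(2025, 3, 4)),
    ("Stripe", date(2025, 3, 10), date(2025, 3, 12)),
    ("Stripe", date(2025, 3, 17), date(2025, 3, 20)),
    ("Square", date(2025, 3, 5), date(2025, 3, 6)),
])
```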

**From CSV upload:**
- Parse as income/expense tabular data
- Required columns (flexible naming): date, amount, type (income or expense), description
- If columns are ambiguous, show the header row and ask the user to confirm mapping
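
Flexible naming can be handled with a synonym lookup that refuses to guess. In
this sketch the synonym lists and `map_columns` are hypothetical; a field with
zero or several matching columns counts as ambiguous and goes back to the user.

```python
import csv
import io

# Hypothetical synonym lists; extend them to match real exports.
SYNONYMS = {
    "date": {"date", "transaction date", "posted"},
    "amount": {"amount", "total", "value"},
    "type": {"type", "income/expense"},
    "description": {"description", "memo", "details"},
}


def map_columns(csv_text):
    """Returns (header_row, field_to_column, fields_needing_confirmation)."""
    header = next(csv.reader(io.StringIO(csv_text)))
    mapping, unresolved = {}, []
    for field, names in SYNONYMS.items():
        matches = [col for col in header if col.strip().lower() in names]
        if len(matches) == 1:
            mapping[field] = matches[0]
        else:
            # Missing or duplicated: show the header row and ask the user.
            unresolved.append(field)
    return header, mapping, unresolved
```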

### Step 3 — Compute historical payment timing

For each AR customer (or income source from CSV), calculate:
- **Mean payment lag:** average days from invoice/transaction date to receipt
- **Payment variance:** measured as the standard deviation, in days, of payment
  lag across the last 6–12 payments
- Use the payment variance to set confidence band width (see Step 4)

If fewer than 3 payments exist for a customer, use the population mean (the mean
lag across all customers) as the point estimate and apply the default ±30% band.
When running on CSV data with sufficient history (≥3 payments per source),
compute the band from the actual payment variance; do not assume ±30%.
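
The thin-history fallback can be sketched as follows. Assumptions not fixed by
this skill: lags are listed oldest first, both statistics use the last 12
payments, the deviation is the sample standard deviation, and the population
mean pools every payment on record. `payment_timing` is a hypothetical name.

```python
from statistics import mean, stdev

MIN_PAYMENTS = 3      # Below this, fall back to the default band.
HISTORY = 12          # Upper end of the 6-12 payment lookback.
DEFAULT_BAND = 0.30   # The default +/-30% band.


def payment_timing(lags_by_customer):
    """Hypothetical helper. Input maps customer -> lag days, oldest first."""
    # Assumption: the population mean pools all payments across customers.
    population_mean = mean(
        lag for lags in lags_by_customer.values() for lag in lags
    )
    timing = {}
    for customer, lags in lags_by_customer.items():
        recent = lags[-HISTORY:]
        if len(recent) < MIN_PAYMENTS:
            timing[customer] = {
                "mean_lag": population_mean,
                "stddev": None,
                "default_band": DEFAULT_BAND,
            }
        else:
            timing[customer] = {
                "mean_lag": mean(recent),
                "stddev": stdev(recent),
                "default_band": None,
            }
    return timing


# Illustrative history: Customer Y has only 2 payments on record.
timing = payment_timing({"X": [30, 40, 50], "Y": [10, 20]})
```

Any customer with a `default_band` set is a candidate for the thin data warning
in Step 5.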

### Step 4 — Build the 30/60/90-day forecast

Produce three time windows: 0–30 days, 31–60 days, 61–90 days.

For each window, compute:

| Line | Method |
|---|---|
| Expected inflows | AR due in window, adjusted for mean payment lag |
| Expected outflows | AP due in window + fixed costs falling in window |
| Net cash position | Inflows − Outflows |
| Confidence band | ± weighted average payment variance as a % of expected inflows |
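
The first three rows of the table can be sketched as a bucketing pass. It
assumes expected receipt is the invoice date plus the customer's mean lag (the
Step 3 definition) and that anything already past its expected date lands in
the first window. The tuple shapes and `window_totals` are hypothetical.

```python
from datetime import date, timedelta

WINDOWS = [(0, 30), (31, 60), (61, 90)]


def window_totals(invoices, outflows, today):
    """Hypothetical helper.

    invoices: (invoice_date, amount, mean_lag_days)
    outflows: (due_date, amount) for AP and fixed costs
    """
    totals = {w: {"inflows": 0, "outflows": 0} for w in WINDOWS}

    def add(when, amount, line):
        # Assumption: past-dated items count as day 0. Beyond day 90 is dropped.
        day = max((when - today).days, 0)
        for start, end in WINDOWS:
            if start <= day <= end:
                totals[(start, end)][line] += amount

    for invoice_date, amount, mean_lag in invoices:
        add(invoice_date + timedelta(days=round(mean_lag)), amount, "inflows")
    for due_date, amount in outflows:
        add(due_date, amount, "outflows")
    for row in totals.values():
        row["net"] = row["inflows"] - row["outflows"]
    return totals


# Illustrative data: the 8,400 invoice is expected on day 48.
totals = window_totals(
    invoices=[(date(2025, 3, 20), 5000, 30), (date(2025, 4, 1), 8400, 48)],
    outflows=[(date(2025, 4, 15), 22000)],
    today=date(2025, 4, 1),
)
```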

Confidence band formula:
```
band_pct = weighted_avg_stddev_days / avg_payment_lag_days
low  = net_cash × (1 − band_pct)
high = net_cash × (1 + band_pct)
```

Round `band_pct` to one decimal place as a percentage (for example, 23.4%). Cap
it at ±50%: higher variance means the data is too thin to model, so flag it
instead (see Step 5).
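
A minimal sketch of the band for one window, applying it to net cash as
the formula above describes; `confidence_band` is a hypothetical name.

```python
CAP = 0.50


def confidence_band(inflows, outflows, weighted_avg_stddev_days, avg_payment_lag_days):
    """Hypothetical helper.

    Returns (band_pct, low, high, too_thin), with band_pct as a fraction.
    """
    net_cash = inflows - outflows
    if inflows == 0:
        # No inflows means no payment timing to vary.
        return 0.0, net_cash, net_cash, False

    if avg_payment_lag_days <= 1:
        # Near-immediate settlement: use 5% and skip the division.
        band = 0.05
    else:
        # Three decimals as a fraction is one decimal as a percentage.
        band = round(weighted_avg_stddev_days / avg_payment_lag_days, 3)
    too_thin = band > CAP
    band = min(band, CAP)

    return band, round(net_cash * (1 - band), 2), round(net_cash * (1 + band), 2), too_thin


# Illustrative window: 20,000 in, 17,000 out, 20% band.
result = confidence_band(20000, 17000, 8, 40)
```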

### Step 5 — Flag named risks

Scan for conditions that push the low-band estimate negative or create a
liquidity crunch. For each risk found, produce a one-line flag:

- **Late-payer risk:** "Customer X historically pays 18 days late; that shifts
  their USD 8,400 invoice out of the 30-day window into day 48."
- **Payroll crunch:** "Payroll (USD 22,000) hits April 15. Opening balance USD 31,000
  on April 1, plus inflows, minus outflows, puts low-band cash on hand April 14
  at USD 19,200. Shortfall risk: USD 2,800." Needs a sourced balance.
- **Thin data warning:** "Only 2 payments on record for Customer Y — confidence
  band set to default ±30%."
- **No-connector warning:** "Running on CSV data only — no real-time AP or
  recurring cost data. Confidence bands are wider than normal."

Limit to the top 5 risks by severity (largest dollar impact first).
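
The payroll crunch check and the ranking can be sketched with the figures from
the sample flag above. The split of the April flows into one inflow and one
outflow is invented for illustration, and both function names are hypothetical.

```python
from datetime import date


def payroll_shortfall(opening, low_band_flows, payroll_date, payroll_amount):
    """Hypothetical helper. Flows are (date, signed_amount), excluding payroll."""
    if opening is None:
        # No sourced balance: skip the flag rather than assume one.
        return None
    cash = opening + sum(amt for when, amt in low_band_flows if when < payroll_date)
    return max(payroll_amount - cash, 0)


def top_risks(flags, limit=5):
    """Hypothetical helper. Flags are (text, dollar_impact), largest first."""
    return sorted(flags, key=lambda flag: flag[1], reverse=True)[:limit]


# Illustrative split: 31,000 + 6,200 - 18,000 leaves 19,200 on April 14.
flows = [(date(2025, 4, 8), 6200), (date(2025, 4, 10), -18000)]
shortfall = payroll_shortfall(31000, flows, date(2025, 4, 15), 22000)
print(shortfall)  # 2800
```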

### Step 6 — Deliver outputs

**Chat summary** (always). Use a markdown table for the forecast, not a fenced
code block — the chat surface renders markdown tables; a fenced block shows up
as raw monospace text. Shape:

- Title line: Cash Flow Snapshot — <date range>
- Source(s): <connectors used>
- Opening balance: AUD X,XXX as of <date> (or: none on file — net change only)

Then the forecast as a markdown table, amounts carrying the business's currency
code (`../../shared/currency-and-locale.md`), never a bare symbol:

| Window | Expected | Low | High |
|---|---|---|---|
| 30-day net | AUD X,XXX | AUD X,XXX | AUD X,XXX |
| 60-day net | AUD X,XXX | AUD X,XXX | AUD X,XXX |
| 90-day net | AUD X,XXX | AUD X,XXX | AUD X,XXX |

Then risks as a short bulleted list under "⚠ Risks flagged: <count>".
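
If the table is generated rather than typed, a sketch like this keeps the
currency code on every amount. Whole-unit rounding and comma separators are
assumptions (defer to the locale rules), and `forecast_table` is hypothetical.

```python
def forecast_table(currency, windows):
    """Hypothetical helper. windows: (label, expected, low, high)."""
    lines = ["| Window | Expected | Low | High |", "|---|---|---|---|"]
    for label, *amounts in windows:
        # Assumption: whole units with comma thousands separators.
        cells = [f"{currency} {amount:,.0f}" for amount in amounts]
        lines.append("| " + " | ".join([label, *cells]) + " |")
    return "\n".join(lines)


# Illustrative amounts only.
table = forecast_table("AUD", [("30-day net", 3000, -1000, 7000)])
```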

**XLSX workbook** (always): read `xlsx/SKILL.md` first, then produce three sheets:

1. **Summary** — the 30/60/90 forecast table with confidence bands. Beneath
   each window row, expand inline sub-rows showing the individual transactions
   that make up its inflows (green) and outflows (red). This makes the estimates
   auditable without leaving the Summary sheet.

2. **Detail** — all transactions grouped by window, sorted by date within each
   group. Include a running net column (cumulative inflows minus outflows within
   the window) and a subtotal row at the bottom of each window showing total
   inflows, total outflows, and net. Grey out past transactions in a separate
   section at the bottom for reference. Ensure all three windows have rows even
   if one is empty — show a "No transactions in this window" placeholder row.

3. **Risks** — the flagged risks with dollar impact and affected window.

Save as `cash-flow-snapshot-[YYYY-MM-DD].xlsx`.
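
The Detail sheet's row logic and the filename can be sketched independently of
the XLSX writer. This assumes transactions are `(date, description,
signed_amount)` tuples keyed by window; the column order and both function
names are hypothetical, and styling is left to the xlsx skill.

```python
from datetime import date


def detail_rows(transactions_by_window):
    """Hypothetical helper.

    Row shape: (window, date, description, inflow, outflow, running_net).
    """
    rows = []
    for window in ("0-30", "31-60", "61-90"):
        txns = sorted(transactions_by_window.get(window, []))
        if not txns:
            rows.append((window, None, "No transactions in this window",
                         None, None, None))
        # The running net restarts at zero for each window.
        inflows = outflows = 0
        for when, description, amount in txns:
            inflow, outflow = max(amount, 0), max(-amount, 0)
            inflows += inflow
            outflows += outflow
            rows.append((window, when, description, inflow, outflow,
                         inflows - outflows))
        rows.append((window, None, "Subtotal", inflows, outflows,
                     inflows - outflows))
    return rows


def workbook_name(today):
    """Hypothetical helper. Builds the dated filename."""
    return f"cash-flow-snapshot-{today.isoformat()}.xlsx"


# Illustrative transactions, deliberately out of date order.
rows = detail_rows({"0-30": [
    (date(2025, 4, 15), "Payroll", -22000),
    (date(2025, 4, 8), "Customer X", 6200),
]})
```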

**The forecast page** (always, alongside the chat summary and never instead of
it): deliver it in the owner's stored output preference, and never default to a
markdown file. Check the `## Business context` block's `Output preference`
(shared style guide rule, `../../shared/artifact-style.md`):

- **Visual artifact (the default):** render the full forecast as an HTML page
  in the house style. The 30/60/90-day nets are stat tiles with the confidence
  range as each tile's context line; the transaction detail is a table with
  right-aligned tabular-nums amounts; each risk flag carries a status pill —
  critical for a projected shortfall, warn for late-payer and thin-data flags;
  sources and opening balance sit in a small header panel.
- **docx / md / notion / canva preference:** deliver the same content in that
  form: a DOCX or markdown file, a Notion page created via the connector
  (named destination, never overwriting), or a Canva Doc created via the Canva
  connector (a new design each run, named with the date; tables become
  lists). If Notion or Canva is not connected, fall back to the visual
  artifact and tell the owner why. The XLSX still ships alongside.
- **Best for skill:** use the visual artifact — a forecast is read at a glance
  and re-run often.

---

## After the run

Give one line on what just happened: the forecast is built and the risks are
named. Then offer the single most relevant next step, plus at most two related ones:

- If a payroll crunch was flagged: "Can I make payroll?" runs `/plan-payroll`.
- "Who owes me money?" runs `invoice-chase` to pull collections forward.
- "Close the month" runs `/close-month` so the next forecast runs on clean books.

Max three offers, and never repeat an offer the owner declined this session.

## Approval gates

This skill only reads from its financial sources, so there is no approval gate
before generating the forecast.

Remind the user after delivery:
> "This forecast is based on [sources listed]. It is not a substitute for
> accounting advice — verify with your bookkeeper before making financing decisions."

---

## More sources, and a schedule

Read `reference/v2_sources.md` for the full mapping:

- **Shopify** — payments inflow timing, which is often the largest single inflow for a commerce business and settles on a delay worth modeling
- **NetSuite** — a ledger of record, common at the larger end of the segment: AR, AP, fixed costs, and the cash balance via reports and SuiteQL
- **Xero** — a ledger of record: aged receivables, bills, bank balances, and the organisation's currency and financial year
- **Ramp** — card spend that hasn't hit the books yet, which is the most common reason a forecast is quietly optimistic
- **Ramp balances** — real business and treasury account balances with history. When the owner banks with Ramp this is a sourced opening balance rather than a number they had to remember
- **MYOB** — AR and AP legs for MYOB shops. Read-only, and it holds **no bank or cash balances at all** — never source an opening balance from it

Nothing about the forecast logic changes. These are additional inputs to the same model.

### Running on a schedule

This skill is schedulable. The monthly preset is a cash heads-up before the month turns.

Offer it once, after a forecast the owner found useful:

```
Want this monthly, a few days before month end? That's when it's most useful,
and it's the same forecast you just got.
```

Scheduling is a property of this skill. There is no separate command for it.

### QuickBooks report traps

**QuickBooks summary fields lie.** Read `../../shared/quickbooks-report-traps.md` before quoting any total from a QuickBooks summary object: the AP aging summary nets vendor credits into its buckets and can show a negative overdue figure, and the P&L summary can report expenses as zero against real rows. Total the rows, or use the detail call.
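
A minimal sketch of totaling the AP rows so that vendor credits cannot hide overdue bills. The `(kind, date, amount)` row shape and `overdue_ap` are hypothetical, not the QuickBooks report schema.

```python
from datetime import date


def overdue_ap(rows, today):
    """Hypothetical helper. Returns (overdue_bills, vendor_credits) separately."""
    # Assumption: amounts are positive and `kind` is "bill" or "credit".
    overdue = sum(amt for kind, due, amt in rows if kind == "bill" and due < today)
    credits = sum(amt for kind, _, amt in rows if kind == "credit")
    return overdue, credits


# Illustrative rows: netting the credit would show -300 overdue.
overdue, credits = overdue_ap(
    [("bill", date(2025, 3, 1), 1200), ("credit", date(2025, 3, 5), 1500)],
    today=date(2025, 4, 1),
)
```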

## Reference files

| File | Load when |
|---|---|
| `reference/gotchas.md` | When a connector returns unexpected data or variance is extreme |
| `reference/examples/worked-example.md` | When modeling the output format for a new data shape |
| `reference/v2_sources.md` | When pulling from Shopify, NetSuite, Xero, Ramp, or MYOB |

## Using a tool that isn't listed

The connectors named in this skill are the tested paths, not a wall. If the owner wants this flow to use a tool that isn't connected or listed, offer `build-connector` — it checks the connector directory first and connects through Zapier otherwise, never hand-building against a raw API. Once the connection exists, the tool joins this skill like any other optional connector, under the same approval gates.
