# Worked example — cash-flow-snapshot

**Scenario:** Small services business. QuickBooks + PayPal connected. Three
active customers, monthly payroll, office rent.

---

## Input data (pulled from connectors)

**AR aging (QuickBooks):**

| Customer       | Invoice | Amount     | Due Date | Days Outstanding |
|----------------|---------|------------|----------|------------------|
| Acme Corp      | INV-112 | USD 8,400  | Apr 10   | 12               |
| BlueSky LLC    | INV-108 | USD 14,200 | Apr 22   | 0                |
| Crestwood Inc  | INV-115 | USD 6,000  | May 5    | n/a              |

**Historical payment lag (days after due date, from PayPal settlements):**

| Customer       | Mean Lag | Std Dev | Payments on Record |
|----------------|----------|---------|--------------------|
| Acme Corp      | 18 days  | 4 days  | 11                 |
| BlueSky LLC    | 7 days   | 2 days  | 8                  |
| Crestwood Inc  | 12 days  | 5 days  | 6                  |

**Fixed costs (QuickBooks recurring AP):**
- Payroll: USD 22,000 — hits April 15
- Rent: USD 3,200 — hits May 1
- Software subscriptions: USD 480 — hits May 1

---

## Step 3 output — adjusted inflow dates

| Customer       | Invoice Amount | Adj. Receipt Date | Notes                        |
|----------------|----------------|-------------------|------------------------------|
| Acme Corp      | USD 8,400      | Apr 28            | Due Apr 10 + 18-day mean lag |
| BlueSky LLC    | USD 14,200     | Apr 29            | Due Apr 22 + 7-day mean lag  |
| Crestwood Inc  | USD 6,000      | May 17            | Due May 5 + 12-day mean lag  |
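
The date shift in this table can be sketched in a few lines. This is a minimal illustration, assuming lags are counted in calendar days (no weekend or holiday adjustment) and taking the year 2026 from the chat summary. All variable and function names are hypothetical.

```python
from datetime import date, timedelta

# Hypothetical names; values come from the input tables.
DUE_DATES = {
    "Acme Corp": date(2026, 4, 10),
    "BlueSky LLC": date(2026, 4, 22),
    "Crestwood Inc": date(2026, 5, 5),
}
MEAN_LAG_DAYS = {"Acme Corp": 18, "BlueSky LLC": 7, "Crestwood Inc": 12}


def adjusted_receipt_date(due: date, mean_lag_days: int) -> date:
    """Shift a due date by the customer's mean lag (assumed calendar days)."""
    return due + timedelta(days=mean_lag_days)


adjusted = {
    customer: adjusted_receipt_date(due, MEAN_LAG_DAYS[customer])
    for customer, due in DUE_DATES.items()
}

for customer, receipt in adjusted.items():
    print(customer, receipt.isoformat())
# Acme Corp 2026-04-28
# BlueSky LLC 2026-04-29
# Crestwood Inc 2026-05-17
```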

---

## Step 4 output — 30/60/90 forecast

Confidence band calculation:
- Weighted avg stddev: 3.6 days
- Weighted avg mean lag: 12.7 days
- band_pct = 3.6 / 12.7 = **28.3%**

| Window  | Expected Inflows | Expected Outflows | Net      | Low (−28%) | High (+28%) |
|---------|-----------------|-------------------|----------|------------|-------------|
| 0–30d   | USD 22,600         | USD 22,000           | +USD 600    | −USD 5,928    | +USD 7,128     |
| 31–60d  | USD 6,000          | USD 3,680            | +USD 2,320  | +USD 1,670    | +USD 2,970     |
| 61–90d  | USD 0              | USD 0                | USD 0       | —          | —           |

---

## Step 5 output — risks flagged

1. **Payroll crunch:** Payroll (USD 22,000) hits April 15. Low-band inflows through
   April 14: USD 0 (the earliest AR receipts fall on April 28–29). Shortfall risk: up to USD 22,000.
   *Recommend: confirm receivables timing with Acme and BlueSky before April 14.*

2. **Late-payer risk:** Acme Corp historically pays an average of 18 days late. Its
   USD 8,400 invoice (due Apr 10) shifts to April 28, after payroll.
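
Both flags can be expressed as simple date checks. This sketch assumes a late payer is flagged when its invoice is due before payroll but expected after it. This rule and all names are hypothetical.

```python
from datetime import date

PAYROLL_DATE = date(2026, 4, 15)
PAYROLL_USD = 22_000
BAND = 0.28

# (customer, USD amount, due date, adjusted receipt date)
RECEIVABLES = [
    ("Acme Corp", 8_400, date(2026, 4, 10), date(2026, 4, 28)),
    ("BlueSky LLC", 14_200, date(2026, 4, 22), date(2026, 4, 29)),
    ("Crestwood Inc", 6_000, date(2026, 5, 5), date(2026, 5, 17)),
]

# Payroll crunch: low-band inflows received before payday vs. payroll.
received_before_payroll = sum(
    amount for _, amount, _, receipt in RECEIVABLES if receipt < PAYROLL_DATE
)
low_band_inflows = received_before_payroll * (1 - BAND)
shortfall = max(0, round(PAYROLL_USD - low_band_inflows))

# Late payer (assumed rule): due before payday, expected on or after it.
late_payers = [
    customer
    for customer, _, due, receipt in RECEIVABLES
    if due < PAYROLL_DATE <= receipt
]

print(shortfall)    # 22000
print(late_payers)  # ['Acme Corp']
```

BlueSky is not flagged as a late payer under this rule because its invoice is not due until after payroll.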

---

## Step 6 output — chat summary

```
Cash Flow Snapshot — Apr 23 → Jul 21, 2026
Sources: QuickBooks, PayPal

              Expected    Low        High
30-day net:   +USD 600      −USD 5,928    +USD 7,128
60-day net:   +USD 2,320    +USD 1,670    +USD 2,970
90-day net:   USD 0         —          —

⚠ 2 risks flagged:
  • Payroll crunch: USD 22K payroll hits Apr 15; AR receipts don't clear until
    Apr 28–29. Low-band shortfall risk: up to USD 22,000.
  • Late-payer: Acme Corp (mean 18-day lag) shifts USD 8,400 past payroll date.

Confidence band: ±28% (based on historical payment variance across 3 customers).

This forecast is based on QuickBooks AR/AP and PayPal settlement history.
It is not a substitute for accounting advice — verify with your bookkeeper
before making financing decisions.
```

**XLSX:** `cash-flow-snapshot-2026-04-23.xlsx` — Summary / Detail / Risks sheets.
