# Gotchas — cash-flow-snapshot

Known edge cases and connector failure modes.

---

## 1. QuickBooks AR aging includes invoices already collected

**Bad:** Including fully paid invoices from the AR aging report, which inflates
inflow projections. QuickBooks sometimes lists invoices with a USD 0 balance in
aging exports.

**Good:** Filter AR rows to `balance_due > 0` before computing inflows. If the
connector doesn't expose `balance_due`, subtract known PayPal/Stripe settlements
from the invoice total and include only the remainder.
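
A minimal sketch of the filter and its fallback. Only `balance_due` comes from
the rule above; `invoice_id`, `total`, the `settlements` mapping, the function
name, and the sample rows are hypothetical, not a connector's real schema.

```python
from decimal import Decimal


def open_receivables(rows, settlements):
    """Return {invoice_id: amount still expected} for unpaid invoices.

    Assumed (hypothetical) shapes: each row has "invoice_id" and "total", and
    `settlements` maps invoice_id to the PayPal/Stripe amount already received.
    """
    expected = {}
    for row in rows:
        balance = row.get("balance_due")
        if balance is None:
            # Fallback: derive the balance from known settlements.
            received = settlements.get(row["invoice_id"], Decimal("0"))
            balance = row["total"] - received
        if balance > 0:  # Drop fully paid (or overpaid) invoices.
            expected[row["invoice_id"]] = balance
    return expected


# Illustrative rows only.
rows = [
    {"invoice_id": "A", "total": Decimal("500"), "balance_due": Decimal("0")},
    {"invoice_id": "B", "total": Decimal("800"), "balance_due": Decimal("300")},
    {"invoice_id": "C", "total": Decimal("400")},  # No balance_due exposed.
]
inflows = open_receivables(rows, {"C": Decimal("150")})
```

The `is None` check matters: a truthiness test would treat a reported balance
of 0 as missing and send a paid invoice down the fallback path.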

---

## 2. PayPal settlement lag varies by transaction type

**Bad:** Assuming all PayPal receipts settle in 1–2 business days. PayPal holds
funds differently for disputes, new sellers, and high-value transactions, so a
flat settlement assumption produces overconfident inflow timing.

**Good:** Compute settlement lag from actual `transaction_date` → `completed_date`
pairs in the PayPal transaction history. Use the computed mean and stddev per
customer or transaction type.
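
One way to compute those statistics, assuming both dates are already parsed
into `date` objects and lag is counted in calendar days. The `transaction_type`
key, the function name, and the sample history are hypothetical.

```python
from collections import defaultdict
from datetime import date
from statistics import mean, stdev


def settlement_lag_stats(transactions, group_by="transaction_type"):
    """Return {group: (mean_days, stddev_days)} from settled transactions.

    `group_by` names a hypothetical field; pass a customer key to group by
    customer instead. Assumption: lag is measured in calendar days.
    """
    lags = defaultdict(list)
    for txn in transactions:
        if txn.get("completed_date") is None:
            continue  # Not settled yet, so there is no lag to measure.
        delta = txn["completed_date"] - txn["transaction_date"]
        lags[txn[group_by]].append(delta.days)
    # Sample stddev needs at least two points; report None otherwise.
    return {
        group: (mean(days), stdev(days) if len(days) > 1 else None)
        for group, days in lags.items()
    }


# Illustrative history only.
start = date(2024, 3, 1)
history = [
    {"transaction_type": kind, "transaction_date": start, "completed_date": done}
    for kind, done in [
        ("sale", date(2024, 3, 2)),
        ("sale", date(2024, 3, 3)),
        ("sale", date(2024, 3, 4)),
        ("dispute", date(2024, 3, 22)),
        ("dispute", None),
    ]
]
stats = settlement_lag_stats(history)
```

Skipping unsettled transactions biases the mean low when long holds are still
open, so a group with many pending rows deserves a caveat to the user.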

---

## 3. CSV column names are inconsistent across accounting exports

**Bad:** Requiring exact column names like "Date", "Amount", "Type". QuickBooks
CSV exports use "Transaction Date", "Amount", "Transaction Type". Wave uses
"Date", "Amount", "Account Type". Rigid parsing fails silently.

**Good:** Fuzzy-match column headers against known aliases for each field
(date: transaction date, txn date; amount: debit/credit; type: category,
account type). Show the header row to the user and confirm the mapping before
computing. One question beats a silently wrong forecast.
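
A sketch that proposes a mapping for the user to confirm: exact aliases first,
then `difflib` similarity for whatever is left. The choice of `difflib`, the 0.8
cutoff, and the names `ALIASES` and `propose_mapping` are assumptions.

```python
from difflib import get_close_matches

# Hypothetical alias table built from the header names mentioned above.
ALIASES = {
    "date": ["date", "transaction date", "txn date"],
    "amount": ["amount", "debit", "credit"],
    "type": ["type", "transaction type", "category", "account type"],
}


def propose_mapping(headers, cutoff=0.8):  # cutoff is an assumed threshold.
    """Return {field: [matching headers]}; an empty list means ask the user."""
    unclaimed = {header.strip().lower(): header for header in headers}
    # Pass 1: exact, case-insensitive alias matches. A field may claim several
    # headers, e.g. separate debit and credit columns.
    mapping = {
        field: [unclaimed.pop(alias) for alias in aliases if alias in unclaimed]
        for field, aliases in ALIASES.items()
    }
    # Pass 2: fuzzy-match still-empty fields against unclaimed headers only.
    for field, aliases in ALIASES.items():
        if mapping[field]:
            continue
        for alias in aliases:
            close = get_close_matches(alias, list(unclaimed), n=1, cutoff=cutoff)
            if close:
                mapping[field].append(unclaimed.pop(close[0]))
                break
    return mapping


# Illustrative header row with a typo and no type column.
proposal = propose_mapping(["Transacton Date", "Debit", "Credit"])
```

Removing each header once it is claimed keeps near-identical names such as
"Transaction Date" and "Transaction Type" from being assigned to two fields.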

---

## 4. Fixed costs hidden in one-off AP entries

**Bad:** Pulling only the line items labeled "recurring" in QuickBooks. Many
SMBs don't tag fixed costs consistently; rent, for example, may appear as a
one-off vendor bill each month.

**Good:** Look for AP entries that appear in 3+ consecutive months with the same
vendor and a similar amount (±10%). Treat these as recurring fixed costs in the
forecast. Surface the list to the user: "I'm treating these as fixed monthly
costs. Does that look right?"
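
A minimal sketch of the detection rule. It assumes the ±10% tolerance is
measured against the median of each three-month window and that a vendor's bills
are summed per month. The field names, function name, and sample bills are
hypothetical.

```python
from collections import defaultdict
from datetime import date
from decimal import Decimal
from statistics import median


def recurring_costs(entries, min_months=3, tolerance=Decimal("0.10")):
    """Return {vendor: typical monthly amount} for likely fixed costs.

    Hypothetical fields per entry: "vendor", "date", "amount".
    """
    monthly = defaultdict(lambda: defaultdict(Decimal))
    for entry in entries:
        # A linear month index makes December and January adjacent.
        index = entry["date"].year * 12 + entry["date"].month
        monthly[entry["vendor"]][index] += entry["amount"]

    fixed = {}
    for vendor, totals in monthly.items():
        for start in sorted(totals):
            window = range(start, start + min_months)
            if not all(month in totals for month in window):
                continue  # A gap breaks the consecutive run.
            amounts = [totals[month] for month in window]
            typical = median(amounts)  # Assumed baseline for the tolerance.
            if all(abs(a - typical) <= tolerance * typical for a in amounts):
                fixed[vendor] = typical  # The latest qualifying window wins.
    return fixed


# Illustrative bills only.
months = [date(2023, 11, 1), date(2023, 12, 1), date(2024, 1, 1)]
bills = [
    {"vendor": vendor, "date": day, "amount": Decimal(amount)}
    for vendor, amounts in [
        ("Landlord", ["2000", "2000", "2100"]),
        ("Supplier", ["500", "900", "300"]),
    ]
    for day, amount in zip(months, amounts)
]
candidates = recurring_costs(bills)
```

Summing per month can hide a fixed bill when the same vendor also sends a large
one-off invoice, which is one more reason to have the user confirm the list.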

---

## 5. Confidence band formula breaks when mean payment lag is zero

**Bad:** Dividing stddev by a mean lag of 0 (e.g. customers who pay immediately
through Square POS), which produces a divide-by-zero error or an infinite band.

**Good:** If mean lag ≤ 1 day, skip the division and set `band_pct` to 5%
(near-immediate settlement, low variance).
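
A sketch of the guard, where the band is otherwise
`weighted_avg_stddev_days / avg_payment_lag_days`, capped at ±50%, and is
stored as a fraction (0.05 means 5%). The function, constant, and parameter
names are hypothetical.

```python
NEAR_IMMEDIATE_BAND = 0.05  # 5%, stored as a fraction.
MAX_BAND = 0.5  # Cap at ±50%.


def compute_band_pct(mean_lag_days, stddev_lag_days):
    """Return the confidence band as a fraction of the projected inflow."""
    if mean_lag_days <= 1:
        # Near-immediate settlement: return before dividing by a tiny or zero mean.
        return NEAR_IMMEDIATE_BAND
    # band_pct = weighted_avg_stddev_days / avg_payment_lag_days, capped at 50%.
    return min(stddev_lag_days / mean_lag_days, MAX_BAND)


pos_band = compute_band_pct(0, 0)  # 0.05
invoice_band = compute_band_pct(10, 2)  # 0.2
```

Guarding at 1 day rather than exactly 0 also catches small means: a mean of 0.1
days with a stddev of 0.3 days would otherwise give a 300% ratio, far past the
±50% cap.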
