# More sources

These sources feed additional data legs into the same forecast model. The logic is unchanged; they only widen what it can see.

Pull everything in one parallel batch. A forecast that touches five systems serially is a forecast the owner stops waiting for.
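
A minimal sketch of that batch, assuming each source is wrapped in a zero-argument callable. `pull_all` and the stub fetchers are hypothetical names, not connector calls, and the figures are made up.

```python
from concurrent.futures import ThreadPoolExecutor


def pull_all(fetchers):
    """Hypothetical helper: run every fetcher at once, return (results, unavailable)."""
    results, unavailable = {}, {}
    with ThreadPoolExecutor(max_workers=max(1, len(fetchers))) as pool:
        # Submit everything first so the calls overlap instead of queueing.
        futures = {name: pool.submit(fn) for name, fn in fetchers.items()}
        for name, future in futures.items():
            try:
                data = future.result()
            except Exception as exc:
                # One failed source is recorded by name; the rest still count.
                unavailable[name] = str(exc)
                continue
            if data:
                results[name] = data
            else:
                unavailable[name] = "returned nothing"
    return results, unavailable


def expired_stripe():
    """Hypothetical stub standing in for a connector with lapsed auth."""
    raise RuntimeError("auth expired")


results, unavailable = pull_all({
    "QuickBooks": lambda: [{"ar": 1200}],  # illustrative figure
    "Shopify": lambda: [],
    "Stripe": expired_stripe,
})
print(unavailable)  # {'Shopify': 'returned nothing', 'Stripe': 'auth expired'}
```

The wait is roughly the slowest single source rather than the sum of all of them.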

---

## Ledger sources — whichever is connected

Ledgers are peers (`../../../shared/connector-neutrality.md`). Whichever is connected supplies the ledger legs.

| Source | What it supplies |
|---|---|
| MYOB | **AR and AP legs only:** read-only, no bank or cash balances, and reporting reaches back three financial years |
| NetSuite | AR, AP, fixed costs, and the cash balance, via reports and SuiteQL |
| QuickBooks | AR aging, recurring costs, and the balance sheet. AP takes two calls: the balance sheet's A/P line for the total, and `qbo_accounting_get_ap_aging_detail` with `due_before` set to the forecast horizon for the timing of outflows (rows bucketed by due date, credits kept apart). The AP aging summary is never the source: it nets vendor credits and goes negative. An unconstrained detail call overflows (Trap 1) |
| Xero | Aged receivables, bills, bank account balances, and the organisation record (currency, financial year) |
| Zoho Books | Cash from `list_bank_accounts` (`current_balance`, summed across active accounts); AR from `list_invoices` `status=unpaid` with `due_date` per invoice (`response_option=1` for the summed balance); AP from open `list_purchase_orders` plus `list_expenses` `status=unbilled`; the organisation record via `get_organization`. **No bill object and no cash-flow report:** recurring fixed costs come from the owner or from recurring expenses, and the forecast is built from invoice due dates and purchase-order expected dates, not from a ledger projection. Say so in the sources line |
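
The QuickBooks AP timing step, sketched on rows already limited by `due_before`. The `due` and `amount` fields, the convention that credits are negative, and `ap_timing` itself are assumptions, not the connector's response shape. The amounts are made up.

```python
from collections import defaultdict
from datetime import date
from decimal import Decimal


def ap_timing(rows):
    """Hypothetical helper: bucket bills by due date, keep vendor credits apart."""
    outflows = defaultdict(Decimal)
    credits = Decimal(0)
    for row in rows:
        if row["amount"] < 0:  # assumption: a credit arrives as a negative amount
            credits -= row["amount"]
        else:
            outflows[row["due"]] += row["amount"]
    return dict(sorted(outflows.items())), credits


# Illustrative rows with assumed field names.
rows = [
    {"due": date(2025, 8, 5), "amount": Decimal("800")},
    {"due": date(2025, 8, 5), "amount": Decimal("450")},
    {"due": date(2025, 8, 19), "amount": Decimal("1200")},
    {"due": date(2025, 8, 10), "amount": Decimal("-3000")},
]
outflows, credits = ap_timing(rows)
print(sum(r["amount"] for r in rows))   # -550, the netted view
print(sum(outflows.values()), credits)  # 2450 3000
```

Netted, the payables look negative. Kept apart, 2,450 in bills still falls due on two specific dates.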

**Two ledgers connected: read both, total from one.** Ask which is the source of record, say which in the output, and take every total (opening balance, AR, AP) from that one. Read the other only for detail it uniquely holds. Never sum the same figure across two ledgers.
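
One way to enforce that rule, assuming each ledger has been flattened to a dict. `combine_ledgers`, the key names, and the figures are hypothetical.

```python
TOTALS = ("opening_balance", "ar", "ap")  # assumed key names


def combine_ledgers(ledgers, record):
    """Hypothetical helper: totals from the source of record, unique detail from the rest."""
    primary = ledgers[record]
    # A total the source of record lacks stays None; it is never borrowed or summed.
    totals = {key: primary.get(key) for key in TOTALS}
    extra = {}
    for name, ledger in ledgers.items():
        if name == record:
            continue
        for key, value in ledger.items():
            if key not in TOTALS and key not in primary:
                extra[key] = (value, name)  # keep the origin for the sources line
    return {"source_of_record": record, "totals": totals, "extra_detail": extra}


combined = combine_ledgers(
    {
        "Xero": {"opening_balance": 18000, "ar": 9500, "ap": 4200},
        "MYOB": {"ar": 9100, "ap": 4200, "payment_terms_days": 30},
    },
    record="Xero",
)
print(combined["totals"])        # {'opening_balance': 18000, 'ar': 9500, 'ap': 4200}
print(combined["extra_detail"])  # {'payment_terms_days': (30, 'MYOB')}
```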

**MYOB is the one ledger that cannot give you the opening balance.** Pull AR aging, payables, sales totals, and standard payment terms from it, then ask the owner for the bank balance or take it from a processor. Heading the forecast "no opening balance — net change only" is the honest outcome when nobody can supply one.
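
A sketch of that fallback. `summarise` is a hypothetical name, trying the owner's figure before the processor's is an assumed order, and the amounts are illustrative.

```python
def summarise(inflows, outflows, owner_balance=None, processor_balance=None):
    """Hypothetical helper: closing cash if an opening balance exists, else net change only."""
    net = sum(inflows) - sum(outflows)
    # Assumption: the owner's figure wins when both are available.
    for source, opening in (("owner", owner_balance), ("processor", processor_balance)):
        if opening is not None:  # a real zero balance still counts as supplied
            return {
                "heading": f"opening balance from {source}",
                "net_change": net,
                "closing": opening + net,
            }
    # Nobody supplied a balance, so no closing figure is reported at all.
    return {
        "heading": "no opening balance \u2014 net change only",
        "net_change": net,
        "closing": None,
    }


print(summarise([5000, 2500], [6000], owner_balance=10000)["closing"])  # 11500
print(summarise([5000, 2500], [6000])["closing"])                       # None
```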

From whichever ledger is the source, pull what it can supply of four legs: AR aging with due dates, AP with due dates, recurring fixed costs, and the cash balance.
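
Zoho Books needs the most assembly to produce those legs, so here is a rough mapping. `current_balance` and `due_date` come from the table and `balance` comes with each invoice; `accounts` is the `list_bank_accounts` result with `filter_by=Status.Active`. Purchase orders are passed in as (expected date, amount) pairs and unbilled expenses as plain amounts. `zoho_legs` is the example's own helper name.

```python
from datetime import date


def zoho_legs(accounts, unpaid_invoices, open_pos, unbilled_expenses, fixed_costs):
    """Hypothetical helper: map Zoho Books records onto the four ledger legs."""
    cash = sum(a["current_balance"] for a in accounts)
    ar = sorted((i["due_date"], i["balance"]) for i in unpaid_invoices)
    # No bill object, so AP timing comes from purchase-order expected dates.
    ap = {"purchase_orders": sorted(open_pos), "unbilled_expenses": sum(unbilled_expenses)}
    return {"cash": cash, "ar": ar, "ap": ap, "fixed_costs": fixed_costs}


# Illustrative records only.
legs = zoho_legs(
    accounts=[
        {"current_balance": 7000},
        {"current_balance": 3000},
    ],
    unpaid_invoices=[{"due_date": date(2025, 8, 8), "balance": 2200}],
    open_pos=[(date(2025, 8, 12), 1500)],
    unbilled_expenses=[300],
    fixed_costs=4000,  # from the owner or from recurring expenses
)
print(legs["cash"])  # 10000
```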

---

## Shopify — inflow timing

For a commerce business Shopify is often the largest single inflow, and the cash does not arrive when the order does.

Pull orders, payouts, and the payout schedule. What matters is the gap between order date and payout date: a business with USD 40,000 in orders this week and a two-day payout delay has a very different 30-day picture from one on a weekly settlement cycle.

Model the payout dates, not the order dates. Order dates book every inflow early by exactly the settlement lag, so the forecast is optimistic every time.
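
A small illustration with USD 40,000 in orders and a two-day delay. The split into four equal orders, the dates, the `ordered` and `paid_out` fields, and `cash_in_by` are all assumptions, not Shopify's data shape.

```python
from datetime import date


def cash_in_by(rows, date_field, cutoff):
    """Hypothetical helper: total the rows whose chosen date is on or before the cutoff."""
    return sum(r["amount"] for r in rows if r[date_field] <= cutoff)


# Illustrative week: each order pays out two days after it is placed.
orders = [
    {"ordered": date(2025, 7, 21), "paid_out": date(2025, 7, 23), "amount": 10000},
    {"ordered": date(2025, 7, 23), "paid_out": date(2025, 7, 25), "amount": 10000},
    {"ordered": date(2025, 7, 25), "paid_out": date(2025, 7, 27), "amount": 10000},
    {"ordered": date(2025, 7, 27), "paid_out": date(2025, 7, 29), "amount": 10000},
]
cutoff = date(2025, 7, 27)
print(cash_in_by(orders, "ordered", cutoff))   # 40000, counts cash not yet received
print(cash_in_by(orders, "paid_out", cutoff))  # 30000, what has actually landed
```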

**Payouts may not be readable.** The Shopify connector's scopes exclude Shopify Payments, so payout reads fail while order reads succeed. When that happens, ask the owner for their payout schedule (daily or weekly, plus the lag in days), model from that, and say in the sources line that the timing came from the owner. Never infer a settlement lag from order dates or from another store's norm.
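
A minimal sketch of modelling from the owner's answer. `payout_date` and the `cadence`, `lag_days`, and `weekday` keys are hypothetical, and it assumes the lag is in calendar days with no weekend or holiday shift.

```python
from datetime import date, timedelta


def payout_date(order_date, schedule):
    """Hypothetical helper: project a payout date from an owner-supplied schedule."""
    if schedule is None:
        # No default lag on purpose: a missing schedule means asking the owner.
        raise ValueError("no payout schedule, ask the owner")
    # Assumption: lag_days counts calendar days.
    ready = order_date + timedelta(days=schedule["lag_days"])
    if schedule["cadence"] == "daily":
        return ready
    if schedule["cadence"] == "weekly":
        # Roll forward to the payout weekday (Monday is 0), or stay if already on it.
        return ready + timedelta(days=(schedule["weekday"] - ready.weekday()) % 7)
    raise ValueError(f"unknown cadence: {schedule['cadence']}")


ordered = date(2025, 7, 23)  # a Wednesday
print(payout_date(ordered, {"cadence": "daily", "lag_days": 2}))                 # 2025-07-25
print(payout_date(ordered, {"cadence": "weekly", "lag_days": 2, "weekday": 0}))  # 2025-07-28
```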

---

## Ramp — the spend that hasn't landed

The most common reason a cash forecast is quietly wrong: card spend that has been made but not yet coded into the books.

Pull outstanding card transactions and unsubmitted expenses. Add them as a known outflow even when they have no ledger entry yet.
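
A sketch of isolating the spend the books have not seen. It assumes posted ledger entries can be matched back to a Ramp item by a shared `id`; that field, `uncoded_spend`, and the amounts are hypothetical.

```python
def uncoded_spend(ramp_items, posted_ids):
    """Hypothetical helper: Ramp items with no matching ledger entry yet."""
    posted = set(posted_ids)
    # Items already posted are skipped because the ledger legs account for them.
    return [item for item in ramp_items if item["id"] not in posted]


# Illustrative items; the shared id is an assumption.
ramp_items = [
    {"id": "t1", "kind": "card", "amount": 2500},
    {"id": "t2", "kind": "unsubmitted expense", "amount": 1680},
    {"id": "t3", "kind": "card", "amount": 900},
]
extra_outflow = sum(i["amount"] for i in uncoded_spend(ramp_items, posted_ids=["t3"]))
print(extra_outflow)  # 4180
```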

**Ramp also answers the opening-balance question.** It exposes business and treasury account balances with history. For an owner banking on Ramp, that turns "what's in the account right now" from a question into a sourced figure, which is the difference between a payroll answer and a payroll guess.
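
One way to read an opening balance out of that history, assuming each account reduces to `(date, balance)` pairs. The shape, `balances_as_of`, and the figures are hypothetical, not Ramp's API.

```python
from datetime import date


def balances_as_of(history, as_of):
    """Hypothetical helper: latest known balance per account on or before as_of."""
    latest = {}
    for account, entries in history.items():
        known = [entry for entry in entries if entry[0] <= as_of]
        # No entry on or before the date means unknown, not zero.
        latest[account] = max(known, key=lambda entry: entry[0])[1] if known else None
    return latest


# Illustrative history in an assumed (date, balance) shape.
history = {
    "business": [(date(2025, 7, 25), 21000), (date(2025, 7, 27), 18500)],
    "treasury": [(date(2025, 7, 26), 40000)],
}
print(balances_as_of(history, date(2025, 7, 27)))  # {'business': 18500, 'treasury': 40000}
```

Returning one figure per account keeps the origin visible and leaves open which accounts count toward payroll.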

Reimbursements pulled from Ramp may also live in the owner's expense tool (Expensify). Count them once.
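
A rough way to count them once, assuming the two tools share no ID and a claim is matched on `(person, date, amount)`. That key, `merge_claims`, and the sample claims are assumptions.

```python
from collections import Counter


def merge_claims(ramp, expense_tool):
    """Hypothetical helper: merge two claim lists without counting overlaps twice."""
    # Counter union keeps the larger count per key, so a claim seen in both tools
    # appears once while a true repeat inside one tool is preserved.
    return list((Counter(ramp) | Counter(expense_tool)).elements())


# Illustrative claims keyed by the assumed (person, date, amount) tuple.
ramp = [("ana", "2025-07-20", 120), ("ben", "2025-07-22", 45), ("ben", "2025-07-22", 45)]
expensify = [("ana", "2025-07-20", 120), ("cy", "2025-07-24", 80)]

print(sum(c[2] for c in ramp + expensify))               # 410, ana counted twice
print(sum(c[2] for c in merge_claims(ramp, expensify)))  # 290
```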

Say what was added and where it came from:

```
Outflows include USD 4,180 in card spend from Ramp that hasn't hit QuickBooks
yet. Without it this forecast would be about USD 4k optimistic.
```

That sentence is often the single most useful line in the output.
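
Building it from the same figure that went into the outflows keeps the two from drifting apart. A minimal sketch; `card_spend_note` and rounding to the nearest thousand are assumptions.

```python
def card_spend_note(amount, card_source, ledger, currency="USD"):
    """Hypothetical helper: disclose uncoded card spend and where it came from."""
    if amount <= 0:
        return ""  # nothing was added, so there is nothing to disclose
    # Assumption: round to thousands only once the amount reaches 1,000.
    rough = f"{round(amount / 1000)}k" if amount >= 1000 else f"{amount:,}"
    return (
        f"Outflows include {currency} {amount:,} in card spend from {card_source} "
        f"that hasn't hit {ledger} yet. Without it this forecast would be about "
        f"{currency} {rough} optimistic."
    )


print(card_spend_note(4180, "Ramp", "QuickBooks"))
```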

---

## What doesn't change

- Confidence bands still come from each customer's historical payment variance
- Risk flags still name the specific customer, amount, and days overdue
- The CSV path is still fully supported and still produces the same forecast
- Never invent a number. A source that returned nothing is reported by name as unavailable
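
The band and flag rules, as a rough sketch. The band formula comes from Step 4 of the skill's `SKILL.md`; `payment_band`, `risk_flag`, and the customer data are hypothetical.

```python
from datetime import date


def payment_band(net_cash, weighted_avg_stddev_days, avg_payment_lag_days):
    """Hypothetical helper: (low, high, too_thin) for one forecast window."""
    if avg_payment_lag_days <= 1:
        band_pct = 0.05  # near-immediate settlement: use 5%, skip the division
    else:
        # One decimal place as a percentage, e.g. 3.6 / 12.7 = 28.3%.
        band_pct = round(weighted_avg_stddev_days / avg_payment_lag_days, 3)
    # Cap at ±50%: higher variance means the data is too thin to model, so flag it.
    too_thin = band_pct > 0.5
    band_pct = min(band_pct, 0.5)
    return round(net_cash * (1 - band_pct)), round(net_cash * (1 + band_pct)), too_thin


def risk_flag(customer, amount, due, today):
    """Hypothetical helper: name the customer, amount, and days overdue."""
    overdue = (today - due).days
    return f"{customer}: USD {amount:,}, {overdue} days overdue" if overdue > 0 else None


band = payment_band(10000, 3, 15)
print(band)  # (8000, 12000, False)
print(risk_flag("Example Co", 3200, date(2025, 7, 10), date(2025, 7, 27)))
```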

---

## Reporting sources

Always say what the forecast was built from. Owners take these forecasts to lenders, and "based on QuickBooks and Shopify payouts through Jul 27" is what makes the number defensible.

List anything unavailable too:

```
Built from: QuickBooks (AR, AP, fixed costs), Shopify (payout timing), Ramp
(uncoded card spend).
Not available this run: Stripe — auth expired. Any Stripe revenue is missing
from these inflows.
```

The second half matters more than the first. An owner who knows what's missing can judge the number. One who doesn't will trust it completely.
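
A minimal sketch that emits both halves together, so the unavailable list cannot be dropped by accident. `sources_report` and its two input shapes are hypothetical.

```python
def sources_report(used, unavailable):
    """Hypothetical helper.

    used: source name -> list of legs it supplied (assumed shape)
    unavailable: source name -> (reason, what the forecast is missing) (assumed shape)
    """
    built = ", ".join(f"{name} ({', '.join(legs)})" for name, legs in used.items())
    lines = [f"Built from: {built}."]
    # Every missing source gets its own line with a reason and an impact.
    for name, (reason, impact) in unavailable.items():
        lines.append(f"Not available this run: {name} ({reason}). {impact}")
    return "\n".join(lines)


report = sources_report(
    used={"QuickBooks": ["AR", "AP", "fixed costs"], "Shopify": ["payout timing"]},
    unavailable={
        "Stripe": ("auth expired", "Any Stripe revenue is missing from these inflows."),
    },
)
print(report)
```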
