---
name: close-month
description: Closes the books and turns them into a decision as a three-link chain — month-end-prep reconciles the ledger against every connected payment processor and writes the P&L narrative, cash-flow-snapshot then refreshes the 30/60/90-day forecast off the newly closed numbers rather than raw ones, and report-builder publishes and distributes the close packet. Requires a ledger (MYOB, NetSuite, QuickBooks, Xero, or Zoho Books) and uses Gusto, PayPal, Ramp, Shopify, Square, and Stripe when connected, falling back to statement or CSV uploads. Trigger on "close the month," "month-end," "close the books," "reconcile," "send the close packet to my accountant," or when the owner asks why revenue or margin moved last month. An owner who wants only the reconciliation and its flags, with no forecast refresh and no packet distribution, routes to month-end-prep directly.
---

Run the month-end chain: close, then forecast off the closed books, then publish. The ordering is the product, because each step works from the output of the one before it.

Parse arguments:
- `--month` (default: previous calendar month): `YYYY-MM`
- `--save-to` (default: `files`): `files` (Drive / OneDrive), `desktop`, or `both`
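
The easy default to get wrong is January, where the previous month falls in the prior year. A minimal sketch of both arguments, assuming Python's `argparse`; the flags, values, and defaults come from the list above, while the helper names and the strict `YYYY-MM` check are illustrative assumptions.

```python
import argparse
import re
from datetime import date


def previous_month(today: date) -> str:
    """Hypothetical helper: the calendar month before `today`, as YYYY-MM."""
    if today.month == 1:
        # January rolls back to December of the prior year.
        return f"{today.year - 1}-12"
    return f"{today.year}-{today.month - 1:02d}"


def month_arg(value: str) -> str:
    """Hypothetical validator: reject anything that is not YYYY-MM."""
    if not re.fullmatch(r"\d{4}-(0[1-9]|1[0-2])", value):
        raise argparse.ArgumentTypeError(f"expected YYYY-MM, got {value!r}")
    return value


def parse_args(argv: list[str], today: date) -> argparse.Namespace:
    parser = argparse.ArgumentParser(prog="close-month")
    parser.add_argument("--month", type=month_arg, default=previous_month(today))
    parser.add_argument("--save-to", choices=["files", "desktop", "both"], default="files")
    return parser.parse_args(argv)


args = parse_args([], today=date(2025, 1, 15))
print(args.month, args.save_to)  # 2024-12 files
```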

**A ledger is required:** MYOB, NetSuite, QuickBooks, Xero, or Zoho Books, whichever is connected; they are peers (`../../shared/connector-neutrality.md`). If none is reachable, stop and say so. Reconciliation without a ledger is not a close. Offer the CSV path from `month-end-prep` rather than producing a partial packet. If more than one ledger is connected, ask which one holds the books being closed and name it in the packet.
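
The ledger check has three outcomes: stop, ask, or proceed. A minimal sketch, assuming the reachable connectors arrive as a list of display names; `choose_ledger` and its action labels are hypothetical.

```python
LEDGERS = {"MYOB", "NetSuite", "QuickBooks", "Xero", "Zoho Books"}


def choose_ledger(reachable: list[str]) -> tuple[str, list[str]]:
    """Hypothetical helper: return (action, candidate ledgers)."""
    # Alphabetical order only; the ledgers are peers, so none is preferred.
    found = sorted(LEDGERS.intersection(reachable))
    if not found:
        # Payment processors alone are not enough to close the books.
        return "stop_and_offer_csv", []
    if len(found) > 1:
        # Never guess which ledger holds the books being closed.
        return "ask_owner", found
    return "proceed", found


print(choose_ledger(["Stripe", "Xero"]))  # ('proceed', ['Xero'])
```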

## Step 1 — Close and reconcile (month-end-prep)

Run `month-end-prep` for the target month, start to finish.

- **In:** the target month.
- **Out:** the reconciliation table, the flagged items (uncategorized transactions, suspected duplicates, missing receipts), the P&L narrative, and the close packet (XLSX plus a one-page PDF).
- **Gate:** `month-end-prep`'s own Step 6 sign-off still applies. The owner triages or explicitly skips every flagged item before anything downstream runs.

**This step owns the numbers.** Nothing later in the chain recategorizes a transaction or restates revenue.
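
One way to picture that ownership is to hand the closed figures downstream as an immutable record, so later steps can cite a number but not overwrite it. A minimal sketch; the `ClosedBooks` type and its fields are assumptions, and the values are borrowed from the Okonkwo Mechanical example in Step 3.

```python
from dataclasses import FrozenInstanceError, dataclass
from decimal import Decimal


@dataclass(frozen=True)
class ClosedBooks:
    """Hypothetical shape of the Step 1 output; frozen so fields cannot be reassigned."""
    month: str
    revenue: Decimal
    margin_pct: Decimal


def cite_revenue(books: ClosedBooks) -> str:
    """Hypothetical downstream step: reads the figure, never changes it."""
    return f"{books.month} closed at USD {books.revenue:,}"


books = ClosedBooks("April", Decimal("84200"), Decimal("38"))
print(cite_revenue(books))  # April closed at USD 84,200

try:
    books.revenue = Decimal("90000")  # a later step trying to restate revenue
except FrozenInstanceError:
    print("rejected: Step 1 owns the numbers")
```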

### The hard gate before Step 2

Do not start the forecast until the owner has signed off on the close. Say plainly what is waiting:

> "Books are closed for April — USD 3,200 in variances resolved, two receipts still missing. Ready to refresh your cash forecast off these closed numbers?"

If flagged items are still open, name them and ask whether to forecast anyway. A forecast built on eleven uncategorized transactions is a forecast built on a guess, and the owner deserves to know which kind they are getting.
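
The gate is two checks in a fixed order: sign-off first, open items second. A minimal sketch, assuming the owner's answer to "forecast anyway?" is tracked as yes, no, or not yet asked; `forecast_gate` and its return labels are hypothetical.

```python
from typing import Optional


def forecast_gate(
    signed_off: bool,
    open_items: list[str],
    forecast_anyway: Optional[bool] = None,  # assumption: None means not yet asked
) -> str:
    """Hypothetical helper: decide whether Step 2 may start."""
    if not signed_off:
        return "wait_for_sign_off"
    if not open_items:
        return "run_forecast"
    if forecast_anyway is None:
        # Name every open item so the owner knows what the forecast rests on.
        return "ask_owner: " + "; ".join(open_items)
    return "run_forecast" if forecast_anyway else "hold"


print(forecast_gate(True, ["missing receipt"]))  # ask_owner: missing receipt
```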

## Step 2 — Forecast off the closed books (cash-flow-snapshot)

Run `cash-flow-snapshot` using the reconciled month as its historical base.

- **In:** the closed-month figures from Step 1: actual accounts receivable (AR) collection timing, actual fixed costs as coded, and actual settlement lag.
- **Out:** the 30/60/90-day forecast with confidence bands and named risks.
- **Gate:** none. The forecast is read-only.

**Say why this ordering matters, in the output.** A forecast run on raw books inherits every miscoded expense and every unmatched settlement. Running it after the close means the payment-timing history is real and the fixed-cost floor is right. One line is enough:

> "This forecast is built on April's closed books, so the collection timing and cost floor reflect reconciled numbers — not the raw register."

If the close surfaced something that moves the forecast (a duplicate vendor charge removed, a settlement finally matched), name it and state the delta against last month's forecast.
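
Last month's 30-day window covers different dates than this month's, so a like-for-like delta compares only the periods both forecasts cover. A minimal sketch using the net cash midpoint that `cash-flow-snapshot` gives for each window (0–30, 31–60 and 61–90 days), for two forecasts run about 30 days apart; `forecast_delta` is hypothetical and the amounts are placeholders.

```python
from decimal import Decimal


def forecast_delta(
    previous: dict[str, Decimal], current: dict[str, Decimal]
) -> dict[str, Decimal]:
    """Hypothetical helper: change in midpoint for periods present in both forecasts."""
    # This month's window -> last month's window over roughly the same dates.
    shared = {"0-30": "31-60", "31-60": "61-90"}
    return {window: current[window] - previous[prior] for window, prior in shared.items()}


# Placeholder figures: a recurring 1,200 duplicate charge is no longer projected.
previous = {"0-30": Decimal("9000"), "31-60": Decimal("10200"), "61-90": Decimal("8000")}
current = {"0-30": Decimal("11400"), "31-60": Decimal("9200"), "61-90": Decimal("7500")}

for window, change in forecast_delta(previous, current).items():
    print(window, change)
# 0-30 1200
# 31-60 1200
```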

## Step 3 — Publish and distribute (report-builder)

Run `report-builder` to package and deliver the close.

- **In:** the P&L narrative and packet from Step 1, and the forecast from Step 2.
- **Out:** the merged close packet, with the chat summary first and the workbook second. Save the report definition so next month's close publishes the same pack without the owner describing it again.
- **Gate:** saving to the owner's own drive is automatic. **Sending to an accountant or anyone else is not.** Draft the message, show it, and wait for approval.
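
The gate separates saving from sending. A minimal sketch of that split, assuming `--save-to` maps directly to save destinations; `delivery_plan` and its step labels are hypothetical and only describe the plan, with no connector calls.

```python
from typing import Optional

# Assumption: each --save-to value expands to these destinations.
SAVE_TARGETS = {"files": ["files"], "desktop": ["desktop"], "both": ["files", "desktop"]}


def delivery_plan(
    save_to: str, recipient: Optional[str] = None, approved: bool = False
) -> list[str]:
    """Hypothetical helper: list the delivery steps allowed right now."""
    # Saving to the owner's own storage needs no approval.
    steps = [f"save:{target}" for target in SAVE_TARGETS[save_to]]
    if recipient is not None:
        # Anything leaving the business stays a draft until the owner approves.
        steps.append(f"send:{recipient}" if approved else f"draft_and_wait:{recipient}")
    return steps


print(delivery_plan("files", "accountant"))  # ['save:files', 'draft_and_wait:accountant']
```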

Merge, do not staple. The packet reads as one document, in this order: what the month was, what the books say, what the next 90 days look like off those books, and what is still open.

Example for Okonkwo Mechanical:

> "April closed at USD 84,200, up 6% on March. Margin held at 38%. Two receipts outstanding. The 30-day forecast is USD 11,400 net at the midpoint; Rosewood's USD 12,400 is the swing."
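
A quick check on why that amount is the swing, assuming the midpoint counts Rosewood's USD 12,400 in full as an inflow inside the 30-day window (the example does not say how it is weighted). If the payment slips past day 30:

$$
11{,}400 - 12{,}400 = -1{,}000
$$

Under that assumption, one late payment turns a positive 30-day net into a USD 1,000 shortfall.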

## What not to do

- **Do not forecast before the close is signed off.** The ordering is the entire reason this is a chain.
- **Do not auto-fix a flagged item.** Show the gap, recommend the action, wait.
- **Do not delete a suspected duplicate without explicit confirmation.** Show both records side by side.
- **Do not restate a number downstream.** Step 1 owns the books; later steps cite them.
- **Do not send the packet to an accountant without approval.**
- **Do not proceed without a ledger.** Say what is missing, by category, and offer the CSV path.

## Output

End with a one-paragraph recap: revenue and margin, gaps still open, the 30-day forecast midpoint and its top risk, and the file paths. If anything was skipped rather than resolved, list it so the owner can come back to it.

Also render the merged close as one HTML artifact using the house artifact style (`../../shared/artifact-style.md`), in addition to the chat recap and the packet files, never instead of them.

- **Stat tiles:** revenue, margin percent, and the 30-day forecast midpoint, each with its comparison as a context line.
- **Table:** the reconciliation and flagged items, with tabular-nums amounts and a status pill per row (good for reconciled, warn for skipped, critical for unresolved).
- **Forecast panel:** the 30/60/90 forecast gets its own panel.
- **Checklist:** the open items close the page.
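
A minimal sketch of one table row, showing the status-to-pill mapping and aligned digits. `render_row` is a hypothetical helper; the house style file defines the real markup and takes precedence.

```python
from decimal import Decimal
from html import escape

PILL = {"reconciled": "good", "skipped": "warn", "unresolved": "critical"}


def render_row(label: str, amount: Decimal, status: str) -> str:
    """Hypothetical helper: one reconciliation row as HTML."""
    tone = PILL[status]  # an unknown status raises KeyError instead of rendering as good
    return (
        "<tr>"
        f"<td>{escape(label)}</td>"  # ledger text is escaped before it reaches the page
        f'<td class="num" style="font-variant-numeric: tabular-nums">USD {amount:,.2f}</td>'
        f'<td><span class="status status--{tone}">{status}</span></td>'
        "</tr>"
    )


row = render_row("Parts & labor", Decimal("3200"), "skipped")
print(row)
```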

## After the run

Confirm in one line that the month is closed, the forecast is refreshed, and the packet is published. Then offer the single most relevant next step, with at most two others alongside it:

- If the forecast flagged a payroll risk: "can I make payroll" runs `/plan-payroll`.
- "Who owes me money?" runs `invoice-chase` on the AR the close just confirmed.
- "The weekly pack, on schedule" runs `/report-pack` so these numbers recur.

Max three offers. Never repeat an offer the owner declined this session.
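
A minimal sketch of those offer rules, with declined offers tracked per session; `next_offers` is hypothetical.

```python
def next_offers(payroll_risk: bool, declined: set[str], limit: int = 3) -> list[str]:
    """Hypothetical helper: follow-ups that can still be offered."""
    candidates = []
    if payroll_risk:
        # Only offered when the forecast flagged a payroll risk.
        candidates.append("/plan-payroll")
    candidates += ["invoice-chase", "/report-pack"]
    # Drop anything declined this session, then cap the count.
    return [offer for offer in candidates if offer not in declined][:limit]


print(next_offers(True, {"invoice-chase"}))  # ['/plan-payroll', '/report-pack']
```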

## Using a tool that isn't listed

The connectors named in this skill are the tested paths, not a wall. If the owner wants this flow to use a tool that isn't connected or listed, offer `build-connector`. It checks the connector directory first, connects through Zapier otherwise, and never hand-builds against a raw API. Once the connection exists, the tool joins this skill like any other optional connector, under the same approval gates.
