---
name: content-strategy
description: >
  Analyzes sales data from QuickBooks, PayPal, or Square to find top performers
  and slow movers, layers in seasonality, and produces a prioritized 30-day
  content brief: what to push, what offers to run, what to hold. Strategic
  output only; no calendars or assets. Use when the user asks what to post,
  what's selling, or what to promote this month, or wants a content plan.
---

# Content Strategy

## Quick start

When an SMB owner asks "what should I post this month?" or "what's my content plan?", this skill:

1. **Pulls sales data** from QuickBooks, PayPal, or Square (transaction history, product/service revenue by date)
2. **Identifies patterns:** top-selling products, slow movers, seasonal trends
3. **Layers in context:** seasonality (user-provided or industry benchmarks) and past performance
4. **Produces a 30-day brief:** ranked recommendations on what to push, what to hold, and what offers to consider
5. **Gets owner approval** before the brief feeds into `social-content-engine` for asset generation

The output is strategic only: no calendar scheduling and no creative assets.

---

## Workflow

### Step 1: Pre-flight check (QuickBooks only)

If using QuickBooks, verify the business profile is set up:

1. Call `company-info` to check whether `Industry` is populated
2. If `Industry` is missing or "Unknown":
   - Ask: "I need your business category to pull the right seasonality benchmarks. What industry are you in?" (e.g., retail, services, SaaS)
   - Call `quickbooks-profile-info-update` with the user's industry
   - Confirm: "Profile updated. Ready to pull your sales data."
3. Once `Industry` is set, proceed to Step 2

**Note:** PayPal and Square do not require profile setup.
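
A minimal sketch of this decision, taking the `Industry` value that `company-info` returned. The function names and return labels are hypothetical.

```python
def needs_industry(industry) -> bool:
    """Return True when the owner must be asked for an industry."""
    industry = (industry or "").strip()
    return industry == "" or industry.lower() == "unknown"


def preflight(connector: str, industry) -> str:
    """Hypothetical helper: return "ask_industry" or "proceed"."""
    # Only QuickBooks has a profile to check.
    if connector != "quickbooks":
        return "proceed"
    return "ask_industry" if needs_industry(industry) else "proceed"
```

A missing value, an empty string, and "Unknown" all lead to the same question, so none of them is mistaken for a real category.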

### Step 2: Clarify priorities & metrics

Before pulling any data, ask the user:

- **"How do you want me to measure 'top performers'?"**
  - By total revenue?
  - By profit margin?
  - By sales velocity (how fast they're selling)?
  - Combination of the above?

- **"Do you have seasonality patterns in mind?"**
  - If yes: "Tell me about them" (capture user's known seasonality)
  - If no: "I'll use industry benchmarks for your category"
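
One way to turn the owner's answer into a ranking is sketched here. The field names, the definition of velocity as units per day, and the sum-of-ranks rule for a combination are assumptions for illustration.

```python
def score(product: dict, metric: str, days: int) -> float:
    """Hypothetical helper: score one product on the chosen metric."""
    # Assumption: products carry name, revenue, quantity, and optionally cost.
    if metric == "revenue":
        return product["revenue"]
    if metric == "velocity":
        return product["quantity"] / days  # units sold per day
    if metric == "margin":
        if product.get("cost") is None:
            raise ValueError(f"no cost data for {product['name']}")
        if product["revenue"] == 0:
            return 0.0
        return (product["revenue"] - product["cost"]) / product["revenue"]
    raise ValueError(f"unknown metric: {metric}")


def combined_ranking(products: list, metrics: list, days: int) -> list:
    """Rank on each metric, sum the ranks, and return names best first."""
    totals = {p["name"]: 0 for p in products}
    for metric in metrics:
        ordered = sorted(products, key=lambda p: score(p, metric, days), reverse=True)
        for rank, product in enumerate(ordered):
            totals[product["name"]] += rank
    return sorted(totals, key=totals.get)
```

Summing ranks avoids adding dollars to ratios to units per day. Margin needs a cost figure that sales data may not carry, so the sketch raises an error instead of guessing one.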

### Step 3: Pull and analyze sales data

Fetch data from the authenticated connector (QuickBooks, PayPal, or Square, user's choice):

- **Date range:** Last 90 days (or full history if <90 days available)
- **Extract:** Product/service name, date sold, revenue, quantity
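
A small sketch of the date-range rule, assuming the date of the first recorded sale is known and treating three months as 90 days. The helper name is hypothetical.

```python
from datetime import date, timedelta


def analysis_window(today: date, first_sale: date) -> tuple:
    """Hypothetical helper: return (start, end, is_short_history)."""
    # Never start earlier than the first recorded sale.
    start = max(today - timedelta(days=90), first_sale)
    # Assumption: "under three months" means fewer than 90 days of history.
    is_short_history = (today - first_sale).days < 90
    return start, today, is_short_history
```

The third value signals when the history is thin enough to lean on industry benchmarks.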

**Connector-specific notes:**

- **QuickBooks:** Fetch invoice line items via `profit_loss_quickbooks_account` (pre-flight sets industry context). Read the rows or `monthlyBreakdown`; the response's `totalExpenses` reports 0 against real rows, so never read the summary fields
- **PayPal:** Fetch merchant transactions via `list_transactions`. *Rate-limiting:* If you hit rate limits, pause 30 seconds and retry once. If still blocked, gracefully offer: "PayPal is rate-limited. Would you like to switch to QuickBooks or Square instead, or I can continue with historical data I already pulled?"
- **Square:** Requires location ID first. Call `make_api_request(service="locations", method="list")` to discover available locations, then fetch orders for each location.
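
The PayPal rule can be sketched as follows. `RateLimited` is this example's own exception, and `fetch` stands in for whatever callable wraps `list_transactions`.

```python
import time


class RateLimited(Exception):
    """Raised by fetch when the connector rejected a call for rate limits."""


def fetch_with_one_retry(fetch, pause_seconds=30, sleep=time.sleep):
    """Call fetch, pause and retry once on a rate limit, else return None."""
    try:
        return fetch()
    except RateLimited:
        sleep(pause_seconds)
    try:
        return fetch()
    except RateLimited:
        return None  # still blocked: offer another connector or existing data
```

Returning `None` rather than an empty list keeps "blocked" distinct from "no sales in this period".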

**No connectors at all?** The skill still runs, and this is a supported path, not a degraded one. Ask the owner to export their sales history and upload it. Name the export by the label they will actually see in the app:

- **QuickBooks:** Reports, then the "Sales by Product/Service Detail" report, set to the last 90 days, exported to Excel or CSV
- **PayPal:** Activity, then Download, set to the last 90 days, "Completed transactions" as CSV
- **Square:** Reports, then Item Sales, set to the last 90 days, exported as CSV

Any one of those carries product name, date, revenue, and usually quantity, which is everything Step 3 needs. A pasted list of what sold and roughly when also works — say plainly that the read is rougher, and run it.
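
A minimal sketch of mapping an uploaded CSV onto one common shape. The header aliases are hypothetical, not the vendors' confirmed column names, and it assumes the header is the first row; check both against the actual file.

```python
import csv
import io

# Hypothetical header names: extend these from the real export.
ALIASES = {
    "product": ["product/service", "item", "item name"],
    "date": ["date", "transaction date"],
    "revenue": ["amount", "gross sales", "revenue"],
    "quantity": ["quantity", "qty"],
}


def normalize(csv_text: str) -> list:
    """Return one dict per sale with product, date, revenue, and quantity."""
    reader = csv.DictReader(io.StringIO(csv_text))
    headers = {h.strip().lower(): h for h in reader.fieldnames or []}
    # Pick the first alias that appears in the file for each field.
    columns = {
        field: next((headers[a] for a in aliases if a in headers), None)
        for field, aliases in ALIASES.items()
    }
    missing = [f for f in ("product", "date", "revenue") if columns[f] is None]
    if missing:
        raise ValueError(f"missing columns: {missing}")

    sales = []
    for row in reader:
        raw_quantity = row[columns["quantity"]].strip() if columns["quantity"] else ""
        # Assumption: amounts use "$" and "," in US formatting.
        raw_revenue = row[columns["revenue"]].replace("$", "").replace(",", "")
        sales.append({
            "product": row[columns["product"]].strip(),
            "date": row[columns["date"]].strip(),  # left as text: formats vary
            "revenue": float(raw_revenue),
            "quantity": float(raw_quantity) if raw_quantity else None,
        })
    return sales
```

Quantity is optional here because not every export carries it; without it, velocity cannot be computed in units.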

**Fallback:** If there are fewer than 3 months of data, use industry seasonality benchmarks for the SMB's category (e.g., retail, services, e-commerce).

From the sales data, identify:
- **Top 3–5 performers** (by user's chosen metric)
- **Bottom 3–5 slow movers** (consider holding or repositioning)
- **Trending up** (gaining momentum in last 30 days)
- **Trending down** (losing momentum)
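
One possible way to compute these groups, assuming momentum means the daily revenue rate of the last 30 days compared with the rest of the window. The 15% threshold and both helper names are hypothetical.

```python
from datetime import date, timedelta


def top_and_bottom(scores: dict, n: int = 3) -> tuple:
    """Return (best n, worst n) product names with no overlap."""
    ordered = sorted(scores, key=scores.get, reverse=True)
    # Take slow movers only from what is left after the top n, worst first.
    return ordered[:n], ordered[n:][-n:][::-1]


def trend(sales: list, today: date, window_days: int = 90, threshold: float = 0.15) -> str:
    """Classify (date, revenue) pairs for one product as up, down, or flat."""
    prior_days = window_days - 30
    if prior_days <= 0:
        return "insufficient history"
    cutoff = today - timedelta(days=30)
    start = today - timedelta(days=window_days)
    # Compare daily rates because the two periods differ in length.
    recent_rate = sum(r for d, r in sales if cutoff < d <= today) / 30
    prior_rate = sum(r for d, r in sales if start < d <= cutoff) / prior_days
    if prior_rate == 0:
        return "up" if recent_rate > 0 else "flat"
    change = recent_rate / prior_rate - 1
    if change >= threshold:  # hypothetical cutoff
        return "up"
    if change <= -threshold:
        return "down"
    return "flat"
```

Comparing raw totals would make a steady seller look like it is declining, since 30 days of sales is smaller than 60 days at the same pace.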

### Step 4: Layer in seasonality

- **User-provided:** If the owner shared seasonal patterns, weight recommendations by them
- **Industry benchmarks:** Use these for categories without strong user data (e.g., "Q1 is strong for tax services")
- **Timing:** Flag products whose promotion should ramp up or down in the next 30 days based on seasonal patterns
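
A rough sketch of the weighting, assuming seasonality is expressed as a month-to-multiplier index where 1.0 is an average month. The index format, the 10% band, and the helper name are hypothetical.

```python
def seasonal_outlook(score: float, month: int, owner: dict, benchmark: dict,
                     band: float = 0.10) -> tuple:
    """Return (adjusted score, timing flag) for the coming month."""
    # Owner-provided patterns win; benchmarks fill in when there are none.
    index = owner or benchmark
    next_month = month % 12 + 1  # December wraps to January
    # Assumption: months absent from the index are average (1.0).
    ratio = index.get(next_month, 1.0) / index.get(month, 1.0)
    if ratio >= 1 + band:
        flag = "ramp up"
    elif ratio <= 1 - band:
        flag = "ramp down"
    else:
        flag = "steady"
    return score * ratio, flag
```

Using the ratio of next month to this month avoids counting the season twice, since recent sales already reflect it. This is a simplification when the score spans several months.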

### Step 5: Build the 30-day brief

Structure:
- **Executive summary** (1–2 sentences: "Your best sellers are X and Y. Seasonal shift to Z is starting.")
- **Push hard** (Top 2–3 products + recommended content angle, e.g., "Case study on ROI", "How-to video")
- **Hold steady** (Middle performers; maintain visibility but no heavy lift)
- **Reposition or pause** (Slow movers; consider discounting, bundling, or pausing)
- **Seasonal opportunities** (What's coming next month that you should position for now)
- **Recommended offers** (Bundle, discount, or free-trial strategy based on data)

Target length: **200–400 words** (brief and actionable, not essay-length).
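
A minimal sketch of sorting products into the three action groups and checking the length, assuming a ranked list of names and a set of slow movers from the analysis. The helper names and dict keys are hypothetical.

```python
def bucket(ranked: list, slow_movers: set, push_count: int = 3) -> dict:
    """Place every product in exactly one group, keeping rank order."""
    candidates = [name for name in ranked if name not in slow_movers]
    return {
        "push_hard": candidates[:push_count],
        "hold_steady": candidates[push_count:],
        "reposition_or_pause": [name for name in ranked if name in slow_movers],
    }


def within_length(brief_text: str) -> bool:
    """Check the 200 to 400 word range with a plain whitespace split."""
    return 200 <= len(brief_text.split()) <= 400
```

Removing slow movers before picking the pushes keeps a small catalog from listing the same product in two groups.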

### Step 6: Owner approval & iteration

Present the brief to the owner. Ask:
- "Does this match your gut?"
- "Anything to adjust?"
- "Ready to feed this to social-content-engine for asset generation?"

Iterate if needed; once approved, return the final brief as structured JSON (ready for downstream tools).
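
A sketch of the approval gate and JSON hand-off. The key names mirror the Step 5 sections but are hypothetical, not a confirmed schema; match whatever the downstream skill expects.

```python
import json

# Hypothetical keys, one per section of the brief.
SECTIONS = (
    "executive_summary",
    "push_hard",
    "hold_steady",
    "reposition_or_pause",
    "seasonal_opportunities",
    "recommended_offers",
)


def finalize(brief: dict, approved: bool) -> str:
    """Serialize the brief only when it is approved and complete."""
    if not approved:
        raise ValueError("owner has not approved the brief")
    missing = [key for key in SECTIONS if key not in brief]
    if missing:
        raise ValueError(f"brief is missing sections: {missing}")
    # Emit only the known sections, in a fixed order.
    return json.dumps({key: brief[key] for key in SECTIONS}, indent=2)
```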

---

## More sources, and direct invocation

Two more sources can feed the analysis. Read `reference/v2_sources.md` for how each one maps in:

- **Shopify:** per-SKU velocity, variant performance, and product images that flow straight into asset generation downstream
- **Stripe:** subscription and recurring revenue, where relevant

### Direct invocation

If the owner asks for a sales brief, run this skill and return the brief. Don't route them to another skill.

## Gotchas & edge cases

See [`reference/gotchas.md`](reference/gotchas.md) for common pitfalls.

---

## Examples

See [`reference/examples/`](reference/examples/) for worked examples (SaaS, retail, services).

---

## Output

**Deliver the 30-day brief per the owner's stored output preference; never default to a markdown file.** Check `Output preference` in the `## Business context` block (shared style guide rule, `../../shared/artifact-style.md`):

- **Visual artifact (the default):** render the brief as an HTML page in the house style. Lead with what to promote, then give the reason behind each pick (with its numbers in tabular-nums) and the recommended channel for each push. The structured JSON for downstream tools rides along unchanged; it is an input to other skills, not a second deliverable.
- **docx / md / notion / canva preference:** deliver the same content in that form: a DOCX or markdown file, a Notion page created via the connector (named destination, never overwriting), or a Canva Doc created via the Canva connector (a new design each run, named with the date; tables become lists). If Notion or Canva is not connected, fall back to the visual artifact and tell the owner why.
- **Best for skill:** use the visual artifact, because this output is a decision page, not prose.
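
These rules can be sketched as a small lookup, where the stored preference is a short string and the connected tools are known by name. The helper name, the labels, and the note wording are hypothetical.

```python
def resolve_output(preference, connected: set) -> tuple:
    """Return (format, note for the owner or None)."""
    # Preferences are stored as "visual artifacts", "docx", "md", "notion",
    # "canva", or "best for skill".
    choice = (preference or "").strip().lower()
    if choice in ("docx", "md"):
        return choice, None
    if choice in ("notion", "canva"):
        if choice in connected:
            return choice, None
        note = f"{choice.title()} is not connected, so this is a visual artifact."
        return "visual", note
    # No preference, "best for skill", or "visual artifacts".
    return "visual", None
```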

## After the brief

Once the 30-day brief is approved, the natural next step is "make the content": `social-content-engine` turns the brief into the standing calendar and the posts. Two related options are "run this brief" (`canva-creator`) for a one-shot campaign build from this exact brief, and "is my marketing working" (`growth-pulse`) to check whether last month's push paid off. Offer at most three next steps, and skip any offer the owner already declined this session.

## Using a tool that isn't listed

The connectors named in this skill are the tested paths, not the only ones allowed. If the owner wants this flow to use a tool that isn't connected or listed, offer `build-connector`. It checks the connector directory first and otherwise connects through Zapier, never hand-building against a raw API. Once the connection exists, the tool joins this skill like any other optional connector, under the same approval gates.
