# Example: Retail boutique — 18 months of data

- **Business:** Vintage clothing boutique
- **Trigger:** "What should I push this month?"
- **Data source:** QuickBooks (18 months)
- **User's metric:** Revenue
- **User's seasonality:** "We peak April–May and November–December. Dead in July–August."

---

## Input data summary

- Total revenue (18 months): USD 67,500
- Top product category: Vintage leather jackets (USD 18,200 / 27% of revenue)
- Second: 90s band tees (USD 12,400 / 18%)
- Third: High-waisted denim (USD 9,800 / 14%)
- Slowest: Vintage hats (USD 2,100 / 3%)
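
Each share is the category's revenue divided by the 18-month total. A minimal sketch of that arithmetic, using only the dollar amounts in the summary; the function and variable names are hypothetical, and the figures are typed in by hand rather than pulled from QuickBooks.

```python
# Dollar amounts come from the input summary; all names here are hypothetical.
TOTAL_REVENUE = 67_500  # USD over 18 months

revenue = {
    "Vintage leather jackets": 18_200,
    "90s band tees": 12_400,
    "High-waisted denim": 9_800,
    "Vintage hats": 2_100,
}


def revenue_share(amount: float, total: float) -> float:
    """Return amount as a percentage of total, rounded to one decimal."""
    return round(100 * amount / total, 1)


shares = {name: revenue_share(usd, TOTAL_REVENUE) for name, usd in revenue.items()}

# Revenue that the four listed categories do not account for.
unlisted = TOTAL_REVENUE - sum(revenue.values())

for name, pct in shares.items():
    print(f"{name}: {pct}%")  # 27.0%, 18.4%, 14.5%, 3.1%
print(f"Unlisted: USD {unlisted:,}")  # Unlisted: USD 25,000
```

The four listed categories total USD 42,500, so USD 25,000 (about 37% of revenue) sits in categories the summary does not itemize.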

**Trending up:** Band tees (growing 12% month-over-month for 3 months)

**Trending down:** Vintage accessories (declining 8% month-over-month)
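
Month-over-month rates compound, so three months at 12% add up to more than 36%. A small sketch of the cumulative effect, with the rate held constant every month. The function name is hypothetical.

```python
def cumulative_change(monthly_rate: float, months: int) -> float:
    """Hypothetical helper: total % change after compounding a constant monthly rate."""
    return round(100 * ((1 + monthly_rate) ** months - 1), 1)


tees = cumulative_change(0.12, 3)  # 12% for 3 months, as stated in the data

print(tees)  # 40.5
```

At that rate, monthly band tee revenue ends the period about 40% above where it started.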

---

## The brief (ready for owner approval)

### Executive Summary

Vintage leather jackets are your bestseller, at 27% of revenue over the past 18 months. Band tees have grown 12% month-over-month for three months and deserve a featured spot. The April–May peak is starting, so push jackets and tees hard now. The July–August slowdown follows, so plan a summer clearance for slower items.

### Push hard (next 30 days)

1. **Vintage leather jackets**
   - What to say: "Built to last. Investment pieces with character." (back it with customer testimonials about durability)
   - Recommended angle: Behind-the-scenes sourcing story, care/styling tips
   - Timeline: Start mid-April, ahead of the May peak

2. **90s band tees**
   - What to say: "Nostalgia + authenticity. No reproductions, all vintage." (emphasize rarity)
   - Recommended angle: "Which era are you? 1990s vs 2000s collector's guide"
   - Timeline: Capitalize on momentum now; feature weekly

### Hold steady

- **High-waisted denim** — solid performer, 14% of revenue. Maintain weekly rotation in feed; don't over-index.

### Reposition / pause

- **Vintage hats:** Only 3% of revenue. Options:
  - Bundle with leather jackets ("Complete the look")
  - Offer 20% off to test demand
  - Pause until the holiday season (Christmas styling posts)

- **Vintage accessories:** Declining 8% month-over-month. Similar options: bundle, or pause until Q4.
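
One way to make the push / hold / reposition sorting repeatable is a threshold rule on revenue share and trend. This is a rough sketch, not the skill's actual logic: the three cutoffs and all names are assumptions chosen so the rule reproduces this brief, and `None` marks values the input data does not give.

```python
from typing import Optional

# Assumed cutoffs (hypothetical), picked to match the buckets in this brief.
PUSH_SHARE = 25.0   # % of revenue at or above which an item is pushed
PUSH_GROWTH = 10.0  # % month-over-month growth at or above which an item is pushed
LOW_SHARE = 5.0     # % of revenue below which an item is repositioned


def triage(share: Optional[float], mom: Optional[float]) -> str:
    """Hypothetical rule: bucket a category by share and trend, skipping unknowns."""
    if (share is not None and share >= PUSH_SHARE) or (mom is not None and mom >= PUSH_GROWTH):
        return "push"
    if (share is not None and share < LOW_SHARE) or (mom is not None and mom < 0):
        return "reposition"
    return "hold"


# (revenue share %, month-over-month %), with None where the data is silent.
categories = {
    "jackets": (27.0, None),
    "band tees": (18.4, 12.0),
    "denim": (14.5, None),
    "hats": (3.1, None),
    "accessories": (None, -8.0),
}

buckets = {name: triage(share, mom) for name, (share, mom) in categories.items()}
print(buckets)
```

The push test runs first, so a high-share item with a falling trend would still be pushed; an owner might reasonably want that case flagged for review instead.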

### Seasonal opportunity

- **July–August slowdown:** Plan clearance content for May/June. "Summer refresh" angle for lighter pieces. (Consider a flash sale in early July to drive traffic during slow season.)
- **November–December:** Position leather jackets as holiday gifts (luxury, timeless); feature gift guides in October.

### Recommended offers

1. **Bundle:** Jacket + tee + belt as a styled outfit, at a 5–10% discount
2. **Flash sale:** Mid-July, 15% off slower items to build traffic
3. **Free perks:** First buyer gets a free styling guide or cleaning cloth
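
Because the owner's metric is revenue, each discount can be checked against the extra unit sales it needs just to keep revenue flat. Selling at a discount `d` leaves `1 - d` of the price, so units must rise by `d / (1 - d)`. A minimal sketch, assuming every unit sells at the discounted price and ignoring margin; the function name is hypothetical.

```python
def breakeven_lift(discount: float) -> float:
    """Hypothetical helper: % more units needed to hold revenue flat at a discount.

    Assumes all units sell at the discounted price; cost and margin are ignored.
    """
    return round(100 * discount / (1 - discount), 1)


# Discount levels mentioned in the brief.
offers = {
    "bundle (low)": 0.05,
    "bundle (high)": 0.10,
    "flash sale": 0.15,
    "hat test": 0.20,
}

lifts = {name: breakeven_lift(d) for name, d in offers.items()}
for name, lift in lifts.items():
    print(f"{name}: +{lift}% units")  # 5.3, 11.1, 17.6, 25.0
```

Holding profit flat would take a larger lift than these figures, since the discount comes entirely out of margin.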

---

## Next steps

- **Owner approval:** "Does this feel right? Anything to adjust?"
- **Feed to social-content-engine:** Once approved, pass this brief to `social-content-engine` to generate social posts, emails, and graphics for the next 30 days.
