# Gotchas

## Gotcha: Confusing correlation with causation

Sales data shows a product peaked in March. That doesn't mean March marketing caused the peak; it might be seasonal demand or a one-off spike.

**Why it matters:** If you push hard on a slow-moving product just because it sold well once, you waste creative energy on something that doesn't actually resonate.

### ✗ Bad
"Widgets sold 10 units in March. Push widgets hard in May because March worked."

### ✓ Good
"Widgets sell well in March. Check if that's seasonal demand (tax-season gifting?) or a one-off spike. If seasonal, position for March next year. If one-off, don't over-index on it."
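
One rough way to tell seasonal demand from a one-off spike is to check whether the same month spikes in every year on record. A minimal sketch, assuming monthly unit counts per year are available; `classify_spike`, the 1.5× median threshold, and the sample data are all hypothetical.

```python
from statistics import median


def classify_spike(units_by_year, month, threshold=1.5):
    """Label a month's spike. units_by_year maps year -> 12 monthly counts."""
    # A single year cannot show whether a spike repeats.
    if len(units_by_year) < 2:
        return "not enough history"
    # Assumption: a spike is a month above `threshold` times that year's median.
    spikes = [
        months[month - 1] > threshold * median(months)
        for months in units_by_year.values()
    ]
    if all(spikes):
        return "likely seasonal"
    if any(spikes):
        return "possible one-off"
    return "no spike"


# Hypothetical widget sales, January through December.
widgets = {
    2023: [4, 4, 9, 5, 4, 4, 3, 4, 4, 5, 4, 4],
    2024: [4, 5, 10, 4, 4, 3, 4, 4, 5, 4, 4, 4],
}
print(classify_spike(widgets, month=3))  # likely seasonal
```

A repeating spike still isn't proof of seasonality: a campaign that runs every March would produce the same pattern, so confirm with the user.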

---

## Gotcha: Ignoring low-velocity, high-margin products

Revenue is tempting. A low-volume, high-margin service (like consulting) might generate less total revenue than a cheap commodity product, yet keep far more of each dollar as profit.

**Why it matters:** If you obsess over volume winners and ignore margin leaders, you prioritize busywork over profit.

### ✗ Bad
"Service packages sold USD 500 total, but widget bundles sold USD 2000. Push widgets."

### ✓ Good
"Ask: Which brings in the most profit per unit? Service packages might be 70% margin × USD 500 = USD 350 profit. Widget bundles might be 20% margin × USD 2000 = USD 400 profit. Different story now."
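
The same arithmetic can be sketched in code, along with how much extra service revenue would close the profit gap. The revenue and margin figures come from the example above; the function names are hypothetical, and the sketch assumes margins stay constant as sales grow.

```python
def gross_profit(revenue, margin_pct):
    """Profit in the same currency as revenue."""
    return revenue * margin_pct / 100


def revenue_to_match(target_profit, revenue, margin_pct):
    """Extra revenue needed to reach target_profit (never negative)."""
    # Assumption: the margin does not change as volume increases.
    gap = target_profit - gross_profit(revenue, margin_pct)
    return max(gap, 0) * 100 / margin_pct


services = gross_profit(500, 70)
widgets = gross_profit(2000, 20)
extra = revenue_to_match(widgets, 500, 70)

print(f"Services: USD {services:.0f}")  # Services: USD 350
print(f"Widgets: USD {widgets:.0f}")  # Widgets: USD 400
print(f"Extra service revenue to match: USD {extra:.2f}")
```

At these margins, roughly USD 71 of additional service revenue would match the widgets' profit.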

---

## Gotcha: Seasonal benchmarks that don't fit your niche

"Retail peaks in November" is true for many, but not all. A tax prep service peaks in March; a swimming pool company peaks in May.

**Why it matters:** Generic benchmarks steer you wrong. Always ask the user: "Does this seasonality match your reality?"

### ✗ Bad
"Industry benchmarks say Q4 is peak retail. You're a pool company. Push hard in Q4 anyway."

### ✓ Good
"Pool companies peak May–August. Q4 benchmarks don't apply. Confirm with user: 'Do your sales match May–August peak?'"
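
Before asking, it may help to derive peak months from the user's own sales and compare them to the benchmark. A minimal sketch, assuming twelve months of revenue; `peak_months`, the 1.25× average cutoff, and the sample figures are hypothetical.

```python
from statistics import mean

MONTHS = ["Jan", "Feb", "Mar", "Apr", "May", "Jun",
          "Jul", "Aug", "Sep", "Oct", "Nov", "Dec"]


def peak_months(monthly_revenue, threshold=1.25):
    """Return the months whose revenue clearly exceeds the yearly average."""
    # Assumption: a "peak" is above `threshold` times the monthly average.
    cutoff = threshold * mean(monthly_revenue)
    return [m for m, rev in zip(MONTHS, monthly_revenue) if rev > cutoff]


# Hypothetical pool-company revenue in thousands, January through December.
pool_revenue = [2, 2, 4, 7, 14, 16, 15, 12, 6, 3, 2, 2]
peaks = peak_months(pool_revenue)
q4_benchmark = {"Oct", "Nov", "Dec"}

print(peaks)  # ['May', 'Jun', 'Jul', 'Aug']
# No overlap suggests the generic benchmark does not fit this business.
if not q4_benchmark & set(peaks):
    print(f"Do your sales match a {peaks[0]} to {peaks[-1]} peak?")
```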

---

## Gotcha: Missing the composite picture

"What's selling" can be measured by revenue, margin, velocity, customer lifetime value, or retention. Different metrics tell different stories.

**Why it matters:** Pick the wrong metric and you prioritize products that look good once but don't deliver repeat customers.

### ✗ Bad
Assume "top seller" = highest revenue. Rank by revenue only.

### ✓ Good
Ask: "How do you measure success? Revenue? Profit? Customer lifetime value? Repeat purchases?" Then rank by their chosen metric, or combine multiple metrics for balance.
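
One possible way to combine metrics is a weighted score over min-max normalized values, so that dollars and rates land on the same 0–1 scale. This is a sketch, not a prescribed method; `rank_products`, the weights, the repeat rates, and the "Starter kits" row are hypothetical.

```python
def rank_products(products, weights):
    """Return product names, best first, by weighted normalized score."""
    scores = {name: 0.0 for name in products}
    for metric, weight in weights.items():
        values = [p[metric] for p in products.values()]
        low, high = min(values), max(values)
        # A metric that is identical for every product cannot separate them.
        if high == low:
            continue
        for name, p in products.items():
            scores[name] += weight * (p[metric] - low) / (high - low)
    return sorted(scores, key=scores.get, reverse=True)


# Hypothetical data for illustration.
products = {
    "Widget bundles": {"revenue": 2000, "profit": 400, "repeat_rate": 0.10},
    "Service packages": {"revenue": 500, "profit": 350, "repeat_rate": 0.60},
    "Starter kits": {"revenue": 900, "profit": 150, "repeat_rate": 0.30},
}

by_revenue = rank_products(products, {"revenue": 1.0})
# Assumed weights; in practice they should come from the user's answer.
balanced = rank_products(
    products, {"revenue": 0.2, "profit": 0.4, "repeat_rate": 0.4}
)

print(by_revenue[0])  # Widget bundles
print(balanced[0])  # Service packages
```

The top product changes with the weights, which is the reason to ask before ranking.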

---

## Gotcha: Not accounting for inventory constraints

A product might be flying off the shelves, but if inventory is low, pushing it hard could cause stockouts and frustrate customers.

**Why it matters:** You want to drive sales, not send customers to a product they can't buy.

### ✗ Bad
"Widget sales are strong. Push widgets harder."

### ✓ Good
"Widget sales are strong, but inventory is down to 5 units. Flag: 'Before pushing, confirm inventory. Consider promoting a similar alternative or pausing until restock.'"
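
Whether 5 units counts as "low" depends on how fast they sell and when the restock arrives. A minimal sketch of that check; `safe_to_promote`, the 1.5× promotion lift, the daily sales rate, and the restock window are all assumptions.

```python
def safe_to_promote(on_hand, daily_sales, days_to_restock, promo_lift=1.5):
    """True if current stock covers promoted demand until the restock."""
    # Assumption: a promotion multiplies the daily sales rate by `promo_lift`.
    expected_demand = daily_sales * promo_lift * days_to_restock
    return on_hand >= expected_demand


# 5 units on hand; 2 sales per day and a 7-day restock are hypothetical.
if not safe_to_promote(on_hand=5, daily_sales=2, days_to_restock=7):
    print("Before pushing, confirm inventory. Consider promoting a "
          "similar alternative or pausing until restock.")
```

Here expected demand is 2 × 1.5 × 7 = 21 units against 5 on hand, so the flag is raised.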

---

## Gotcha: QuickBooks profile not set up before first use

New QuickBooks users often skip the business profile setup (industry, business name). When you try to pull P&L data, the connector returns a `profile_info_required` error.

**Why it matters:** A dead-end error frustrates the user. Pre-flight validation prevents wasted time.

### ✗ Bad
User: "What should I post?"

Skill: [calls `profit_loss_quickbooks_account`] → Error: "Profile required"

User: [confused, doesn't know what to do next]

### ✓ Good
User: "What should I post?"

Skill: [calls `company-info`] → Industry = "Unknown"

Skill: "I need your industry to pull the right benchmarks. What industry are you in?"

User: [provides industry]

Skill: [calls `quickbooks-profile-info-update`] → Profile updated

Skill: [now calls `profit_loss_quickbooks_account` successfully]
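
The exchange above can be sketched as a pre-flight check. The three tool names and the `Industry` field come from this page; `call_tool`, `ask_user`, and the fake connector are hypothetical stand-ins, so the real connector's request and response shapes may differ.

```python
def fetch_profit_loss(call_tool, ask_user):
    """Fill in a missing industry before requesting P&L data."""
    info = call_tool("company-info")
    if info.get("Industry") in (None, "", "Unknown"):
        industry = ask_user(
            "I need your industry to pull the right benchmarks. "
            "What industry are you in?"
        )
        call_tool("quickbooks-profile-info-update", industry)
    return call_tool("profit_loss_quickbooks_account")


# Hypothetical fake connector that records calls and holds the profile.
profile = {"Industry": "Unknown"}
calls = []


def fake_call_tool(name, value=None):
    calls.append(name)
    if name == "company-info":
        return dict(profile)
    if name == "quickbooks-profile-info-update":
        profile["Industry"] = value
        return {"updated": True}
    if profile["Industry"] == "Unknown":
        raise RuntimeError("profile_info_required")
    return {"ok": True}


result = fetch_profit_loss(fake_call_tool, lambda question: "Retail")
print(calls)
```

Checking first turns a dead-end error into a single question the user can answer.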

---

## Gotcha: PayPal rate-limiting on repeated calls

If you call `list_transactions` multiple times in rapid succession (e.g., looping through date ranges), PayPal may rate-limit the requests and return HTTP 429 (Too Many Requests) errors.

**Why it matters:** Without retry logic, the skill fails mid-analysis when it should gracefully degrade.

### ✗ Bad
Call `list_transactions` → 429 error → Skill crashes

### ✓ Good
Call `list_transactions` → 429 error → Wait 30 seconds → Retry → If still blocked, offer fallback: "PayPal is temporarily rate-limited. Would you like to switch to QuickBooks/Square, or continue with partial data?"
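
The wait, retry, and fallback flow might look like this. A minimal sketch, assuming `list_transactions` is passed in as a no-argument callable and that a 429 surfaces as an exception; `RateLimited` and `fetch_with_retry` are hypothetical names.

```python
import time

FALLBACK = (
    "PayPal is temporarily rate-limited. Would you like to switch to "
    "QuickBooks/Square, or continue with partial data?"
)


class RateLimited(Exception):
    """Hypothetical exception standing in for an HTTP 429 response."""


def fetch_with_retry(list_transactions, wait_seconds=30, sleep=time.sleep):
    """Return (transactions, None) on success or (None, fallback message)."""
    try:
        return list_transactions(), None
    except RateLimited:
        sleep(wait_seconds)  # Wait once before the single retry.
    try:
        return list_transactions(), None
    except RateLimited:
        return None, FALLBACK  # Still blocked: degrade instead of crashing.


def always_limited():
    raise RateLimited()


# Recording the waits instead of sleeping keeps the demo instant.
waits = []
data, message = fetch_with_retry(always_limited, sleep=waits.append)
print(message)
```

A 429 response may include a `Retry-After` header; if the connector exposes it, that value is likely a better wait time than a fixed 30 seconds.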
