# More sources

Additional data sources that put more signal behind the brief. The format of the brief itself is unchanged.

---

## Shopify: product-level detail

The best source for anything the brief says about specific products.

| Pull | Use |
|---|---|
| Per-SKU revenue and units | Top performers and slow movers, which form the spine of the brief |
| Variant performance | Which size, colour, or option is actually moving |
| Inventory on hand | Never push a product that's about to stock out |
| Product images and descriptions | Flow straight into asset generation downstream |
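
The revenue, units, and variant pulls can be rolled up in a few lines. This is a minimal sketch, assuming the sales data has already been flattened into one row per variant. The function name `summarise_sales`, the field names, and the sample figures are hypothetical, not Shopify's own schema. Ranking top performers by revenue and slow movers by units is also an assumption.

```python
from collections import defaultdict


def summarise_sales(rows, n):
    """Return (top performers, slow movers, best-selling variant per product)."""
    revenue = defaultdict(float)
    units = defaultdict(int)
    variant_units = defaultdict(lambda: defaultdict(int))

    # Hypothetical row shape: product, variant, revenue, units.
    for row in rows:
        product = row["product"]
        revenue[product] += row["revenue"]
        units[product] += row["units"]
        variant_units[product][row["variant"]] += row["units"]

    # Assumption: top performers by revenue, slow movers by units sold.
    top = sorted(revenue, key=revenue.get, reverse=True)[:n]
    slow = sorted(units, key=units.get)[:n]

    # The variant with the most units sold within each product.
    best_variant = {p: max(v, key=v.get) for p, v in variant_units.items()}
    return top, slow, best_variant


# Made-up sample rows, for illustration only.
sales = [
    {"product": "tote", "variant": "black", "revenue": 900.0, "units": 30},
    {"product": "tote", "variant": "sand", "revenue": 300.0, "units": 10},
    {"product": "mug", "variant": "white", "revenue": 480.0, "units": 32},
    {"product": "cap", "variant": "navy", "revenue": 90.0, "units": 5},
]

top, slow, best_variant = summarise_sales(sales, n=1)
print(top, slow, best_variant["tote"])  # ['tote'] ['cap'] black
```

Keeping the variant breakdown separate lets the brief say "the black tote" rather than just "the tote".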

**The inventory check matters more than it looks.** A brief that recommends pushing a product with eleven units left creates a campaign that sells out in two days and disappoints everyone it reached. Cross-check stock before anything goes on the push list.
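
One way to run that cross-check is days of cover: units on hand divided by expected daily sales during the campaign. This is a minimal sketch under that assumption. The function names, the field names, the `lift` multiplier, the campaign length, and the daily sales rates are all hypothetical; only the eleven-unit case comes from the example.

```python
def days_of_cover(on_hand, daily_units, lift):
    """Days until stock runs out if a campaign multiplies daily sales by `lift`."""
    expected_daily = daily_units * lift
    if expected_daily <= 0:
        # Nothing is selling, so stock never runs out at this rate.
        return float("inf")
    return on_hand / expected_daily


def split_push_list(candidates, campaign_days, lift):
    """Split candidates into (push, hold) by whether stock outlasts the campaign."""
    push, hold = [], []
    for item in candidates:
        cover = days_of_cover(item["on_hand"], item["daily_units"], lift)
        (push if cover >= campaign_days else hold).append(item["sku"])
    return push, hold


# Hypothetical field names and made-up figures, for illustration only.
candidates = [
    {"sku": "tote-black", "on_hand": 11, "daily_units": 2.75},
    {"sku": "mug-white", "on_hand": 120, "daily_units": 4.0},
]

# Assumption: a 7-day campaign that doubles daily sales.
push, hold = split_push_list(candidates, campaign_days=7, lift=2)
print(push, hold)  # ['mug-white'] ['tote-black']
```

Days of cover is more useful than a fixed unit threshold: eleven units is plenty for a product that sells one a month and two days of stock for one selling five or six a day.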

---

## Stripe

The source for subscription and recurring revenue, where the business has any. Useful for spotting a product whose one-time sales are flat but whose recurring base is growing, a pattern that changes what to promote and how.
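
That pattern can be flagged by comparing the two revenue streams over the same window. This is a minimal sketch, assuming monthly totals per product have already been split into one-time and recurring revenue. The function names, the 5% and 10% thresholds, and the sample figures are hypothetical, and nothing here calls the Stripe API.

```python
def relative_change(series):
    """Fractional change from the first month to the last."""
    first, last = series[0], series[-1]
    if first == 0:
        # Starting from zero: any revenue counts as growth.
        return float("inf") if last > 0 else 0.0
    return (last - first) / first


def flat_but_recurring_growing(one_time, recurring, flat_band=0.05, min_growth=0.10):
    """True when one-time sales barely move while recurring revenue climbs."""
    # Assumed thresholds: within 5% either way is flat, 10% or more is growing.
    is_flat = abs(relative_change(one_time)) <= flat_band
    is_growing = relative_change(recurring) >= min_growth
    return is_flat and is_growing


# Made-up monthly revenue for one product, oldest month first.
one_time = [1000, 990, 1020]
recurring = [400, 460, 520]

print(flat_but_recurring_growing(one_time, recurring))  # True
```

Comparing only the first and last month is crude; a seasonal business may need a longer window or a year-on-year comparison.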

---

## What doesn't change

- The brief is still strategic output only: what to push, what to offer, what to hold. No calendars and no assets; those live in `social-content-engine`
- Still built from actual sales data, never from category assumptions
- Still names specific products with specific numbers
- The sales-CSV path still produces the same brief

---

## Direct invocation

If the owner asks for a sales brief, run this skill and return the brief. Don't route them anywhere else.
