# DocuSign: fetching contracts for review

Use the DocuSign MCP connector to pull envelopes awaiting signature.

## Fetch pending envelopes

Use `getEnvelopes` to list envelopes in `sent` or `delivered` status (awaiting recipient action):

```
Tool: getEnvelopes
Params: { status: "sent" }  // or "delivered"
```

The call returns a list of envelopes, each with these fields: `envelopeId`, `emailSubject`, `createdDateTime`, `status`, `recipients`.
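
A minimal sketch of collecting both pending statuses into one list. It assumes `getEnvelopes` takes one `status` per call and returns a plain list, and that `createdDateTime` values are ISO 8601 strings in a single time zone. `call_tool`, `fetch_pending`, the stub, and its sample values are hypothetical.

```python
from typing import Any, Callable

# Hypothetical: stands in for however the MCP client invokes a tool.
ToolCaller = Callable[[str, dict[str, Any]], Any]

PENDING_STATUSES = ("sent", "delivered")


def fetch_pending(call_tool: ToolCaller) -> list[dict[str, Any]]:
    """Return envelopes awaiting recipient action, newest first."""
    by_id: dict[str, dict[str, Any]] = {}
    for status in PENDING_STATUSES:
        # Assumption: one status per call, and the result is a plain list.
        for envelope in call_tool("getEnvelopes", {"status": status}):
            # Keyed by ID, so an envelope returned by both calls is kept once.
            by_id[envelope["envelopeId"]] = envelope
    # Assumption: same-zone ISO 8601 strings, which sort chronologically.
    return sorted(
        by_id.values(), key=lambda e: e["createdDateTime"], reverse=True
    )


def stub_call_tool(name: str, params: dict[str, Any]) -> Any:
    """Hypothetical stub with placeholder data, trimmed to three fields."""
    rows = [
        {"envelopeId": "a", "status": "sent",
         "createdDateTime": "2024-01-01T09:00:00Z"},
        {"envelopeId": "b", "status": "delivered",
         "createdDateTime": "2024-01-02T09:00:00Z"},
    ]
    return [row for row in rows if row["status"] == params["status"]]


pending = fetch_pending(stub_call_tool)
```

Deduplicating by `envelopeId` covers an envelope whose status changes from `sent` to `delivered` between the two calls.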

## Download document from envelope

Call `getEnvelope` with the `envelopeId` returned by `getEnvelopes` to get the full envelope details, then download the document and read it for review.
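
A rough sketch of that two-step lookup. This page does not name a download tool, so the download step is passed in as a hypothetical `download` callable. `call_tool` and `load_contract` are hypothetical names.

```python
from typing import Any, Callable

# Hypothetical: stands in for however the MCP client invokes a tool.
ToolCaller = Callable[[str, dict[str, Any]], Any]
# Hypothetical: turns envelope details into the document's bytes.
Downloader = Callable[[dict[str, Any]], bytes]


def load_contract(
    call_tool: ToolCaller, download: Downloader, envelope_id: str
) -> tuple[dict[str, Any], bytes]:
    """Return (envelope details, document bytes)."""
    envelope = call_tool("getEnvelope", {"envelopeId": envelope_id})
    return envelope, download(envelope)


# Usage with placeholder stubs in place of the real connector.
store = {"a": {"envelopeId": "a", "status": "sent"}}
result = load_contract(
    lambda name, params: store.get(params["envelopeId"]),
    lambda envelope: b"contract text",
    "a",
)
```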

## What NOT to do

- Never call `triggerWorkflow` or any action that moves the envelope forward in the signing process.
- Never call `updateEnvelope` to modify the document.
- Never call `createEnvelope`; this skill is review-only.
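
One possible way to enforce the rules above in code is an allowlist wrapper, sketched here under the assumption that every tool call goes through a single function. `read_only` and `call_tool` are hypothetical names, and the allowlist holds only the two read tools named on this page.

```python
from typing import Any, Callable

# Hypothetical: stands in for however the MCP client invokes a tool.
ToolCaller = Callable[[str, dict[str, Any]], Any]

# Assumption: add a download tool here if the connector exposes one.
ALLOWED_TOOLS = frozenset({"getEnvelopes", "getEnvelope"})


def read_only(call_tool: ToolCaller) -> ToolCaller:
    """Wrap call_tool so that any tool outside the allowlist is refused."""

    def guarded(name: str, params: dict[str, Any]) -> Any:
        if name not in ALLOWED_TOOLS:
            # Raised before the underlying call, so nothing is sent.
            raise PermissionError(f"{name} is blocked: review-only skill")
        return call_tool(name, params)

    return guarded


# Usage with a stub that records which tools were actually invoked.
invoked: list[str] = []
safe_call = read_only(lambda name, params: invoked.append(name))
safe_call("getEnvelopes", {"status": "sent"})

blocked: list[str] = []
for tool in ("triggerWorkflow", "updateEnvelope", "createEnvelope"):
    try:
        safe_call(tool, {})
    except PermissionError:
        blocked.append(tool)
```

An allowlist fits better than a denylist here: the first rule also forbids unnamed actions that advance signing, and a denylist would let those through.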

## Fallback

If DocuSign is not connected or the envelope is not found:

```
"DocuSign isn't connected. Paste the contract text or attach the file directly."
```
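
A small sketch of returning the message for either failure case. `fallback_message` and its parameters are hypothetical names for illustration.

```python
from typing import Any, Optional

FALLBACK = "DocuSign isn't connected — paste the contract text or attach the file directly."


def fallback_message(
    connected: bool, envelope: Optional[dict[str, Any]]
) -> Optional[str]:
    """Return a message for the user, or None when review can proceed."""
    if not connected or not envelope:
        return FALLBACK
    return None
```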
