# Example: SaaS vendor agreement flagged summary

A worked example of contract-review output. Contract: a SaaS subscription agreement from a mid-size software vendor.

---

## Input

> "Review this SaaS agreement before I sign. We're a 12-person consulting firm."

Contract: 18-page SaaS Subscription Agreement, vendor template, governing law: California.

---

## Output

### 📋 Contract summary

12-month SaaS subscription, auto-renewing annually. Vendor provides project management software. You pay USD 2,400/year, billed monthly (USD 200/month). Vendor hosts the data; you own it but grant vendor a broad license to use it for "product improvement." You can terminate with 30 days' notice but still owe fees through the end of the contract term.
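
To put a rough number on early termination, here is a minimal sketch, assuming twelve equal monthly installments and no proration or early-exit discount (the summary mentions neither). The function name `fees_still_owed` is hypothetical.

```python
ANNUAL_FEE = 2_400  # USD per year, from the agreement
TERM_MONTHS = 12


def fees_still_owed(months_paid: int) -> int:
    """Hypothetical helper: USD still owed through the end of the current term."""
    # Assumption: equal monthly installments, no proration or discount.
    monthly_fee = ANNUAL_FEE // TERM_MONTHS
    return monthly_fee * max(TERM_MONTHS - months_paid, 0)


print(fees_still_owed(4))  # 1600
```

Under those assumptions, leaving after four paid months still costs USD 1,600.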

---

### 🔴 Red flags (push back before signing)

**1. Uncapped liability**

> *"IN NO EVENT SHALL VENDOR'S LIABILITY EXCEED THE AMOUNTS ACTUALLY PAID BY CUSTOMER IN THE THREE (3) MONTHS PRECEDING THE CLAIM."*

**Problem:** Three months of fees at USD 200/month = USD 600. If a vendor data breach exposes your client data, your recovery is capped at USD 600 regardless of actual damages. For a consulting firm handling client information, this is inadequate.

**Ask for:** Raise the cap to 12 months of fees paid (USD 2,400), with a floor of USD 50,000 for data security incidents. Suggested language:

> *"Vendor's total liability shall not exceed the greater of (a) fees paid in the twelve (12) months preceding the claim or (b) USD 50,000 for claims arising from data security incidents."*
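
To compare the two clauses side by side, here is a minimal sketch. It assumes equal monthly payments made on time, and it reads clause (b) as applying only to data security claims, which is one plausible reading of the suggested language. The function and parameter names are hypothetical.

```python
MONTHLY_FEE = 2_400 // 12  # USD 200; assumption: equal monthly installments
SECURITY_FLOOR = 50_000    # USD, clause (b) of the suggested language


def current_cap(months_paid: int) -> int:
    """Hypothetical helper: fees paid in the 3 months preceding the claim."""
    return MONTHLY_FEE * min(months_paid, 3)


def proposed_cap(months_paid: int, security_incident: bool) -> int:
    """Hypothetical helper: 12-month look-back, with a floor for security claims."""
    fees = MONTHLY_FEE * min(months_paid, 12)
    # Assumption: the USD 50,000 floor applies only to data security claims.
    return max(fees, SECURITY_FLOOR) if security_incident else fees


print(current_cap(12))          # 600
print(proposed_cap(12, False))  # 2400
print(proposed_cap(12, True))   # 50000
print(proposed_cap(2, False))   # 400
```

Both look-backs count fees already paid, so a claim early in the first term gets a smaller cap. The fixed floor does not depend on how long you have been paying.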

---

**2. Auto-renewal with 60-day notice requirement**

> *"This Agreement shall automatically renew for successive one-year terms unless either party provides written notice of non-renewal no less than sixty (60) days prior to the end of the then-current term."*

**Problem:** You must give written notice at least 60 days before the term ends. Miss that deadline and you're committed to another year. On a small contract (USD 2,400/year), the date is easy to overlook.

**Ask for:** Reduce to 30-day opt-out, or add a reminder obligation from vendor. Alternatively, calendar the opt-out deadline now (2027-04-01 if signing May 1, 2026).

---

### 🟡 Yellow flags (negotiate if possible)

**3. Broad data license**

> *"Customer grants Vendor a non-exclusive, worldwide license to use, process, and analyze Customer Data to improve Vendor's products and services."*

**Concern:** Vendor can use your data — including client project data — to train their product. This may conflict with your client confidentiality obligations.

**Ask for:** Restrict to aggregated, anonymized usage only. Suggested language:

> *"...limited to aggregated, de-identified data and expressly excluding any Customer Data that identifies Customer's clients or projects."*

---

**4. No cure period before termination for cause**

> *"Vendor may terminate this Agreement immediately upon Customer's material breach."*

**Concern:** Vendor can cut off access immediately for any "material breach," with no chance for you to fix it. The agreement does not define "material." You could lose working access to your data mid-project.

**Ask for:** 15-day cure period. Suggested: *"...upon written notice and Customer's failure to cure such breach within fifteen (15) days."*

---

### 🟢 Key terms to note

- **Payment:** Monthly, auto-charged. Keep your credit card current or service is suspended immediately.
- **Data portability:** You can export your data at any time and for 30 days post-termination. Plan export before cancellation.
- **Governing law:** California. Any disputes go to Santa Clara County courts.
- **Uptime SLA:** 99.5% monthly. SLA credits are applied to your account, not paid in cash.
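
To see what the 99.5% uptime SLA allows in practice, here is a minimal sketch. It assumes uptime is measured over every hour of the calendar month with no carve-out for scheduled maintenance; the agreement may define it differently. The function name `allowed_downtime_hours` is hypothetical.

```python
def allowed_downtime_hours(days_in_month: int, sla: float = 0.995) -> float:
    """Hypothetical helper: hours of downtime per month that stay within the SLA."""
    # Assumption: all 24 hours count and no maintenance windows are excluded.
    return round(days_in_month * 24 * (1 - sla), 2)


print(allowed_downtime_hours(30))  # 3.6
print(allowed_downtime_hours(31))  # 3.72
```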

---

### 💡 Negotiation playbook

| Flag | Ask | Framing |
|------|-----|---------|
| Liability cap | Raise to 12 months (USD 2,400) or USD 50K for security incidents | "We handle client data — we need the liability cap to reflect actual risk" |
| Auto-renewal window | Reduce to 30 days | "60 days is tight for a small team — 30 is more typical" |
| Data license | Restrict to anonymized/aggregated | "Our client agreements restrict how we share their project data" |
| Termination cure | Add 15-day cure period | "We need a chance to fix issues before access is cut off" |

---

*This is not legal advice. For binding decisions, consult an attorney.*

---

## Redline DOCX

A redlined DOCX with these suggestions as tracked changes was exported to `contract-review-redline-2026-05-01.docx`.
