# Gmail: finding contract attachments

Use the Gmail MCP connector to find contract attachments in recent email.

## Search for contract emails

Call `search_threads` with a query that matches mail from the last 14 days that has an attachment and mentions a contract keyword:

```
has:attachment (contract OR agreement OR NDA OR MSA OR SOW) newer_than:14d
```
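
If the keyword list or time window needs to change, the query can be assembled from its parts. This is a minimal sketch: `build_contract_query`, its parameters, and the `CONTRACT_KEYWORDS` constant are hypothetical names, not part of the connector.

```python
# Hypothetical constant: the keywords from the query above.
CONTRACT_KEYWORDS = ["contract", "agreement", "NDA", "MSA", "SOW"]


def build_contract_query(keywords: list[str], days: int = 14) -> str:
    """Hypothetical helper: build a Gmail search string for contract attachments."""
    if not keywords:
        # Without keywords the search would cover every recent attachment.
        raise ValueError("at least one keyword is required")
    # Quote multi-word keywords so Gmail matches them as exact phrases.
    terms = [f'"{k}"' if " " in k else k for k in keywords]
    joined = " OR ".join(terms)
    return f"has:attachment ({joined}) newer_than:{days}d"


query = build_contract_query(CONTRACT_KEYWORDS)
print(query)
# has:attachment (contract OR agreement OR NDA OR MSA OR SOW) newer_than:14d
```

Quotes belong only around individual phrases. Wrapping the whole query in quotes would make Gmail treat it as one literal phrase instead of a set of operators.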

## What to do with results

1. If multiple threads match, present a short list (subject, sender, date).
2. Ask the user to confirm which thread holds the contract before downloading anything.
3. Call `get_thread` to fetch the confirmed thread in full, then locate and read the attachment.
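
The list-and-confirm steps above can be sketched as follows. `Candidate`, its fields, and both helper functions are hypothetical, since the actual shape of a `search_threads` result may differ. The sample rows are placeholders, and a numbered reply is only one way to collect confirmation.

```python
from dataclasses import dataclass
from typing import Optional


@dataclass(frozen=True)
class Candidate:
    """Hypothetical shape of one search result; real field names may differ."""
    thread_id: str
    subject: str
    sender: str
    date: str


def format_candidates(candidates: list[Candidate]) -> str:
    """Render a numbered list of subject, sender, and date for the user."""
    return "\n".join(
        f"{i}. {c.subject} | {c.sender} | {c.date}"
        for i, c in enumerate(candidates, start=1)
    )


def confirmed_thread_id(candidates: list[Candidate], reply: str) -> Optional[str]:
    """Return the chosen thread ID, or None if the reply is not a listed number."""
    reply = reply.strip()
    if not reply.isdecimal():
        return None
    index = int(reply) - 1  # The list shown to the user starts at 1.
    if 0 <= index < len(candidates):
        return candidates[index].thread_id
    return None


# Placeholder data for illustration only.
candidates = [
    Candidate("t1", "NDA for review", "a@example.com", "2024-01-02"),
    Candidate("t2", "Draft MSA", "b@example.com", "2024-01-05"),
]
print(format_candidates(candidates))
chosen = confirmed_thread_id(candidates, "2")  # "t2"
```

An unclear reply yields `None`, so the caller asks again rather than guessing which thread to pass to `get_thread`.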

## Fallback

If Gmail is not connected or the search finds no matching attachment, ask the user for the file:

```
"I didn't find a recent contract attachment in Gmail. Can you forward it or attach the file directly?"
```
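
Both conditions lead to the same request, so one branch can cover them. In this minimal sketch, `next_step` and its return labels are hypothetical, `search` stands in for a `search_threads` call, and a missing connector is assumed to show up as `None`.

```python
from typing import Callable, Optional


def next_step(search: Optional[Callable[[str], list]], query: str) -> tuple[str, list]:
    """Hypothetical helper: choose between confirming a match and asking for the file."""
    # Assumption: `search` is None when Gmail is not connected.
    matches = search(query) if search is not None else []
    if not matches:
        return "ask_for_file", []
    return "confirm_with_user", matches


# Stub searches stand in for the real connector.
not_connected = next_step(None, "has:attachment NDA")
no_match = next_step(lambda q: [], "has:attachment NDA")
one_match = next_step(lambda q: ["t1"], "has:attachment NDA")
```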

## What NOT to do

- Do not read emails unrelated to the contract (no general inbox trawl).
- Do not send, reply to, or draft any email during the review workflow.
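
One way to enforce both rules is a deny-by-default check before each Gmail tool call. This is a sketch: `is_allowed` and its parameters are hypothetical, `target` stands for the search query or the thread being opened, and if the connector uses a separate tool to read attachments, that tool would need its own entry.

```python
from typing import Optional

CONTRACT_QUERY = (
    "has:attachment (contract OR agreement OR NDA OR MSA OR SOW) newer_than:14d"
)


def is_allowed(tool: str, target: str, confirmed_id: Optional[str]) -> bool:
    """Hypothetical guard: permit only the read calls this workflow needs."""
    if tool == "search_threads":
        # Only the contract query may run, which rules out a general inbox trawl.
        return target == CONTRACT_QUERY
    if tool == "get_thread":
        # Only the thread the user confirmed may be opened.
        return confirmed_id is not None and target == confirmed_id
    # Every other tool, including any that sends or drafts email, is refused.
    return False


opened = is_allowed("get_thread", "t2", confirmed_id="t2")  # True
```

An allowlist suits this case better than a blocklist because it refuses send and draft tools without needing to know their names.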
