# Gotchas

Edge cases in contract analysis, each shown as a Bad / Good pair.

---

## Gotcha: Flagging standard boilerplate as a red flag

**Why it matters:** Over-flagging trains the user to ignore the summary. If everything is a red flag, nothing is.

### ✗ Bad

```
Contract has a standard mutual NDA confidentiality clause, 2-year duration.
Claude: "🔴 Red flag: Confidentiality clause imposes obligations on both parties."
```

A standard mutual NDA is the market norm. Flagging it as a red flag destroys the summary's signal-to-noise ratio.

### ✓ Good

```
Contract has a standard mutual NDA confidentiality clause, 2-year duration.
Claude: [skips; does not flag]
```

Reserve red flags for genuinely non-standard terms. If a clause is boilerplate and fair, omit it.
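
One way to picture the rule is a check that returns nothing for a market-norm clause. This is a minimal sketch, not the skill's actual logic: `ConfidentialityClause`, `review_confidentiality`, and the choice to flag one-sided or longer terms are all assumptions for illustration.

```python
from dataclasses import dataclass
from typing import Optional

# A 2-3 year term is standard for an NDA, so 3 years is the ceiling for "standard".
MAX_STANDARD_YEARS = 3


@dataclass
class ConfidentialityClause:
    """Hypothetical parsed form of a confidentiality clause."""
    mutual: bool
    years: Optional[int]  # None means the obligation has no end date


def review_confidentiality(clause: ConfidentialityClause) -> Optional[str]:
    """Hypothetical helper: return a flag, or None if the clause should be skipped."""
    # Assumption: a one-sided obligation counts as non-standard.
    if not clause.mutual:
        return "🔴 Red flag: confidentiality obligation is one-sided."
    # Assumption: an open-ended or longer-than-ceiling term counts as non-standard.
    if clause.years is None or clause.years > MAX_STANDARD_YEARS:
        return "🔴 Red flag: confidentiality term is longer than standard."
    # Mutual and within the ceiling: boilerplate, so it stays out of the summary.
    return None
```

Under these assumptions the mutual 2-year clause from the example yields `None`, so it never reaches the summary.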

---

## Gotcha: Missing clauses left out of the analysis

**Why it matters:** For SMBs, the absence of a standard protection (liability cap, change order process, consequential damages waiver) is often more dangerous than an unfavorable clause, because the default legal position fills the gap, usually in the counterparty's favor.

### ✗ Bad

```
Contract has no liability cap.
Claude: [no mention; only analyzes clauses that are present]
```

The user signs thinking liability is limited. It isn't.

### ✓ Good

```
Contract has no liability cap.
Claude: "🔴 Missing: No liability cap. This contract contains no limitation-of-liability
clause. Under default law, your exposure is uncapped. Standard practice is to cap at
fees paid in the prior 12 months. Suggest adding: 'Each party's total liability shall
not exceed the fees paid or payable in the 12 months preceding the claim.'"
```

Treat absent-but-standard clauses as red flags. Explicitly label them "Missing."
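
Catching an absent clause means walking a checklist of expected protections rather than the clauses that happen to be in the contract. A minimal sketch, assuming an earlier pass has already labeled the clauses it found; `EXPECTED_PROTECTIONS`, its keys, and `missing_protections` are hypothetical names.

```python
# The three protections named in this gotcha; the keys are hypothetical labels.
EXPECTED_PROTECTIONS = {
    "liability_cap": "No liability cap",
    "change_order_process": "No change order process",
    "consequential_damages_waiver": "No consequential damages waiver",
}


def missing_protections(found: set[str]) -> list[str]:
    """Hypothetical helper: one "Missing" flag per expected clause not found.

    Assumption: `found` holds the labels an earlier pass gave to the clauses present.
    """
    # Loop over the checklist, not the contract, so absent clauses surface.
    return [
        f"🔴 Missing: {label}."
        for key, label in EXPECTED_PROTECTIONS.items()
        if key not in found
    ]
```

A loop over the contract's own clauses could never emit these flags, which is exactly the failure in the Bad example.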

---

## Gotcha: Large PDFs truncated mid-analysis

**Why it matters:** Contracts longer than 20–30 pages often put the most dangerous terms in exhibits, schedules, or "Order Forms" at the back. If the PDF is read only through page 15, those terms are silently missed.

### ✗ Bad

```
Skill reads pages 1–10 of a 40-page MSA. Schedules A–D (starting page 28) contain
the IP assignment and liability cap. Skill produces a "clean" summary.
```

### ✓ Good

```
Read the PDF in chunks: pages 1–10, 11–20, 21–40. Analyze all chunks before
producing the summary. If a section heading mentions "Schedule," "Exhibit," or
"Appendix," flag it explicitly and ensure it was read.
```

Always read the full document. Use the `pages` parameter to chunk large PDFs.
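
The chunking step can be sketched as two small helpers: one plans page ranges that cover the whole PDF, the other reports any page not yet read. The names `page_ranges` and `unread_pages` and the fixed 10-page chunk size are assumptions, and the exact format the `pages` parameter expects is not shown here.

```python
def page_ranges(total_pages: int, chunk_size: int = 10) -> list[tuple[int, int]]:
    """Hypothetical helper: inclusive, 1-indexed (start, end) ranges covering the PDF.

    Assumption: a fixed 10-page chunk size by default.
    """
    return [
        # min() trims the last range so it stops at the final page.
        (start, min(start + chunk_size - 1, total_pages))
        for start in range(1, total_pages + 1, chunk_size)
    ]


def unread_pages(total_pages: int, ranges_read: list[tuple[int, int]]) -> list[int]:
    """Hypothetical helper: pages not covered by any range read so far."""
    read = {page for start, end in ranges_read for page in range(start, end + 1)}
    return [page for page in range(1, total_pages + 1) if page not in read]
```

For the 40-page MSA, reading only pages 1–10 leaves pages 11–40 unread, including page 28 where the schedules begin. The summary should wait until `unread_pages` returns an empty list.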

---

## Gotcha: Counterparty template vs. negotiated draft

**Why it matters:** Recommendations should match the negotiating context. Pushing back hard on a startup's first-draft agreement is different from pushing back on a Fortune 500 procurement template, where 80% of the terms are often non-negotiable.

### ✗ Bad

```
Fortune 500 vendor agreement with standard procurement terms.
Claude: "🔴 This Net-60 payment term should be renegotiated to Net-30.
         Their legal team will likely accept the change."
```

An unrealistic recommendation wastes the user's political capital.

### ✓ Good

```
Claude: "🟡 Net-60 payment terms. This is longer than typical (Net-30 is standard),
         but common in large enterprise procurement templates. Worth asking for
         Net-45 as a compromise; they may accept it, especially for recurring work.
         Note: if this is a Fortune 500 template, payment terms are often non-negotiable
         in the first engagement."
```

Match the recommendation to the power dynamic. Label it yellow, not red, and acknowledge that the counterparty may not move on the term.
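
The same payment term can produce different advice depending on who drafted the contract. A minimal sketch of that idea, under stated assumptions: `review_payment_terms` is a hypothetical name, the midpoint compromise is simply a rule that reproduces the Net-45 ask from the Good example, and treating a negotiated draft as red is an illustrative choice.

```python
from typing import Optional

STANDARD_NET_DAYS = 30  # Net-30 is the standard cited in the Good example
FLAGGABLE_NET_DAYS = 60  # Net-60+ is flaggable


def review_payment_terms(
    net_days: int, enterprise_template: bool
) -> Optional[tuple[str, int]]:
    """Hypothetical helper: return (severity, net days to ask for), or None if not flaggable."""
    if net_days < FLAGGABLE_NET_DAYS:
        return None  # Below Net-60: nothing to flag.
    if enterprise_template:
        # Assumption: with little leverage, ask for the midpoint (Net-60 gives Net-45).
        return ("yellow", (net_days + STANDARD_NET_DAYS) // 2)
    # Assumption: on a negotiated draft, push for the standard term.
    return ("red", STANDARD_NET_DAYS)
```

The clause text is identical in both branches; only the negotiating context changes the severity and the ask.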
