# Cleanup checklist

This lists the fields the `crm-autopilot` skill checks during a deal cleanup, plus the evidence needed to flag each one. The checklist runs when the user says "clean up HubSpot," "clean up Salesforce," or "is this deal up to date," scoped to a specific deal.

Work through every item. Present findings as a review list; write only what the user approves.

**Field names below are HubSpot's.** On Salesforce the same checks read these fields on `Opportunity`, through the discover → describe → dispatch_readonly flow in `salesforce-fields.md`:

| Check | HubSpot | Salesforce |
|---|---|---|
| 1. Last activity | `notes_last_updated` | `LastActivityDate` (null = nothing ever logged) |
| 2. Next step | `hs_next_step` | `NextStep` |
| 3. Stage | `dealstage` | `StageName` (flag only, never written) |
| 4. Close date | `closedate` | `CloseDate` |
| 5. Amount | `amount` | `Amount` (flag only, never written) |
| 6. Associated contacts | deal associations | `OpportunityContactRoles` subquery; a missing person is created as a `Contact` (or reported as an existing unconverted `Lead`) before a role is proposed |
| 7. Notes | notes on the deal | `Task` and `Event` records against the opportunity; a clarifying note is a new `Task` with `Status` = Completed, never an edit |
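
The single-field rows (checks 1 to 5) can be sketched as a lookup plus a write guard, so a flag-only field never reaches a write call. The CRM field names come from the table; the check keys, `WRITABLE`, and `writable_field` are hypothetical names used for illustration.

```python
from typing import Optional

# CRM field names are from the table; the check keys are hypothetical.
FIELDS = {
    "last_activity": {"hubspot": "notes_last_updated", "salesforce": "LastActivityDate"},
    "next_step": {"hubspot": "hs_next_step", "salesforce": "NextStep"},
    "stage": {"hubspot": "dealstage", "salesforce": "StageName"},
    "close_date": {"hubspot": "closedate", "salesforce": "CloseDate"},
    "amount": {"hubspot": "amount", "salesforce": "Amount"},
}

# Checks whose field may be written once the user approves.
# Last activity is never set directly, stage is flag only,
# and amount is flag only on Salesforce.
WRITABLE = {
    "hubspot": {"next_step", "close_date", "amount"},
    "salesforce": {"next_step", "close_date"},
}


def writable_field(crm: str, check: str) -> Optional[str]:
    """Hypothetical guard: return the field to write, or None if it must not be written."""
    if check not in WRITABLE[crm]:
        return None
    return FIELDS[check][crm]
```

An allow-list fails safe: a check added later stays read-only until someone lists it in `WRITABLE`.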

## 1. Last activity date

**Check:** Is the deal's `notes_last_updated` older than the most recent real interaction (email or meeting) involving its associated contacts?

**Evidence to flag:** An email thread or calendar event in the last 14 days with one of the deal's contacts, newer than `notes_last_updated`.

**Proposed action:** Offer to log the missing activity. Don't edit the deal record itself; logging the activity updates `notes_last_updated` automatically.
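
A minimal sketch of this check, assuming emails and calendar events have already been fetched into dicts with `at` and `participants` keys. Those keys, `unlogged_activity`, and the sample values are hypothetical.

```python
from datetime import datetime, timedelta, timezone
from typing import Optional


def unlogged_activity(
    last_logged: Optional[datetime],
    interactions: list,
    deal_emails: list,
    now: datetime,
    window_days: int = 14,
) -> list:
    """Hypothetical helper: recent interactions newer than the last logged activity."""
    cutoff = now - timedelta(days=window_days)
    contacts = {email.lower() for email in deal_emails}
    return [
        item
        for item in interactions
        # Inside the window, and not a meeting that is still in the future.
        if cutoff <= item["at"] <= now
        # None means nothing was ever logged, so any recent interaction counts.
        and (last_logged is None or item["at"] > last_logged)
        # At least one participant is a contact on the deal.
        and contacts & {p.lower() for p in item["participants"]}
    ]


# Hypothetical sample data.
now = datetime(2024, 5, 20, tzinfo=timezone.utc)
threads = [
    {"at": now - timedelta(days=2), "participants": ["Ana@example.com"]},
    {"at": now - timedelta(days=30), "participants": ["ana@example.com"]},
]
missing = unlogged_activity(now - timedelta(days=10), threads, ["ana@example.com"], now)
```

Only the two-day-old thread lands in `missing`. Salesforce's `LastActivityDate` is a date with no time of day, so it would need converting before this comparison.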

## 2. Next-step field (`hs_next_step`)

**Check:** Does the current `hs_next_step` still reflect what was agreed in the latest email or meeting?

**Evidence to flag:** The field says "send pricing" and a subsequent email shows pricing was sent. Or the field is blank and a recent meeting explicitly set a next action.

**Proposed action:** Propose a new value (or blank if the step is completed). Show current → proposed side-by-side.
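
The decision can be sketched as below, assuming the latest email or meeting has already been read to decide whether the step is done and what was agreed next. `propose_next_step` and its parameters are hypothetical.

```python
from typing import Optional


def propose_next_step(
    current: Optional[str], step_done: bool, agreed_next: Optional[str]
) -> Optional[str]:
    """Hypothetical helper: return a 'current → proposed' line, or None if nothing changes."""
    current = (current or "").strip()
    if agreed_next:
        proposed = agreed_next.strip()  # a newly agreed action takes priority
    elif step_done:
        proposed = ""  # finished with no follow-up: clear the field
    else:
        return None  # no evidence that the field is stale
    if proposed == current:
        return None
    return f"{current or '(blank)'} → {proposed or '(blank)'}"


print(propose_next_step("send pricing", True, None))  # send pricing → (blank)
```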

## 3. Deal stage (`dealstage`)

**Check:** Do recent interactions suggest the deal has moved to a different stage (e.g., proposal sent, contract signed, lost to a competitor)?

**Evidence to flag:** Explicit language in emails or meeting notes, such as "we're moving forward," "we signed," or "we went with [competitor]," or a change in meeting cadence.

**Proposed action:** **Flag only; never change the stage automatically.** Surface the evidence and let the user decide.
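
One possible first pass is plain phrase matching on the example wording, with every hit reported as flag only. This sketch covers explicit language, not meeting cadence; the message keys and `flag_stage_signals` are hypothetical.

```python
import re

# Patterns mirror the example phrases; a real pass would likely need more.
STAGE_SIGNALS = [
    r"\bwe're moving forward\b",
    r"\bwe signed\b",
    r"\bwe went with \w+",
]


def flag_stage_signals(messages: list) -> list:
    """Hypothetical helper: quote stage-change language without proposing a new stage."""
    findings = []
    for msg in messages:
        body = msg["body"].replace("\u2019", "'")  # normalize curly apostrophes
        for pattern in STAGE_SIGNALS:
            match = re.search(pattern, body, re.IGNORECASE)
            if match:
                findings.append({
                    "evidence": f"{msg['subject']} ({msg['date']})",
                    "quote": match.group(0),
                    "action": "flag only",
                })
    return findings
```

The finding carries no proposed stage value, so an approval step has nothing to write.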

## 4. Close date (`closedate`)

**Check:** Does the latest email or meeting mention a revised timeline that conflicts with the current `closedate`?

**Evidence to flag:** Phrases like "pushing to Q3," "we'll sign by end of month," or "delayed until next quarter."

**Proposed action:** Propose an updated date. Show current → proposed.
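
Relative phrases have to be resolved against the date of the message before they can be compared with `closedate`. A sketch, assuming calendar quarters (not a fiscal year) and using the last day of the period as the proposal; `implied_close_date` is a hypothetical name.

```python
import calendar
import re
from datetime import date
from typing import Optional


def _month_end(year: int, month: int) -> date:
    return date(year, month, calendar.monthrange(year, month)[1])


def implied_close_date(text: str, sent: date) -> Optional[date]:
    """Hypothetical helper: resolve a timeline phrase relative to the message date."""
    text = text.lower()
    quarter = (sent.month - 1) // 3 + 1  # assumption: calendar quarters
    if "end of month" in text:
        return _month_end(sent.year, sent.month)
    if "next quarter" in text:
        # Q4 rolls over to Q1 of the following year.
        return _month_end(sent.year + quarter // 4, (quarter % 4 + 1) * 3)
    match = re.search(r"\bq([1-4])\b", text)
    if match:
        target = int(match.group(1))
        # A quarter that has already passed this year is read as next year's.
        year = sent.year + 1 if target < quarter else sent.year
        return _month_end(year, target * 3)
    return None


print(implied_close_date("pushing to Q3", date(2024, 5, 10)))  # 2024-09-30
```

The result is only a starting value for the current → proposed line; the user confirms the actual date.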

## 5. Amount (`amount`)

**Check:** Does the latest email or meeting mention a deal size different from the current `amount`?

**Evidence to flag:** Explicitly revised pricing in an email, expanded scope discussed in a meeting, or reduced scope the customer accepted.

**Proposed action:** Propose an updated amount. Show current → proposed. On Salesforce, flag only: `Amount` is never written.
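
A minimal sketch of the comparison, including the table's rule that Salesforce `Amount` is flag only. It assumes both amounts arrive as plain numeric strings in the same currency; `amount_finding` is hypothetical.

```python
from decimal import Decimal
from typing import Optional


def amount_finding(crm: str, current: Optional[str], revised: str) -> Optional[dict]:
    """Hypothetical helper: describe an amount mismatch, or return None if they agree."""
    # Decimal compares by value, so "12000" and "12000.00" count as equal.
    if current and Decimal(current) == Decimal(revised):
        return None
    return {
        "change": f"{current or '(blank)'} → {revised}",
        "action": "flag only" if crm == "salesforce" else "propose update",
    }
```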

## 6. Associated contacts

**Check:** Do recent emails or meetings with the deal's contacts include people who aren't associated with the deal?

**Evidence to flag:** An email CC or meeting attendee whose domain matches an existing deal contact's domain but who isn't on the deal.

**Proposed action:** Propose adding the missing contact(s) to the deal. Create the contact in the CRM first if they don't exist yet (Salesforce: a `Contact`, then an `OpportunityContactRole`; both announced before writing).
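
The domain match can be sketched with sets. `missing_contacts` is hypothetical.

```python
def _domain(email: str) -> str:
    return email.rsplit("@", 1)[-1]


def missing_contacts(deal_emails: list, participants: list) -> list:
    """Hypothetical helper: participants who share a deal domain but aren't on the deal."""
    on_deal = {email.lower() for email in deal_emails}
    deal_domains = {_domain(email) for email in on_deal}
    seen = {email.lower() for email in participants}
    return sorted(email for email in seen - on_deal if _domain(email) in deal_domains)


# Hypothetical addresses.
print(missing_contacts(["ana@example.com"], ["Ana@example.com", "bo@example.com", "rep@example.org"]))
# ['bo@example.com']
```

Each result still needs a CRM lookup before anything is created, because the person may already exist as a contact (or, on Salesforce, as an unconverted `Lead`).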

## 7. Notes hygiene

**Check:** Are there notes or activities older than 90 days that explicitly contradict the current deal state?

**Evidence to flag:** A note saying "customer is lost" on a deal still in an open stage, or a note with an outdated contract amount.

**Proposed action:** Add a new note clarifying the current state. **Never edit or delete** the old note. Append, don't rewrite history.
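
A sketch of the age filter and the append-only rule, assuming notes are dicts with `date` and `body` keys. Deciding whether an old note contradicts the deal is left to review; both function names and the sample note are hypothetical.

```python
from datetime import date


def notes_to_review(notes: list, today: date, min_age_days: int = 90) -> list:
    """Hypothetical helper: notes old enough to check against the current deal state."""
    return [note for note in notes if (today - note["date"]).days > min_age_days]


def with_clarifying_note(notes: list, old: dict, current_state: str, today: date) -> list:
    """Hypothetical helper: return a new list with one extra note; existing notes are untouched."""
    body = f"Update to note from {old['date'].isoformat()}: {current_state}"
    return [*notes, {"date": today, "body": body}]


# Hypothetical sample data.
today = date(2024, 6, 1)
history = [{"date": date(2024, 1, 15), "body": "customer is lost"}]
stale = notes_to_review(history, today)
updated = with_clarifying_note(history, stale[0], "deal is still open", today)
```

Citing the old note's date in the new one lets a reader connect the two without changing the original.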

## Output format

Present findings as a numbered list, each item showing:

- What was flagged
- The evidence (email subject + date, or meeting title + date)
- The proposed action (or "flag only" for stage changes and Salesforce amounts)

Then ask the user to approve items one by one or in bulk. Write only what's approved.
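
The review list and approval gate could look like this minimal sketch. The finding keys, the reply syntax (`all` or comma-separated item numbers), both function names, and the sample findings are assumptions.

```python
import re


def render(findings: list) -> str:
    """Hypothetical helper: number each finding and show its evidence and action."""
    lines = []
    for number, item in enumerate(findings, start=1):
        lines.append(f"{number}. {item['flagged']}")
        lines.append(f"   Evidence: {item['evidence']}")
        lines.append(f"   Proposed action: {item['action']}")
    return "\n".join(lines)


def approved_writes(findings: list, reply: str) -> list:
    """Hypothetical helper: findings the user approved, excluding flag-only items."""
    reply = reply.strip().lower()
    if reply == "all":
        chosen = set(range(1, len(findings) + 1))
    elif re.fullmatch(r"\d+(\s*,\s*\d+)*", reply):
        chosen = {int(part) for part in reply.split(",")}
    else:
        chosen = set()  # an ambiguous reply approves nothing
    return [
        item
        for number, item in enumerate(findings, start=1)
        if number in chosen and item["action"] != "flag only"
    ]


# Hypothetical sample findings.
findings = [
    {"flagged": "Next step is stale", "evidence": "Re: pricing, 2024-05-01", "action": "send pricing → (blank)"},
    {"flagged": "Stage may have changed", "evidence": "Check-in call, 2024-05-03", "action": "flag only"},
]
print(render(findings))
```

Strict parsing means a reply like "all except 2" writes nothing until the user is asked again, and bulk approval still skips flag-only items.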
