# Example: clean up a stale deal

Worked scenario for the cleanup path: the user asks the skill to audit one specific deal, and the skill surfaces its findings and waits for approval before writing anything.

## Setup

- Deal: "Acme Q2 Expansion" — stage "Proposal Sent," amount USD 18K, close date May 15, next step "send pricing," `notes_last_updated` 22 days ago
- Deal has two associated contacts: Sarah Lin and Ben Rivera
- The last 14 days of email with Sarah include an Apr 18 thread titled "Re: Acme pricing," where Sarah confirmed the pricing (50 seats at USD 360) and said "we'll sign once our legal review wraps, should be mid-June"
- A calendar event on Apr 20 titled "Acme — legal review walkthrough" included a new person, `maria.chen@acme.com`, who is not in HubSpot and not on the deal
- No email, meeting, or note suggests the deal has moved stage

## User says

> "Clean up the Acme Q2 Expansion deal."

## Skill behavior

**Step 1 — Identify intent.**
Cleanup path, scoped to one named deal.

**Step 2 — Gather context.**
Pulls the deal record. Pulls email threads from the last 14 days involving Sarah and Ben. Pulls calendar events from the same window.
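
A minimal sketch of the 14-day lookback: emails must fall in the window and involve a deal contact, while calendar events only need to fall in the window. The `Activity` record, the `gather_context` helper, the Apr 25, 2025 "today," the email participant lists, and the older email are illustrative assumptions; the scenario gives neither a year nor a run date.

```python
from dataclasses import dataclass
from datetime import date, timedelta


@dataclass(frozen=True)
class Activity:  # hypothetical record, not a HubSpot type
    kind: str  # "email" or "meeting"
    when: date
    participants: frozenset


def gather_context(activities, deal_contacts, today, days=14):
    """Return in-window meetings, plus in-window emails involving a deal contact."""
    cutoff = today - timedelta(days=days)
    recent = [a for a in activities if cutoff <= a.when <= today]
    return [
        a for a in recent
        if a.kind == "meeting" or a.participants & deal_contacts
    ]


TODAY = date(2025, 4, 25)  # assumed run date
DEAL_CONTACTS = frozenset({"Sarah Lin", "Ben Rivera"})
activities = [
    Activity("email", date(2025, 4, 1), frozenset({"Sarah Lin"})),  # assumed, too old
    Activity("email", date(2025, 4, 18), frozenset({"Sarah Lin"})),
    Activity("meeting", date(2025, 4, 20),
             frozenset({"Sarah Lin", "Ben Rivera", "Maria Chen"})),
]

context = gather_context(activities, DEAL_CONTACTS, TODAY)
print([a.when.isoformat() for a in context])  # ['2025-04-18', '2025-04-20']
```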

**Step 3 — Resolve.**
The user named the deal explicitly, so no deal lookup is needed. Contacts on recent emails and meetings: Sarah (on the deal), Ben (on the deal), Maria Chen (not on the deal, not in HubSpot).
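
One way to sketch that contact check, assuming each person seen in recent activity is compared first against the deal's contacts and then against the CRM as a whole. The `classify_contacts` helper and its status labels are hypothetical, and it matches on email address.

```python
def classify_contacts(seen, on_deal, in_crm):
    """Map each email seen in recent activity to a status (hypothetical helper)."""
    status = {}
    for email in seen:
        if email in on_deal:
            status[email] = "on deal"
        elif email in in_crm:
            status[email] = "associate"  # exists in the CRM, missing from the deal
        else:
            status[email] = "create and associate"  # missing from both
    return status


on_deal = {"sarah.lin@acme.com", "ben.rivera@acme.com"}
in_crm = {"sarah.lin@acme.com", "ben.rivera@acme.com"}  # assumed: only the relevant CRM contacts
seen = ["sarah.lin@acme.com", "ben.rivera@acme.com", "maria.chen@acme.com"]

status = classify_contacts(seen, on_deal, in_crm)
print(status["maria.chen@acme.com"])  # create and associate
```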

**Step 4 — Walk the cleanup checklist.**

Skill does NOT write anything yet. Produces this review list:

> **Cleanup review — Acme Q2 Expansion**
>
> **1. Last activity date.** Deal shows 22 days old. Newer activity found: Apr 18 email from Sarah ("Re: Acme pricing"), Apr 20 meeting ("Acme — legal review walkthrough"). Neither is logged to HubSpot.
> **→ Propose:** Log the Apr 18 email and the Apr 20 meeting as activities on this deal.
>
> **2. Next-step field.** Currently "send pricing." The Apr 18 email shows pricing was sent and confirmed by Sarah.
> **→ Propose:** `hs_next_step`: "send pricing" → "wait for legal review sign-off."
>
> **3. Deal stage.** Currently "Proposal Sent." No evidence of stage movement — Sarah said they'll sign *after* legal review. Stage is consistent with reality.
> **→ Flag only — no change.**
>
> **4. Close date.** Currently May 15. Sarah's Apr 18 email says "should be mid-June."
> **→ Propose:** `closedate`: May 15 → June 15.
>
> **5. Amount.** Currently USD 18K. Apr 18 email confirms 50 seats at USD 360 = USD 18K. No change needed.
> **→ No action.**
>
> **6. Associated contacts.** Maria Chen (`maria.chen@acme.com`) attended the Apr 20 legal review meeting. Not on the deal, not in HubSpot.
> **→ Propose:** Create the contact and associate to the deal.
>
> **7. Notes hygiene.** No conflicting notes found in the last 90 days.
> **→ No action.**
>
> Approve items 1, 2, 4, 6 to write? Or specify which ones.
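
The review list can be sketched as read-only findings, where only `propose` items reach the approval prompt. `Finding`, the two check helpers, and the run date are assumptions for illustration; the evidence values are hard-coded here, whereas the skill would read them out of the email and calendar data.

```python
from dataclasses import dataclass
from datetime import date, timedelta


@dataclass(frozen=True)
class Finding:  # hypothetical record; building one writes nothing
    item: int
    action: str  # "propose", "flag", or "none"
    detail: str


def check_last_activity(last_logged, unlogged):
    """Item 1: propose logging any activity newer than the last logged one."""
    newer = [label for when, label in unlogged if when > last_logged]
    if newer:
        return Finding(1, "propose", "log " + " and ".join(newer))
    return Finding(1, "none", "up to date")


def check_field(item, field, current, evidence):
    """Propose current → evidence only when the two values differ."""
    if current == evidence:
        return Finding(item, "none", f"{field} matches")
    return Finding(item, "propose", f"{field}: {current} → {evidence}")


today = date(2025, 4, 25)  # assumed run date
findings = [
    check_last_activity(
        today - timedelta(days=22),
        [(date(2025, 4, 18), "Apr 18 email"), (date(2025, 4, 20), "Apr 20 meeting")],
    ),
    check_field(2, "hs_next_step", "send pricing", "wait for legal review sign-off"),
    Finding(3, "flag", "stage matches the evidence"),  # flag only
    check_field(4, "closedate", "May 15", "June 15"),
    check_field(5, "amount", 18_000, 50 * 360),  # 50 seats at USD 360
    Finding(6, "propose", "create and associate maria.chen@acme.com"),
    Finding(7, "none", "no conflicting notes"),
]

proposed = [f.item for f in findings if f.action == "propose"]
prompt = f"Approve items {', '.join(map(str, proposed))} to write?"
print(prompt)  # Approve items 1, 2, 4, 6 to write?
```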

**Step 5 — Approval gate.**
Waits for the user. User replies: *"Yes to all except 4 — leave close date alone, she might be optimistic."*
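
A small sketch of the gate, assuming the reply has already been interpreted into item numbers to include and exclude. The `resolve_approval` helper is hypothetical, and rejecting items that were never proposed is an assumed safeguard rather than behavior this scenario specifies.

```python
def resolve_approval(proposed, include, exclude=()):
    """Return the approved item numbers, sorted (hypothetical helper)."""
    proposed, include, exclude = set(proposed), set(include), set(exclude)
    unknown = (include | exclude) - proposed
    if unknown:
        # Assumed safeguard: refuse items such as the flag-only stage check.
        raise ValueError(f"not proposed: {sorted(unknown)}")
    return sorted(include - exclude)


proposed = [1, 2, 4, 6]
# "Yes to all except 4": include every proposed item, then drop item 4.
approved = resolve_approval(proposed, include=proposed, exclude=[4])
print(approved)  # [1, 2, 6]
```

Making `include` a required argument means nothing is approved by default.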

**Step 6 — Execute approved items.**
- Logs the Apr 18 email as an email activity
- Logs the Apr 20 meeting as a call activity with attendees Sarah, Ben, and (newly created) Maria
- Updates `hs_next_step` to "wait for legal review sign-off"
- Does NOT update `closedate`
- Creates Maria Chen contact and associates to the deal
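
These writes can be sketched as an ordered plan built only from approved items, with the contact created before the activity that lists her as an attendee. `plan_writes` and the operation names are hypothetical placeholders, not HubSpot API calls.

```python
def plan_writes(approved):
    """Build the ordered write plan; operation names are placeholders."""
    writes = []
    attendees = ["Sarah Lin", "Ben Rivera"]
    if 6 in approved:
        # The contact has to exist before an activity can reference it.
        writes.append(("create_contact", "maria.chen@acme.com"))
        writes.append(("associate_to_deal", "maria.chen@acme.com"))
        attendees.append("Maria Chen")
    if 1 in approved:
        writes.append(("log_email", "Apr 18"))
        writes.append(("log_call", "Apr 20", tuple(attendees)))
    if 2 in approved:
        writes.append(("update", "hs_next_step", "wait for legal review sign-off"))
    if 4 in approved:
        writes.append(("update", "closedate", "June 15"))
    return writes


plan = plan_writes({1, 2, 6})  # item 4 declined, so closedate is never touched
for write in plan:
    print(write)
```

In this sketch, declining item 6 while approving item 1 would still log the meeting, but only against Sarah and Ben.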

**Report.**

> Wrote changes to Acme Q2 Expansion:
> - Logged Apr 18 email and Apr 20 call activities
> - Updated next step to "wait for legal review sign-off"
> - Created contact Maria Chen (maria.chen@acme.com) and added to deal
> Close date unchanged per your call.
> Deal stage was flagged as consistent with reality — no change needed.
> [HubSpot: Acme Q2 Expansion]

## What this example demonstrates

- Every field check from `../cleanup-checklist.md` applied to one deal
- Side-by-side current → proposed framing for every proposed field change
- Deal stage reviewed but held as flag-only, with no write proposed
- User approves a subset of items, and the skill honors that exact selection
- Contact creation handled in the same approval cycle as the field updates
