# Example: log a call with a missing contact

Worked scenario for the call path: the calendar event has three attendees, and one of them isn't in HubSpot yet.

## Setup

- User just finished a 30-minute Google Meet titled "Acme — technical deep dive" that started at 10:00am
- Attendees on the calendar invite: the user, `sarah.lin@acme.com`, `ben.rivera@acme.com`
- Sarah Lin is an existing HubSpot contact on the "Acme Q2 Expansion" deal
- Ben Rivera is NOT in HubSpot
- The Acme Q2 Expansion deal is the only open deal for Sarah

## User says

> "Log this call."

## Skill behavior

**Step 1 — Identify intent.**
Call path. The user didn't name a specific event, so the skill falls back to the most recent meeting completed in the last 24 hours.
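
A minimal sketch of that fallback, showing how in-progress and stale meetings get excluded. The `Event` type, the `most_recent_completed` helper, the date, and the two extra meetings are hypothetical, and measuring the 24-hour window against each meeting's end time is an assumption.

```python
from dataclasses import dataclass
from datetime import datetime, timedelta, timezone
from typing import Optional


@dataclass
class Event:
    """Hypothetical, pared-down calendar event."""
    title: str
    start: datetime
    end: datetime


def most_recent_completed(events: list[Event], now: datetime) -> Optional[Event]:
    """Hypothetical helper: latest meeting that ended in the last 24 hours, or None."""
    cutoff = now - timedelta(hours=24)
    # Assumption: the window is measured against the end time.
    # `e.end <= now` drops meetings that are still running or haven't started.
    finished = [e for e in events if cutoff <= e.end <= now]
    return max(finished, key=lambda e: e.end, default=None)


def at(day: int, hour: int, minute: int = 0) -> datetime:
    """Build a UTC timestamp; the month and year are arbitrary."""
    return datetime(2025, 1, day, hour, minute, tzinfo=timezone.utc)


events = [
    Event("Older sync (hypothetical)", at(13, 9), at(13, 10)),      # outside the window
    Event("Acme \u2014 technical deep dive", at(15, 10), at(15, 10, 30)),
    Event("Later meeting (hypothetical)", at(15, 14), at(15, 15)),  # not finished yet
]

picked = most_recent_completed(events, now=at(15, 10, 35))
print(picked.start.strftime("%H:%M"))  # 10:00
```

The result is still only a guess at what the user meant, which is why the skill confirms it before acting.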

**Step 2 — Gather context.**
Finds the "Acme — technical deep dive" event from 10:00am. Confirms with the user before proceeding:

> *"Logging the 'Acme — technical deep dive' call from 10:00am this morning — correct?"*

User confirms.

Reads event details: 30 minutes, external attendees `sarah.lin@acme.com` and `ben.rivera@acme.com`. No description on the event.
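
One plausible way to pick out the external attendees, assuming "external" means "on a different email domain than the user". The `external_attendees` helper and the user's address `me@example.com` are hypothetical.

```python
def external_attendees(attendees: list[str], user_email: str) -> list[str]:
    """Hypothetical helper: keep attendees outside the user's email domain."""

    def domain(address: str) -> str:
        # Domains are case-insensitive, so normalize before comparing.
        return address.rsplit("@", 1)[1].lower()

    # Assumption: same domain as the user means internal (this also drops the user).
    own_domain = domain(user_email)
    return [a for a in attendees if domain(a) != own_domain]


user = "me@example.com"  # hypothetical; the scenario doesn't give the user's address
invite = [user, "sarah.lin@acme.com", "ben.rivera@acme.com"]
external = external_attendees(invite, user)
print(external)  # ['sarah.lin@acme.com', 'ben.rivera@acme.com']
```

A domain comparison misfires when the user is on a shared webmail domain; in that case, excluding only the user's own address is the safer filter.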

**Step 3 — Resolve contact + deal.**
- Looks up `sarah.lin@acme.com` → exists (Sarah Lin, on Acme Q2 Expansion).
- Looks up `ben.rivera@acme.com` → does not exist.
- Announces contact creation:

> *"Ben Rivera (ben.rivera@acme.com) isn't in HubSpot. Creating the contact and associating to the Acme Q2 Expansion deal."*

Creates the contact with `email: ben.rivera@acme.com`, `firstname: Ben`, `lastname: Rivera`, and `company: Acme` (inferred from the email domain), then associates the new contact with the deal.
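
A rough sketch of the lookup and the new-contact fields. The `known_contacts` dict is a stand-in for the HubSpot lookup, and `draft_contact` is a hypothetical helper that infers the company from the email domain.

```python
def draft_contact(email: str, firstname: str, lastname: str) -> dict[str, str]:
    """Hypothetical helper: build contact properties for a new contact."""
    domain = email.lower().rsplit("@", 1)[1]
    return {
        "email": email,
        "firstname": firstname,
        "lastname": lastname,
        # Company inferred from the email domain ("acme.com" -> "Acme").
        "company": domain.split(".")[0].capitalize(),
    }


# Hypothetical in-memory stand-in for looking up contacts by email in HubSpot.
known_contacts = {"sarah.lin@acme.com": "Sarah Lin"}

attendees = {
    "sarah.lin@acme.com": ("Sarah", "Lin"),
    "ben.rivera@acme.com": ("Ben", "Rivera"),
}
to_create = [
    draft_contact(a, first, last)
    for a, (first, last) in attendees.items()
    if a.lower() not in known_contacts
]

for contact in to_create:
    print(contact["firstname"], contact["lastname"], contact["company"])  # Ben Rivera Acme
```

The company value is a guess (in this helper, a subdomain like `mail.acme.com` would come out wrong), so announcing the creation gives the user a chance to catch a bad one.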

Deal resolution: Acme Q2 Expansion is Sarah's only open deal, so the match is unambiguous and the skill doesn't need to ask which deal to use.
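
The "unambiguous match" check could look like the sketch below. `resolve_deal` and the `open_deals` mapping are hypothetical stand-ins for HubSpot data, and treating zero or multiple candidates as "ask the user" is an assumption, since this scenario only covers the single-deal case.

```python
from typing import Optional


def resolve_deal(emails: list[str], open_deals: dict[str, list[str]]) -> Optional[str]:
    """Hypothetical helper: return a deal only when exactly one candidate exists."""
    # A set collapses the case where several attendees share the same deal.
    candidates = {deal for email in emails for deal in open_deals.get(email, [])}
    # Assumption: None signals that the skill should ask the user instead of guessing.
    return candidates.pop() if len(candidates) == 1 else None


# Hypothetical stand-in for each contact's open deals; Ben has none yet.
open_deals = {"sarah.lin@acme.com": ["Acme Q2 Expansion"]}

deal = resolve_deal(["sarah.lin@acme.com", "ben.rivera@acme.com"], open_deals)
print(deal)  # Acme Q2 Expansion
```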

**Step 4 — Execute.**
Writes a call activity on Acme Q2 Expansion:
- `hs_call_title`: Acme — technical deep dive
- `hs_call_body`: "Meeting held; notes to be added." (The calendar event has no description, so the skill writes a placeholder and flags it to the user so they know to add detail.)
- `hs_call_duration`: `1800000` (30 min; HubSpot expects the duration in milliseconds)
- `hs_timestamp`: 10:00am today
- Associated contacts: Sarah Lin, Ben Rivera
- Associated deal: Acme Q2 Expansion
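
A minimal sketch of how those four properties might be assembled from the calendar event. `build_call_properties` is a hypothetical helper; the date, the UTC-5 offset, and reading 10:00am as the start time are assumptions. Associations are left out because they need record IDs the scenario doesn't give.

```python
from datetime import datetime, timedelta, timezone

PLACEHOLDER_BODY = "Meeting held; notes to be added."


def build_call_properties(
    title: str, start: datetime, end: datetime, description: str = ""
) -> dict[str, str]:
    """Hypothetical helper: map a calendar event onto call activity properties."""
    return {
        "hs_call_title": title,
        # Fall back to the placeholder when the description is empty or whitespace.
        "hs_call_body": description.strip() or PLACEHOLDER_BODY,
        # HubSpot expects the call duration in milliseconds.
        "hs_call_duration": str((end - start) // timedelta(milliseconds=1)),
        # Convert the timezone-aware start time to a UTC timestamp string.
        "hs_timestamp": start.astimezone(timezone.utc).strftime("%Y-%m-%dT%H:%M:%SZ"),
    }


# Assumptions: arbitrary date, user at UTC-5, 10:00am is the start time.
start = datetime(2025, 1, 15, 10, 0, tzinfo=timezone(timedelta(hours=-5)))
props = build_call_properties(
    "Acme \u2014 technical deep dive", start, start + timedelta(minutes=30)
)
print(props["hs_call_duration"])  # 1800000
print(props["hs_timestamp"])      # 2025-01-15T15:00:00Z
```

Comparing `hs_call_body` against `PLACEHOLDER_BODY` is one simple way to decide whether the report should remind the user to add notes.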

**Step 5 — Approval gate.**
The contact creation was announced before it was written (Step 3). The call activity is written inline, with no separate approval prompt, because the user explicitly asked to "log this call."

**Step 6 — Report.**

> Logged call activity to Acme Q2 Expansion:
> *"Acme — technical deep dive" (30 min, 10:00am)*
> Created new contact: Ben Rivera (ben.rivera@acme.com) — associated to the deal.
> Call body is a placeholder — add your notes if you want them on the deal timeline.
> [HubSpot: Acme Q2 Expansion]

## What this example demonstrates

- Fallback to the most recent meeting when the user doesn't specify an event
- Confirmation before acting on inferred context
- Contact creation with the company inferred from the email domain
- Placeholder body with user notification when no meeting notes exist
- Associating multiple contacts (existing + newly created) to the same activity
