# Example: log email to an existing deal (happy path)

A worked scenario for the email path: the contact exists, the deal resolves unambiguously, and the activity logs cleanly.

## Setup

- User is viewing an email thread with subject "Acme Q2 pricing follow-up"
- Thread has three messages between the user and `sarah.lin@acme.com` over the last two days
- `sarah.lin@acme.com` is an existing contact in HubSpot
- She is associated with exactly one open deal: "Acme Q2 Expansion" (proposal sent, USD 18K, close date May 15)

## User says

> "Add this thread to the deal."

## Skill behavior

**Step 1 — Identify intent.**
Email path (user said "this thread").

**Step 2 — Gather context.**
Reads the thread. Subject: "Acme Q2 pricing follow-up." Latest message (yesterday, 4:12pm) from Sarah: *"Confirmed, 50 seats at USD 360/seat works. Sending the signed SOW Friday."* Primary external contact: `sarah.lin@acme.com`.
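
One way to picture this step is the minimal sketch below, which picks out the latest message and the external addresses on the thread. The `Message` shape, `gather_context`, the user's `example.com` address, and the dates are all hypothetical.

```python
from dataclasses import dataclass
from datetime import datetime


@dataclass
class Message:  # hypothetical shape for one email in the thread
    sender: str
    recipients: list
    sent_at: datetime


def gather_context(messages, own_domain):
    """Return (latest message, sorted list of external addresses)."""
    latest = max(messages, key=lambda m: m.sent_at)
    external = {
        addr.lower()
        for m in messages
        for addr in (m.sender, *m.recipients)
        if not addr.lower().endswith("@" + own_domain)
    }
    return latest, sorted(external)


ME = "me@example.com"  # hypothetical user address
SARAH = "sarah.lin@acme.com"
thread = [  # placeholder dates and senders for the three messages
    Message(SARAH, [ME], datetime(2025, 4, 21, 10, 0)),
    Message(ME, [SARAH], datetime(2025, 4, 21, 15, 30)),
    Message(SARAH, [ME], datetime(2025, 4, 22, 16, 12)),
]
latest, external = gather_context(thread, "example.com")
print(external)  # ['sarah.lin@acme.com']
```

With only one outside participant, Sarah is the only candidate for primary external contact.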

**Step 3 — Resolve contact + deal.**
Looks up `sarah.lin@acme.com` → contact exists (Sarah Lin, Acme Corp). Finds the open deals associated with her: exactly one, "Acme Q2 Expansion." The match is unambiguous.
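
The resolution rule can be sketched as follows, with in-memory data standing in for the HubSpot lookups. The `resolve` helper, the record fields, and the status strings are hypothetical names for illustration only.

```python
def resolve(email, contacts, deals):
    """Return (status, deal). Hypothetical helper and status names."""
    key = email.lower()
    if key not in contacts:
        return "contact_missing", None
    # Keep only open deals that list this contact.
    matches = [d for d in deals if d["open"] and key in d["contacts"]]
    if len(matches) == 1:
        return "resolved", matches[0]  # the happy path
    return ("ambiguous" if matches else "no_open_deal"), None


# Assumption: plain dicts stand in for HubSpot contact and deal records.
contacts = {"sarah.lin@acme.com": {"name": "Sarah Lin", "company": "Acme Corp"}}
deals = [
    {"name": "Acme Q2 Expansion", "open": True, "contacts": ["sarah.lin@acme.com"]},
]

status, deal = resolve("sarah.lin@acme.com", contacts, deals)
print(status, deal["name"])  # resolved Acme Q2 Expansion
```

Returning no deal unless exactly one matches keeps the sketch from guessing when a contact has several open deals.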

**Step 4 — Execute.**
Writes an email activity on Acme Q2 Expansion:
- `hs_email_subject`: Acme Q2 pricing follow-up
- `hs_email_text`: "Sarah confirmed 50 seats at USD 360/seat (USD 18K). Signed SOW coming Friday."
- `hs_timestamp`: yesterday, 4:12pm (when Sarah's latest message was sent)
- Associated contact: Sarah Lin
- Associated deal: Acme Q2 Expansion
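
These fields might be assembled as in the sketch below, which also shows where the USD 18K figure comes from (50 seats × USD 360 = USD 18,000). The three `hs_*` property names come from the list above, and `hs_timestamp` takes ISO-8601 or epoch milliseconds. The `build_activity` helper, the date, and the UTC time zone are placeholders; this is not a complete HubSpot request body, and it leaves out the contact and deal associations.

```python
from datetime import datetime, timezone


def build_activity(subject, summary, sent_at):
    """Hypothetical helper: collect the fields for one email activity."""
    return {
        "properties": {
            "hs_email_subject": subject,
            "hs_email_text": summary,
            # Timestamp encoded as Unix epoch milliseconds.
            "hs_timestamp": int(sent_at.timestamp() * 1000),
        },
    }


seats, price = 50, 360
total = seats * price  # 18000
summary = (
    f"Sarah confirmed {seats} seats at USD {price}/seat "
    f"(USD {total // 1000}K). Signed SOW coming Friday."
)
# Placeholder date and zone standing in for "yesterday, 4:12pm".
sent_at = datetime(2025, 4, 22, 16, 12, tzinfo=timezone.utc)

activity = build_activity("Acme Q2 pricing follow-up", summary, sent_at)
```

A timezone-aware `datetime` matters here: on a naive one, `timestamp()` assumes the machine's local zone, which could shift the activity's time.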

**Step 5 — Approval gate.**
The contact already existed, so no creation announcement is needed. The activity write happens inline, with no separate gate, because the user explicitly asked for it.
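
The contact check in this step can be sketched as a small decision function. The `gate_actions` name and the action string are hypothetical.

```python
def gate_actions(contact_existed):
    """Hypothetical helper: list the extra steps needed around the write."""
    actions = []
    if not contact_existed:
        actions.append("announce_contact_creation")
    return actions


# This scenario: Sarah already exists in HubSpot.
happy_path = gate_actions(contact_existed=True)
print(happy_path)  # []
```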

**Step 6 — Report.**

> Logged email activity to Acme Q2 Expansion:
> *"Sarah confirmed 50 seats at USD 360/seat (USD 18K). Signed SOW coming Friday."*
> Timestamped yesterday 4:12pm. No contact created — Sarah was already on the deal.
> [HubSpot: Acme Q2 Expansion]

## What makes this the happy path

- Single unambiguous deal association — no fuzzy match needed
- Contact already existed — no creation flow
- Thread subject is descriptive, so it is usable as-is for the activity title (`hs_email_subject`)
- Summary focuses on decisions and numbers, not the full thread transcript
