# Gotchas

Edge cases where the `crm-autopilot` skill is most likely to produce bad CRM data. Each entry pairs a Bad example with a Good one.

---

## Gotcha: Creating a duplicate contact when the email is already in HubSpot under a different case

**Why it matters:** HubSpot dedupes on exact email match. `Sarah.Lin@acme.com` and `sarah.lin@acme.com` are treated as distinct, but an owner who already created one will see a silent duplicate appear. That destroys the owner's trust in the skill.

### ✗ Bad

> Searched HubSpot for `Sarah.Lin@acme.com` — no match. Creating new contact: Sarah Lin (Sarah.Lin@acme.com).

New contact is created; owner's existing `sarah.lin@acme.com` contact now has a duplicate.

### ✓ Good

> Searched HubSpot for `sarah.lin@acme.com` (case-insensitive) — no match. Creating new contact: Sarah Lin (sarah.lin@acme.com). Announcing before write.

Always normalize email to lowercase before lookup. Announce the creation so the owner can catch misses.
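
A minimal sketch of normalize-then-lookup, assuming contacts have already been fetched into a list of dicts. The function names, the dict shape, and the action labels are hypothetical and are not part of the HubSpot API.

```python
def normalize_email(raw: str) -> str:
    """Trim whitespace and lowercase so case variants share one key."""
    return raw.strip().lower()


def resolve_contact(raw_email: str, contacts: list[dict]) -> dict:
    """Hypothetical helper: decide what to do, without writing anything."""
    key = normalize_email(raw_email)
    for contact in contacts:
        # Normalize the stored side too, in case it was saved in mixed case.
        if normalize_email(contact["email"]) == key:
            return {"action": "use_existing", "contact": contact}
    # No match: return a plan to announce before any write happens.
    return {"action": "announce_create", "email": key}


# Assumed in-memory stand-in for the owner's existing contacts.
existing = [{"name": "Sarah Lin", "email": "sarah.lin@acme.com"}]
print(resolve_contact("Sarah.Lin@acme.com", existing)["action"])  # use_existing
```

Returning a plan instead of writing directly leaves room for the announcement step.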

---

## Gotcha: Writing the full email thread as the activity body

**Why it matters:** HubSpot activities are meant to be scanned quickly, not kept as a transcript archive. A 12-message thread pasted into the activity body is useless; a three-sentence summary of what was agreed is actionable.

### ✗ Bad

> **Activity body:**
> *From: Sarah Lin — Thu Apr 9…*
> *Hi! Following up on our call, here are the specs we discussed…*
> *[1,200 more words]*

Owner scrolls past it every time.

### ✓ Good

> **Activity body:** Sarah confirmed scope for Q2 expansion — 50 seats, USD 18K ACV, start date June 1. She'll send the signed SOW by Friday. No open questions.

Summary names the decisions, the numbers, and the next step.
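
One way to enforce that shape is to build the body from named fields and reject anything too long. This is a sketch: `build_activity_body`, its parameters, and the 60-word cap are assumptions for illustration, not limits set by HubSpot or the skill.

```python
MAX_WORDS = 60  # Assumed cap; tune to what the owner will actually scan.


def build_activity_body(
    decision: str,
    figures: list[str],
    next_step: str,
    open_questions: list[str],
) -> str:
    """Hypothetical helper: decision, numbers, next step, open questions."""
    first = f"{decision}: {', '.join(figures)}." if figures else f"{decision}."
    if open_questions:
        last = "Open: " + "; ".join(open_questions) + "."
    else:
        last = "No open questions."
    body = " ".join([first, f"{next_step}.", last])
    # A pasted thread exceeds the cap, so fail instead of logging it.
    if len(body.split()) > MAX_WORDS:
        raise ValueError("Activity body is too long; summarize further.")
    return body


summary = build_activity_body(
    "Sarah confirmed scope for Q2 expansion",
    ["50 seats", "USD 18K ACV", "start date June 1"],
    "She'll send the signed SOW by Friday",
    [],
)
print(summary)
```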

---

## Gotcha: Auto-creating a deal when the right one can't be resolved

**Why it matters:** Duplicate deals are very hard to untangle in HubSpot. They split activity history and confuse reporting, and the owner usually notices only weeks later, when a forecast looks wrong.

### ✗ Bad

> No open deal found for Sarah Lin at Acme. Creating new deal: "Acme — new opportunity" and logging the call to it.

Now there is a duplicate Acme deal, and the owner has no idea which one is real.

### ✓ Good

> No open deal found for Sarah Lin at Acme. Which deal should I log this to? Options: (1) Acme Q2 Expansion (closed-won Feb), (2) Acme Renewal 2027 (open). Or do you want to skip logging for now?

Ask. Never create a deal on behalf of the owner.
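
A minimal sketch of deal resolution with no "create" path. It assumes that exactly one open deal on the contact counts as unambiguous and that the company's deals are the fallback candidates; `resolve_deal`, the dict fields, and the action labels are hypothetical.

```python
def resolve_deal(contact_deals: list[dict], company_deals: list[dict]) -> dict:
    """Hypothetical helper: returns 'log' or 'ask', never 'create'."""
    open_deals = [d for d in contact_deals if d["open"]]
    # Assumption: a single open deal on the contact is safe to log against.
    if len(open_deals) == 1:
        return {"action": "log", "deal": open_deals[0]["name"]}
    # Several open deals: offer those. None: offer the company's deals.
    candidates = open_deals or company_deals
    options = [d["name"] for d in candidates] + ["skip"]
    return {"action": "ask", "options": options}


acme_deals = [
    {"name": "Acme Q2 Expansion", "open": False},
    {"name": "Acme Renewal 2027", "open": True},
]
# Sarah has no associated deals, so the owner is asked to choose.
print(resolve_deal([], acme_deals)["action"])  # ask
```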

---

## Gotcha: Resolving against an empty portal

**Why it matters:** A brand-new HubSpot portal returns zero contacts and zero deals, and every resolution step then "fails" in a way that reads like a data problem. The skill starts proposing contacts to create and deals to log against, and the owner ends up with a CRM seeded by a logging run instead of by their own setup.

### ✗ Bad

> No contact found for sarah@acme.com. Creating contact. No open deal found — which deal should I log this to? (none listed)

The portal has nothing in it. There is no deal to pick.

### ✓ Good

> Your CRM has no contacts or deals yet — it looks brand new. I can keep this call log in the spreadsheet CRM until it is populated (on HubSpot, I can also start its own setup). Which?

Check the counts first (Step 3). An empty portal is a setup question, not a resolution problem. Do not use `get_user_details`' `onboarded` flag as the test: a portal full of contacts can still report `onboarded: false`. The flag says whether HubSpot's guided setup ran, not whether there is data.
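
The check can be sketched as a branch on record counts alone. The `snapshot` dict, its count fields, `route_portal`, and the return labels are hypothetical; only the `onboarded` flag comes from `get_user_details`.

```python
def route_portal(snapshot: dict) -> str:
    """Hypothetical helper: pick setup or resolution from record counts."""
    # Deliberately ignores snapshot["onboarded"]: it reflects whether the
    # guided setup ran, not whether the portal holds any data.
    if snapshot["contact_count"] == 0 and snapshot["deal_count"] == 0:
        return "ask_about_setup"
    return "resolve_records"


# Assumed example values for illustration.
populated = {"contact_count": 25, "deal_count": 4, "onboarded": False}
brand_new = {"contact_count": 0, "deal_count": 0, "onboarded": False}
print(route_portal(populated))  # resolve_records
print(route_portal(brand_new))  # ask_about_setup
```

Both snapshots report `onboarded: false`, yet only the empty one is a setup question.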

---

## Gotcha: Proposing a deal stage change based on email language

**Why it matters:** "We're moving forward" in an email doesn't always mean "advance to closed-won." Customers also say it when they're moving forward with an evaluation or a procurement step. Owners have context the skill doesn't, and auto-advancing the stage leaves the pipeline showing progress that may not have happened.

### ✗ Bad

> Email from Sarah says "we're moving forward." Proposing `dealstage` → Closed Won. Writing now.

### ✓ Good

> Flagging: the Apr 18 email from Sarah ("we're moving forward with the Anthropic evaluation") may indicate stage movement. Current stage is "Proposal Sent." Do you want to advance it? I won't change stage without your explicit go-ahead.

Surface the evidence, hold the write.
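
A minimal sketch that separates detection from the write. The phrase list, both function names, and the in-memory `deal` dict are assumptions, and simple phrase matching stands in for however the skill actually reads the email; only `dealstage` comes from the examples.

```python
from typing import Optional

SIGNAL_PHRASES = ("moving forward",)  # Assumed list of stage signals.


def flag_stage_signal(email_text: str, deal: dict) -> Optional[str]:
    """Hypothetical helper: return a question for the owner; never write."""
    lowered = email_text.lower()
    for phrase in SIGNAL_PHRASES:
        if phrase in lowered:
            stage = deal["dealstage"]
            return f'Email says "{phrase}". Stage is "{stage}". Advance it?'
    return None


def apply_stage(deal: dict, new_stage: str, owner_approved: bool) -> dict:
    """Hypothetical helper: change the stage only on explicit approval."""
    if not owner_approved:
        return deal
    return {**deal, "dealstage": new_stage}


deal = {"dealstage": "Proposal Sent"}
print(flag_stage_signal("We're moving forward with the evaluation.", deal))
print(apply_stage(deal, "Closed Won", owner_approved=False)["dealstage"])  # Proposal Sent
```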

---

## Gotcha: Overwriting an owner-set next step during cleanup

**Why it matters:** The owner may have set a next step that reflects context the skill can't see, such as a phone call, a Slack thread, or a private note. Overwriting it because a recent email suggests something different erases real work.

### ✗ Bad

> `hs_next_step` currently says "wait for legal review." Latest email from Sarah says "let's schedule pricing review." Updating `hs_next_step` to "schedule pricing review."

### ✓ Good

> `hs_next_step` currently reads "wait for legal review" (set by you 3 days ago). The Apr 19 email from Sarah suggests a pricing review is also needed. Propose appending or replacing? Current → Proposed: "wait for legal review" → "wait for legal review; then schedule pricing review." Approve?

Show the current value, propose the change explicitly, wait for approval.
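
That sequence can be sketched as two steps: build a proposal, then apply only the option the owner picked. The function names, the `append` / `replace` choice labels, and the in-memory `deal` dict are hypothetical; `hs_next_step` is the property from the examples.

```python
from typing import Optional


def propose_next_step(deal: dict, suggested: str) -> dict:
    """Hypothetical helper: show the current value next to both options."""
    current = deal.get("hs_next_step") or ""
    appended = f"{current}; then {suggested}" if current else suggested
    return {"current": current, "append": appended, "replace": suggested}


def apply_next_step(deal: dict, proposal: dict, choice: Optional[str]) -> dict:
    """Hypothetical helper: anything but an explicit choice is a no-op."""
    if choice not in ("append", "replace"):
        return deal
    return {**deal, "hs_next_step": proposal[choice]}


deal = {"hs_next_step": "wait for legal review"}
proposal = propose_next_step(deal, "schedule pricing review")
print(proposal["append"])  # wait for legal review; then schedule pricing review
```

If the owner does not answer, `choice` stays `None` and their value is left untouched.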
