# HubSpot fields and activity types

This reference lists the HubSpot objects, properties, and activity types the `crm-autopilot` skill reads from and writes to. Only the fields listed here are in scope for this skill; everything else in HubSpot is left untouched.

## Contacts — write

| Field         | Usage                                                                                  |
|---------------|----------------------------------------------------------------------------------------|
| `email`       | Primary identifier for lookup + dedupe. Always set on creation.                        |
| `firstname`   | Set from email signature or calendar invite if available. Leave blank if unknown.      |
| `lastname`    | Set from email signature or calendar invite if available. Leave blank if unknown.      |
| `company`     | Set from the email signature's domain or the calendar organization if available.       |

Do not write any other contact properties. Owner, lifecycle stage, and lead source are user-managed fields; never overwrite them.
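
One way to enforce these rules is an allowlist applied before any create call. This is a minimal sketch: `build_contact_properties` is a hypothetical helper (not a HubSpot API), the sample values are made up, and it assumes "leave blank" means omitting the property from the payload.

```python
from typing import Optional

# The only contact properties this skill may write.
CONTACT_WRITABLE = ("email", "firstname", "lastname", "company")


def build_contact_properties(found: dict[str, Optional[str]]) -> dict[str, str]:
    """Hypothetical helper: keep allowed, non-blank fields and require an email."""
    if not (found.get("email") or "").strip():
        raise ValueError("email must be set when creating a contact")
    props = {}
    for name in CONTACT_WRITABLE:
        value = (found.get(name) or "").strip()
        if value:  # assumption: unknown fields are omitted, not sent as ""
            props[name] = value
    return props


# Made-up input: the unknown last name and the out-of-scope property are dropped.
props = build_contact_properties({
    "email": "dana@example.com",
    "firstname": "Dana",
    "lastname": None,
    "lifecyclestage": "lead",
})
print(props)  # {'email': 'dana@example.com', 'firstname': 'Dana'}
```

Iterating over the allowlist rather than over the input means a user-managed field cannot reach the payload even if the parser extracts it.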

## Contacts — read (for lookup)

| Field                                | Usage                                              |
|--------------------------------------|----------------------------------------------------|
| `email`                              | Search key. Case-insensitive exact match.          |
| `firstname` · `lastname` · `company` | Displayed to the user during ambiguity resolution. |
| `hs_object_id`                       | Used for association with deals and activities.    |
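
The lookup fields above might be combined as follows. This sketch assumes candidate contacts have already been fetched as plain dicts; `find_by_email` and `describe_contact` are hypothetical helpers, and the label format and sample record are illustrative only.

```python
def find_by_email(contacts: list[dict], email: str) -> list[dict]:
    """Hypothetical helper: case-insensitive exact match on `email`."""
    key = email.strip().lower()
    return [c for c in contacts if (c.get("email") or "").lower() == key]


def describe_contact(contact: dict) -> str:
    """Hypothetical helper: label shown to the user when a match is ambiguous."""
    name = " ".join(
        part for part in (contact.get("firstname"), contact.get("lastname")) if part
    )
    label = name or contact["email"]  # assumption: fall back to the email if unnamed
    company = contact.get("company")
    return f"{label} ({company})" if company else label


# Made-up record for illustration.
contacts = [{
    "hs_object_id": "101",
    "email": "Dana@Example.com",
    "firstname": "Dana",
    "lastname": "Lee",
    "company": "Acme",
}]
matches = find_by_email(contacts, "dana@example.com")
print([m["hs_object_id"] for m in matches])  # ['101']
print(describe_contact(matches[0]))          # Dana Lee (Acme)
```

The match ignores case but is otherwise exact, so a partial address such as `dana@example` finds nothing.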

## Deals — read (all cleanup + resolution paths)

| Field                | Usage                                                                        |
|----------------------|------------------------------------------------------------------------------|
| `dealname`           | Displayed to the user; used for fuzzy matching against the email/meeting topic |
| `dealstage`          | Read-only during cleanup; flag discrepancies, never change                   |
| `amount`             | Read during cleanup; flag if a recent email/meeting implies a change         |
| `closedate`          | Read during cleanup; flag if outdated                                        |
| `hs_next_step`       | Read during cleanup; propose updates                                         |
| `hubspot_owner_id`   | Displayed to the user; never changed                                         |
| `notes_last_updated` | Used to detect stale deals. This is HubSpot's "Last Activity Date" on the deal object. Deals have no `hs_lastactivitydate` property; do not look for one |
| Associated contacts  | Used to determine whether recent email/meeting participants are on the deal  |
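
A rough sketch of how these reads could drive deal matching and cleanup flags. The staleness check follows the skill's cleanup checklist: it flags an email thread or calendar event in the last 14 days with one of the deal's contacts that is newer than `notes_last_updated`. The use of `difflib.SequenceMatcher` for fuzzy matching, the `contact_emails` key, and both helper functions are assumptions for illustration. It also assumes the deal is still open and its dates are already parsed into timezone-aware `datetime` values.

```python
from datetime import datetime, timedelta, timezone
from difflib import SequenceMatcher

RECENT_WINDOW = timedelta(days=14)  # from the cleanup checklist


def best_deal_match(dealnames: list[str], topic: str) -> str:
    """Hypothetical helper: return the deal name most similar to the topic."""
    return max(
        dealnames,
        key=lambda name: SequenceMatcher(None, name.lower(), topic.lower()).ratio(),
    )


def cleanup_flags(
    deal: dict, participants: list[str], last_interaction: datetime, now: datetime
) -> list[str]:
    """Hypothetical helper: report issues on an open deal without modifying it."""
    flags = []
    last_activity = deal["notes_last_updated"]
    # `last_interaction` is the latest email or meeting with one of the deal's contacts.
    if now - last_interaction <= RECENT_WINDOW and last_interaction > last_activity:
        flags.append("stale")
    closedate = deal.get("closedate")
    if closedate is not None and closedate < now:
        flags.append("closedate outdated")
    # `contact_emails` is a hypothetical key holding the associated contacts' emails.
    on_deal = {email.lower() for email in deal["contact_emails"]}
    for email in sorted({p.lower() for p in participants} - on_deal):
        flags.append(f"missing contact: {email}")
    return flags


# Made-up deal for illustration.
now = datetime(2025, 3, 1, tzinfo=timezone.utc)
last_interaction = datetime(2025, 2, 25, tzinfo=timezone.utc)
deal = {
    "notes_last_updated": datetime(2025, 1, 1, tzinfo=timezone.utc),
    "closedate": datetime(2025, 2, 15, tzinfo=timezone.utc),
    "contact_emails": ["dana@example.com"],
}
match = best_deal_match(["Acme renewal", "Globex onboarding"], "Re: Acme renewal pricing")
flags = cleanup_flags(deal, ["Dana@example.com", "sam@example.com"], last_interaction, now)
print(match)  # Acme renewal
print(flags)  # ['stale', 'closedate outdated', 'missing contact: sam@example.com']
```

`best_deal_match` always returns some name, so a real flow would likely add a minimum score and ask the user when no deal clears it.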

## Deals — write (cleanup path only, with approval)

| Field           | Rule                                                             |
|-----------------|------------------------------------------------------------------|
| `hs_next_step`  | Propose updates; write only with explicit user approval          |
| `closedate`     | Propose updates; write only with explicit user approval          |
| `amount`        | Propose updates; write only with explicit user approval          |
| Contact association | Propose adding missing deal participants; write only with explicit user approval |

**Never write** `dealstage`, `pipeline`, `hubspot_owner_id`, or any custom property during cleanup. Those are owner-managed.
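
These rules amount to two checks: is the property writable at all, and did the user approve this particular change? A minimal sketch, assuming approval is collected per property; `approved_deal_update` is a hypothetical helper, the values are made up, and contact associations are left out because they are not deal properties.

```python
# The only deal properties the cleanup path may write.
DEAL_WRITABLE = {"hs_next_step", "closedate", "amount"}


def approved_deal_update(proposed: dict[str, str], approved: set[str]) -> dict[str, str]:
    """Hypothetical helper: return only the changes the user explicitly approved."""
    blocked = set(proposed) - DEAL_WRITABLE
    if blocked:
        # Covers dealstage, pipeline, hubspot_owner_id, and any custom property.
        raise ValueError(f"not writable during cleanup: {sorted(blocked)}")
    # assumption: approval is given per property name
    return {name: value for name, value in proposed.items() if name in approved}


update = approved_deal_update(
    {"hs_next_step": "Send revised quote", "amount": "12000"},
    approved={"hs_next_step"},
)
print(update)  # {'hs_next_step': 'Send revised quote'}
```

The allowlist check runs first, so approval cannot unlock an owner-managed property such as `dealstage`.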

## Activities — write

| Activity type                  | Used by        | Fields set                                                               |
|--------------------------------|----------------|--------------------------------------------------------------------------|
| Email engagement (`EMAIL`)     | Email path     | `hs_email_subject` (thread subject), `hs_email_text` (summary, not full thread), `hs_timestamp` (latest message time), associated contact(s) + deal |
| Call engagement (`CALL`)       | Call path      | `hs_call_title` (event title), `hs_call_body` (summary), `hs_call_duration` (from calendar), `hs_timestamp` (event start), associated contact(s) + deal |
| Note (`NOTE`)                  | Cleanup path   | `hs_note_body` (when flagging something for future review that doesn't fit a field update) |

Use HubSpot's standard engagement vocabulary. Do not invent custom activity types.
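
The email and call rows map to property dicts roughly as sketched here. The helper names and sample values are hypothetical, and the sketch assumes `hs_timestamp` is sent as a Unix timestamp in milliseconds and `hs_call_duration` in milliseconds. It builds properties only; associations and the request itself are omitted, and the live API may expect additional properties.

```python
from datetime import datetime, timezone


def to_epoch_ms(moment: datetime) -> str:
    """Hypothetical helper: timezone-aware datetime to Unix milliseconds."""
    return str(int(moment.timestamp() * 1000))


def email_properties(subject: str, summary: str,
                     message_times: list[datetime]) -> dict[str, str]:
    """Hypothetical helper: properties for an EMAIL engagement."""
    return {
        "hs_email_subject": subject,
        "hs_email_text": summary,  # summary only, not the full thread
        "hs_timestamp": to_epoch_ms(max(message_times)),  # latest message time
    }


def call_properties(title: str, summary: str,
                    start: datetime, end: datetime) -> dict[str, str]:
    """Hypothetical helper: properties for a CALL engagement."""
    duration_ms = int((end - start).total_seconds() * 1000)  # assumption: milliseconds
    return {
        "hs_call_title": title,
        "hs_call_body": summary,
        "hs_call_duration": str(duration_ms),
        "hs_timestamp": to_epoch_ms(start),  # event start
    }


# Made-up 30-minute calendar event.
call = call_properties(
    "Renewal check-in",
    "Discussed pricing.",
    start=datetime(2025, 3, 4, 15, 0, tzinfo=timezone.utc),
    end=datetime(2025, 3, 4, 15, 30, tzinfo=timezone.utc),
)
print(call["hs_call_duration"])  # 1800000
```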

## Association rules

- Every activity must be associated with the deal AND with at least one contact.
- If a contact is created on the fly during activity logging, associate it with the deal in the same operation so the activity shows up on both the contact and deal timelines.
- Do not associate a contact with a deal during an activity-logging flow unless the contact actually participated in that email thread or meeting.
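
The three rules above can be sketched as a planning step that runs before anything is written. `plan_associations`, the `just_created` flag, and the output keys are hypothetical, the IDs are made up, and the sketch assumes only participants are attached to the activity itself.

```python
def plan_associations(deal_id: str, contacts: list[dict], participants: list[str]) -> dict:
    """Hypothetical helper: decide which associations to write for one activity."""
    emails = {p.lower() for p in participants}
    # Rule 3: ignore contacts who were not in the thread or meeting.
    involved = [c for c in contacts if c["email"].lower() in emails]
    # Rule 1: an activity needs a deal and at least one contact.
    if not deal_id or not involved:
        raise ValueError("activity needs a deal and at least one contact")
    return {
        "activity_deal": deal_id,
        # assumption: only participants are attached to the activity
        "activity_contacts": [c["hs_object_id"] for c in involved],
        # Rule 2: link new contacts to the deal (`just_created` is a hypothetical flag).
        "link_to_deal": [c["hs_object_id"] for c in involved if c.get("just_created")],
    }


plan = plan_associations(
    "9001",
    [
        {"hs_object_id": "101", "email": "dana@example.com"},
        {"hs_object_id": "102", "email": "sam@example.com", "just_created": True},
        {"hs_object_id": "103", "email": "lee@example.com"},  # not a participant
    ],
    participants=["Dana@example.com", "sam@example.com"],
)
print(plan["activity_contacts"])  # ['101', '102']
print(plan["link_to_deal"])       # ['102']
```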
