# The Lightweight CRM

For owners with no CRM at all, which is a large share of this segment. Telling them to go buy HubSpot is not an answer, and without an alternative this is the point where the skill stops being useful.

Build them one in a spreadsheet or Notion and maintain it exactly the same way.

---

## Where it lives

**Google Sheets or Excel:** the default. Every owner can open it, share it, and take it with them.

**Notion:** when they already use it. Better for notes, worse for anything numeric.

**Monday.com:** when they already use it, and the strongest of these three. Board items act as records, columns can be updated individually, and the contact timeline already holds emails, calls, meetings, and notes. Both reading and writing work. If the owner is in Monday.com daily, maintaining their boards beats building a sheet they will forget to open.

**A local file:** when nothing is connected. Still works.

Ask once where it should live, then stop asking.

---

## Structure

Four tabs. Resist adding more tabs or columns: every extra field goes stale and makes the sheet feel like homework.
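
A minimal sketch of the setup for the local-file case, assuming one CSV per data tab. The column names come from the tables in this section; the file names and the `create_crm` helper are hypothetical. The Queue gets no file because it is a view over Deals.

```python
import csv
from pathlib import Path

# Assumption: one CSV per data tab, with these hypothetical file names.
TABS = {
    "contacts.csv": ["Name", "Company", "Email", "Phone", "Role",
                     "First seen", "Last contact", "Notes"],
    "deals.csv": ["Deal", "Company", "Contact", "Value", "Stage", "Next step",
                  "Next step date", "Last activity", "Source", "Notes"],
    "activity.csv": ["Date", "Type", "Contact", "Deal", "Summary", "Next step set"],
}


def create_crm(folder):
    """Hypothetical helper: write header rows and return the files created."""
    folder = Path(folder)
    folder.mkdir(parents=True, exist_ok=True)
    created = []
    for name, columns in TABS.items():
        path = folder / name
        if path.exists():
            continue  # never overwrite a tab that already exists
        with path.open("w", newline="", encoding="utf-8") as f:
            csv.writer(f).writerow(columns)
        created.append(name)
    return created
```

Skipping existing files makes setup safe to run twice.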

### Contacts

| Column | Notes |
|---|---|
| Name | |
| Company | |
| Email | |
| Phone | |
| Role | |
| First seen | Date |
| Last contact | Auto-updated on every logged activity |
| Notes | |

### Deals

| Column | Notes |
|---|---|
| Deal | Short name the owner recognizes |
| Company | |
| Contact | |
| Value | |
| Stage | Keep it to four: New, Quoted, Won, Lost |
| Next step | The single most important column |
| Next step date | |
| Last activity | Auto-updated |
| Source | How they found the business |
| Notes | |

**Four stages, not eight.** Owners without a CRM do not need a pipeline taxonomy; they need to know what to do next. More stages mean more records sitting in the wrong one.
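
One way to hold the line at four is to reject anything else before it reaches the sheet. A minimal sketch; the `normalize_stage` helper and its handling of case and spacing are assumptions.

```python
STAGES = ("New", "Quoted", "Won", "Lost")


def normalize_stage(value):
    """Hypothetical helper: return one of the four stages or raise ValueError."""
    # Assumption: stray spaces and casing are typing noise, not new stages.
    cleaned = value.strip().capitalize()
    if cleaned not in STAGES:
        raise ValueError(f"Unknown stage {value!r}; use one of {', '.join(STAGES)}")
    return cleaned


print(normalize_stage(" quoted "))  # Quoted
```

Raising an error instead of mapping to the nearest stage keeps the choice with the owner.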

### Activity

| Column | Notes |
|---|---|
| Date | When it happened, not when it was logged |
| Type | Email, call, meeting, note |
| Contact | |
| Deal | |
| Summary | Three to five lines |
| Next step set | Yes or no |

Append only. Never edit history: this tab is the record the owner relies on when they cannot remember what was agreed.
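
A minimal sketch of append-only logging, assuming the tab is a CSV file with ISO dates. The `log_activity` helper and its parameters are hypothetical. The caller passes the date the activity happened, so a late entry still carries the right date.

```python
import csv
from pathlib import Path

COLUMNS = ["Date", "Type", "Contact", "Deal", "Summary", "Next step set"]
TYPES = {"Email", "Call", "Meeting", "Note"}


def log_activity(path, happened_on, kind, contact, deal, summary, next_step_set):
    """Hypothetical helper: add one row without touching earlier rows."""
    if kind not in TYPES:
        raise ValueError(f"Unknown activity type: {kind!r}")
    path = Path(path)
    needs_header = not path.exists() or path.stat().st_size == 0
    # Mode "a" only writes at the end of the file, so history stays intact.
    with path.open("a", newline="", encoding="utf-8") as f:
        writer = csv.writer(f)
        if needs_header:
            writer.writerow(COLUMNS)
        # Assumption: happened_on is a datetime.date, stored as YYYY-MM-DD.
        writer.writerow([happened_on.isoformat(), kind, contact, deal, summary,
                         "Yes" if next_step_set else "No"])
```

Under this approach, a mistake is best corrected by appending a note rather than rewriting the earlier row.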

### Queue

A filtered view of Deals, not a fourth data set: every open deal (New or Quoted) that has no next step or has a next-step date in the past. This is the tab the owner actually opens.
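
The filter can be sketched as follows, assuming rows are dictionaries keyed by column name, dates are ISO strings, and "open" means New or Quoted. The `build_queue` helper and the sample deals are hypothetical.

```python
from datetime import date

OPEN_STAGES = {"New", "Quoted"}  # assumption: Won and Lost are closed


def build_queue(deals, today):
    """Hypothetical helper: return open deals that need attention."""
    queue = []
    for deal in deals:
        if deal["Stage"] not in OPEN_STAGES:
            continue
        no_step = not deal["Next step"].strip()
        due = deal["Next step date"].strip()
        # A step due today is not yet in the past.
        overdue = bool(due) and date.fromisoformat(due) < today
        if no_step or overdue:
            queue.append(deal)
    return queue


# Hypothetical sample rows.
deals = [
    {"Deal": "Roof", "Stage": "New", "Next step": "", "Next step date": ""},
    {"Deal": "Deck", "Stage": "Quoted", "Next step": "Call", "Next step date": "2024-05-01"},
    {"Deal": "Fence", "Stage": "Quoted", "Next step": "Call", "Next step date": "2024-05-20"},
    {"Deal": "Shed", "Stage": "Won", "Next step": "", "Next step date": ""},
]
print([d["Deal"] for d in build_queue(deals, date(2024, 5, 10))])  # ['Roof', 'Deck']
```

A deal with a next step but no date does not match either condition, so it stays out of the queue under this rule.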

---

## Maintaining it

Identical to the HubSpot path. Same modes, same approval gates, same rules.

- Log activity from email, calendar, and transcripts
- Update Last contact and Last activity automatically
- Propose field changes; never write Stage or Value without approval
- Draft follow-ups on quiet deals
- Keep the queue current
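
The split between automatic updates and approved ones can be sketched as below, assuming ISO date strings and assuming every non-automatic field waits for approval. The helper names and the pending list are hypothetical.

```python
AUTO_FIELDS = {"Last contact", "Last activity"}


def request_change(row, field, value, pending):
    """Hypothetical helper: write date fields now, queue the rest for approval."""
    if field in AUTO_FIELDS:
        # Assumption: ISO dates, which sort correctly as strings. Keeping the
        # later one stops a backdated activity from moving the date backward.
        row[field] = max(row.get(field, ""), value)
    else:
        pending.append((row, field, value))


def resolve_pending(pending, is_approved):
    """Hypothetical helper: apply approved proposals and discard the others."""
    for row, field, value in pending:
        if is_approved(row, field, value):
            row[field] = value
    pending.clear()


# Hypothetical sample row.
deal = {"Stage": "New", "Last activity": "2024-05-01"}
pending = []
request_change(deal, "Last activity", "2024-05-08", pending)  # written immediately
request_change(deal, "Stage", "Quoted", pending)              # held for the owner
print(deal["Stage"], deal["Last activity"])  # New 2024-05-08
```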

The only real difference is that resolving a contact means matching a row rather than searching an API. Match on email address first, then on name and company together. When the match is ambiguous, ask rather than guess: a wrongly merged row is harder to unpick in a spreadsheet than in a CRM.
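
A minimal sketch of that matching order. The `resolve_contact` helper, its status labels, and case-insensitive comparison are assumptions, as is treating a name-and-company match with a conflicting email as ambiguous.

```python
def norm(value):
    """Assumption: case and surrounding spaces do not distinguish contacts."""
    return (value or "").strip().casefold()


def resolve_contact(rows, email, name, company):
    """Hypothetical helper: return ("match" | "ask" | "new", candidate rows)."""
    # Email first. A blank email must never match another blank email.
    if norm(email):
        hits = [r for r in rows if norm(r["Email"]) == norm(email)]
        if hits:
            return ("match" if len(hits) == 1 else "ask", hits)

    # Then name and company together.
    hits = [r for r in rows
            if norm(r["Name"]) == norm(name) and norm(r["Company"]) == norm(company)]
    if not hits:
        return ("new", [])
    if len(hits) > 1:
        return ("ask", hits)
    # Assumption: a different email already on file may mean a different person.
    if norm(email) and norm(hits[0]["Email"]):
        return ("ask", hits)
    return ("match", hits)
```

Returning the candidate rows with `"ask"` lets the question to the owner name the specific rows in doubt.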

---

## Introducing it

Do not present this as a downgrade. For most of these owners it is the first time their pipeline has existed anywhere but their head.

```
You don't have a CRM connected, so I'll build you one in Sheets. Four tabs —
contacts, deals, activity, and a queue of what needs a next step.

It's not a toy. I'll keep it current the same way I would HubSpot: log your
calls and emails automatically, draft follow-ups when a deal goes quiet, and
flag anything with no next step. And it exports cleanly if you ever move to
a real CRM.
```

The last sentence matters. Owners avoid spreadsheet systems because they fear being stuck in one.

---

## When to suggest they upgrade

Only when the data says so, and only once:

- They have more than about 150 open deals
- More than one person needs to edit at the same time
- They start asking for reporting the sheet cannot do

```
You're at 180 open deals and Teri's editing this too. That's about where a
spreadsheet starts costing you more than it saves. Worth a look at HubSpot —
everything here exports straight in.
```

Say it once and do not repeat it. An owner who has decided against a CRM usually has a reason, and nagging is how a useful skill becomes an annoying one.
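
A minimal sketch of the rule, assuming any one trigger is enough and that a stored flag records whether the suggestion was already made. The function, its parameters, and the `upgrade_suggested` key are hypothetical.

```python
OPEN_DEAL_LIMIT = 150  # a rough threshold, not a hard cutoff


def should_suggest_upgrade(state, open_deals, concurrent_editors, needs_reporting):
    """Hypothetical helper: return True at most once for a given state."""
    if state.get("upgrade_suggested"):
        return False
    # Assumption: any single trigger is enough.
    triggered = (open_deals > OPEN_DEAL_LIMIT
                 or concurrent_editors > 1
                 or needs_reporting)
    if triggered:
        # Hypothetical flag; it must be persisted between sessions to hold.
        state["upgrade_suggested"] = True
    return bool(triggered)


state = {}
print(should_suggest_upgrade(state, 180, 2, False))  # True
print(should_suggest_upgrade(state, 200, 2, False))  # False
```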
