# Salesforce objects, fields, and activity types

The Salesforce objects and fields the `crm-autopilot` skill reads and writes,
and how it reaches them. Only the fields listed here are in scope; everything
else in the org is left alone.

**Source of these names.** Standard-object API names, plus the Headless 360
tool contract Salesforce published. If an operation name returned by
`discover` disagrees with this file, the returned name takes precedence.

---

## How the connector works

Salesforce is reached through the Headless 360 server, which the owner adds
as a custom connector (the server has a per-org address and its own OAuth
client, so it is not in the plugin manifest). It exposes four tools, and every
step in this skill follows the same three-part flow:

1. `discover`: say what you need in plain words ("find a contact by email",
   "open opportunities with no recent activity", "log a completed call").
   It returns ranked operations.
2. `describe`: call it on the operation you pick. Read that operation's
   parameters and any ordered steps before running it. Never skip this:
   parameter names come from the operation, not from this file.
3. `dispatch_readonly` for any read; `dispatch` only for the one write the
   owner approved. `dispatch` runs as the signed-in user with that user's
   access, and there is no delete operation, which matches this skill's
   first gate.

Shape notes are in `../../../shared/connector-call-shapes.md`.

---

## Contacts — write (`Contact`)

| Field | Usage |
|---|---|
| `Email` | Primary identifier for lookup and dedupe. Always set on creation. |
| `FirstName` | From the email signature or calendar invite if available. |
| `LastName` | Required by Salesforce. From the signature or invite; if unknown, ask before creating the contact. Never invent one. |
| `AccountId` | Set only when the company is unambiguous (an existing Account matching the email domain). Otherwise leave blank and say so. |

Do not write any other contact field. `OwnerId`, `LeadSource`, and any custom
field are user-managed.
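
A minimal sketch of these rules as a payload builder. The field names come
from the table; `contact_payload`, its parameters, and the sample values are
hypothetical, and it assumes the Accounts matching the email domain were
already looked up.

```python
from typing import Optional, Sequence


def contact_payload(email: str, last_name: Optional[str],
                    first_name: Optional[str] = None,
                    matching_account_ids: Sequence[str] = ()) -> dict:
    """Hypothetical helper: build the only Contact fields the skill may write."""
    if not email:
        raise ValueError("Email is always set on creation")
    if not last_name:
        raise ValueError("LastName unknown: ask the owner before creating")
    payload = {"Email": email, "LastName": last_name}
    if first_name:
        payload["FirstName"] = first_name
    # Zero or several matching Accounts is ambiguous, so AccountId stays blank.
    if len(matching_account_ids) == 1:
        payload["AccountId"] = matching_account_ids[0]
    return payload


# Sample values are placeholders, not real record Ids.
print(contact_payload("ana@example.com", "Silva", "Ana", ["acct-1", "acct-2"]))
# {'Email': 'ana@example.com', 'LastName': 'Silva', 'FirstName': 'Ana'}
```

Building the payload from a fixed set of keys means `OwnerId`, `LeadSource`,
and custom fields cannot slip into a write.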

## Contacts — read (for lookup)

| Field | Usage |
|---|---|
| `Email` | Search key. Salesforce email matching is case-insensitive. |
| `FirstName` · `LastName` · `Account.Name` | Shown to the owner during ambiguity resolution. |
| `Id` | The `WhoId` on any activity logged against this person. |

A person may exist as a `Lead` rather than a `Contact` (unconverted). Search
both by email, with `IsConverted = false` on the Lead side — a converted lead's
row persists and would otherwise match beside the Contact it became. A match
on an unconverted `Lead` is reported as a lead, and the activity is
logged with `WhoId` = the lead's `Id` **and no `WhatId`** — Salesforce
rejects an activity that names a Lead and an Opportunity together. Say the
deal is unset and that it attaches once the lead is converted.
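
A minimal sketch of the two lookups, assuming the chosen read operation
accepts a SOQL string (check with `describe`). `soql_quote` and
`lookup_queries` are hypothetical helpers.

```python
def soql_quote(value: str) -> str:
    """Hypothetical helper: quote a SOQL string literal."""
    # Escape backslashes first so the quote escapes are not doubled.
    escaped = value.replace("\\", "\\\\").replace("'", "\\'")
    return f"'{escaped}'"


def lookup_queries(email: str) -> tuple:
    """Hypothetical helper: return the Contact query and the Lead query."""
    literal = soql_quote(email)
    contact = ("SELECT Id, FirstName, LastName, Account.Name "
               f"FROM Contact WHERE Email = {literal}")
    # The filter keeps a converted lead from matching beside its Contact.
    lead = ("SELECT Id, FirstName, LastName "
            f"FROM Lead WHERE Email = {literal} AND IsConverted = false")
    return contact, lead


for query in lookup_queries("o'neil@example.com"):
    print(query)
```

The quoting matters because an apostrophe is legal in an email address and
would otherwise end the SOQL literal early.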

## Opportunities — read (all cleanup and resolution paths)

| Field | Usage |
|---|---|
| `Name` | Shown to the owner; fuzzy-matched against the email subject or meeting title |
| `StageName` | Read-only during cleanup; flag discrepancies, never change it |
| `Amount` | Read during cleanup; flag if a recent email or meeting implies a change |
| `CloseDate` | Read during cleanup; flag if in the past on an open opportunity |
| `NextStep` | Read, and propose updates during cleanup |
| `OwnerId` → `Owner.Name` | Shown to the owner; never changed |
| `IsClosed` | Open-pipeline filter |
| `LastActivityDate` | Stale-deal detection. Set by completed Tasks and Events; **null on a record that has never had an activity logged**. Treat null as the quietest deal, not as "no data" |
| `OpportunityContactRoles` (subquery) | Whether the email or meeting participants are on the opportunity. A child object, not a column: `SELECT Id, (SELECT ContactId, Role FROM OpportunityContactRoles) FROM Opportunity WHERE Id = ...` |
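
A minimal sketch of the `LastActivityDate` and `CloseDate` checks, assuming
records arrive as dicts with dates as `YYYY-MM-DD` strings. The function names
and sample deals are hypothetical.

```python
from datetime import date


def quietest_first(opportunities: list) -> list:
    """Hypothetical helper: open deals, least recently active first."""
    def last_touch(opp: dict) -> date:
        raw = opp.get("LastActivityDate")
        # Null means never touched, so it sorts ahead of every real date.
        return date.fromisoformat(raw) if raw else date.min

    return sorted((o for o in opportunities if not o["IsClosed"]), key=last_touch)


def close_date_overdue(opp: dict, today: date) -> bool:
    """Hypothetical helper: open opportunity whose CloseDate has passed."""
    return not opp["IsClosed"] and date.fromisoformat(opp["CloseDate"]) < today


# Placeholder records; the date format is an assumption.
deals = [
    {"Name": "A", "IsClosed": False, "LastActivityDate": "2024-05-01", "CloseDate": "2024-04-30"},
    {"Name": "B", "IsClosed": False, "LastActivityDate": None, "CloseDate": "2024-09-30"},
    {"Name": "C", "IsClosed": True, "LastActivityDate": "2023-01-01", "CloseDate": "2023-02-01"},
]
print([d["Name"] for d in quietest_first(deals)])  # ['B', 'A']
```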

## Opportunities — write (cleanup path only, with approval)

| Field | Rule |
|---|---|
| `NextStep` | Proposed from the extracted next step; written only on approval |
| `CloseDate` | Proposed when the evidence names a date; written only on approval |
| `StageName`, `Amount` | **Never written by this skill.** Flag and defer to the owner; stage drives the forecast the owner reports to other people |

Never create an Opportunity unprompted. Never close one.
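
A minimal sketch of these write rules as an allow-list. The field names come
from the table; `split_changes`, per-field approval, and the sample values are
assumptions for illustration.

```python
WRITABLE_ON_APPROVAL = {"NextStep", "CloseDate"}
FLAG_ONLY = {"StageName", "Amount"}


def split_changes(proposed: dict, approved_fields: set) -> tuple:
    """Hypothetical helper: return (fields to write, fields to flag)."""
    out_of_scope = set(proposed) - WRITABLE_ON_APPROVAL - FLAG_ONLY
    if out_of_scope:
        raise ValueError(f"out of scope: {sorted(out_of_scope)}")
    # Assumption: the owner approves each field separately.
    to_write = {f: v for f, v in proposed.items()
                if f in WRITABLE_ON_APPROVAL and f in approved_fields}
    # Flag-only fields are never written, even when listed as approved.
    to_flag = {f: v for f, v in proposed.items() if f in FLAG_ONLY}
    return to_write, to_flag


write, flag = split_changes(
    {"NextStep": "Send quote", "CloseDate": "2024-09-30", "Amount": 1200},
    approved_fields={"NextStep", "Amount"},
)
print(write)  # {'NextStep': 'Send quote'}
print(flag)   # {'Amount': 1200}
```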

## Activities — write

| Activity | Object | Fields |
|---|---|---|
| Call | `Task` | `Subject`, `Description` (the summary, never the transcript), `ActivityDate` (the real date), `Status` = Completed, `TaskSubtype` = Call, `WhoId` (contact or lead), `WhatId` (opportunity) |
| Email | `Task` | Same as Call, with `TaskSubtype` = Email |
| Meeting | `Event` | `Subject`, `Description`, `StartDateTime` and `EndDateTime` (the real times), `WhoId`, `WhatId` |

`WhoId` takes a Contact or Lead `Id`; `WhatId` takes an Opportunity or Account
`Id`. Either may stand alone: a deal-only activity (`WhatId` set, no `WhoId`) is
valid, and so is a contact-only one. The single constraint is that a Lead
`WhoId` requires an empty `WhatId`. An activity with neither is orphaned and
invisible from the deal; if the deal cannot be resolved, log against the
contact and say the deal is unset.
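
A minimal sketch of the `WhoId`/`WhatId` rules and a completed `Task`. The
field names come from the table; the helper names, the `who_is_lead` flag, and
the sample Ids are hypothetical, and it assumes the org keeps the standard
`Completed` status value.

```python
from datetime import date
from typing import Optional


def activity_links(who_id: Optional[str], who_is_lead: bool,
                   what_id: Optional[str]) -> dict:
    """Hypothetical helper: the WhoId/WhatId pair that is safe to write."""
    links = {}
    if who_id:
        links["WhoId"] = who_id
    # A Lead WhoId requires an empty WhatId, so the deal is left unset.
    if what_id and not (who_id and who_is_lead):
        links["WhatId"] = what_id
    if not links:
        raise ValueError("activity would be orphaned: no WhoId and no WhatId")
    return links


def completed_task(subtype: str, subject: str, summary: str,
                   happened_on: date, links: dict) -> dict:
    """Hypothetical helper: Task fields for a logged call or email."""
    return {
        "Subject": subject,
        "Description": summary,  # the summary, never the transcript
        "ActivityDate": happened_on.isoformat(),  # the real date
        "Status": "Completed",  # assumption: standard picklist value
        "TaskSubtype": subtype,  # "Call" or "Email"
        **links,
    }


# Placeholder Ids.
task = completed_task("Call", "Pricing call", "Asked for a quote.",
                      date(2024, 5, 1), activity_links("lead-1", True, "opp-1"))
print("WhatId" in task)  # False
```

A missing `WhatId` in the result is the cue to tell the owner the deal is
unset.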

## Association rules

- A contact joins an opportunity through `OpportunityContactRole`. If a
  participant is on the email or meeting but not on the opportunity, propose
  adding them; never add them silently.
- A contact's company is `AccountId`. If the email domain matches exactly one
  Account, propose it; if it matches none or several, leave it blank and say
  so.
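
A minimal sketch of the first rule, assuming participants were already
resolved to Contact Ids and the role rows carry `ContactId` as in the
`OpportunityContactRoles` subquery. `roles_to_propose` and the sample Ids are
hypothetical.

```python
def roles_to_propose(participant_contact_ids: list, role_rows: list) -> list:
    """Hypothetical helper: participants not yet on the opportunity."""
    on_deal = {row["ContactId"] for row in role_rows}
    # dict.fromkeys drops repeats while keeping first-seen order.
    return [cid for cid in dict.fromkeys(participant_contact_ids)
            if cid not in on_deal]


# Placeholder Ids and role value.
rows = [{"ContactId": "c1", "Role": "Decision Maker"}]
print(roles_to_propose(["c1", "c2", "c2"], rows))  # ['c2']
```

The result is a list to show the owner; nothing is written until they approve.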

---

## What the Salesforce path cannot do here

- **Delete.** No delete operation exists, and the skill does not need one.
- **Arbitrary joins in one read.** SOQL covers parent lookups (contact →
  account, opportunity → account) and one level of child subquery (an
  opportunity's contact roles); anything wider is two reads, and the report
  says so.
- **Bypass the user's own access.** `dispatch` runs as the signed-in owner.
  A field they cannot edit in Salesforce cannot be edited from here either,
  and the error is reported as an access limit, not as a plugin failure.
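
A minimal sketch of a lookup split into two reads: the first returns an
opportunity's contact roles, the second fetches Tasks logged against those
contacts. This example lookup, `second_read`, and the sample Ids are
hypothetical, and it assumes the read operation accepts a SOQL string.

```python
from typing import Optional


def second_read(role_rows: list) -> Optional[str]:
    """Hypothetical helper: build read two from the rows of read one."""
    contact_ids = sorted({row["ContactId"] for row in role_rows})
    if not contact_ids:
        return None  # nothing to look up, so skip the second read
    # Assumption: Ids came from Salesforce and contain no quote characters.
    id_list = ", ".join(f"'{cid}'" for cid in contact_ids)
    return ("SELECT Id, WhoId, Subject, ActivityDate FROM Task "
            f"WHERE WhoId IN ({id_list})")


# Placeholder rows standing in for the OpportunityContactRoles subquery.
print(second_read([{"ContactId": "c2"}, {"ContactId": "c1"}]))
```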
