# Standing Mode

Standing mode is the scheduled sweep. It turns the skill from a tool the owner has to remember to use into one that keeps the CRM current on its own.

---

## What a run does

1. Pull everything since the last run: sent and received mail with external contacts, completed calendar events, and new call transcripts
2. Resolve each item to a contact and a deal
3. Log the activity
4. Extract structured fields and propose CRM updates from them
5. Find deals that have gone quiet and draft the next touch
6. Refresh the next-step queue
7. Report what needs the owner

Record the run timestamp so the next sweep knows where to start. Logging the same meeting twice is a visible error, and it clutters the record the owner relies on.
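
One way to avoid double-logging is to pair the timestamp with a set of keys already logged. This is a minimal sketch, assuming each source exposes a stable ID and a time the item became available; `Activity`, `select_new`, and the field names are hypothetical.

```python
from dataclasses import dataclass
from datetime import datetime


@dataclass(frozen=True)
class Activity:
    # Hypothetical record shape, not a real CRM or mail API object.
    source: str             # e.g. "email", "calendar", "transcript"
    source_id: str          # assumed stable ID from the source system
    available_at: datetime  # when the item became available to pull


def select_new(activities, last_run, logged_keys):
    """Return items from last_run onward whose key has not been logged yet."""
    seen = set(logged_keys)  # copy, so the caller's set is left unchanged
    fresh = []
    for item in sorted(activities, key=lambda a: a.available_at):
        key = (item.source, item.source_id)
        # Skip anything older than the last run or already logged.
        if item.available_at < last_run or key in seen:
            continue
        seen.add(key)  # also drops duplicates within this batch
        fresh.append(item)
    return fresh
```

The timestamp narrows what gets pulled and the key check catches overlap at the boundary. The key does not catch one meeting that arrives as both a calendar event and a transcript, so that match would need its own step.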

---

## Extracting from a call transcript

Call transcripts are the highest-value input to this skill. A recorded sales call contains everything the owner would otherwise type from memory, badly, three days later.

Pull these:

| Field | What to look for |
|---|---|
| Next step | What was agreed, and by when. Usually said in the last two minutes |
| Owner of the next step | Whether it's on the owner or the customer |
| Budget signal | Any number mentioned, even in passing |
| Timeline | Dates, seasons, "before the end of the quarter" |
| Objection | What they pushed back on. Often the most useful field |
| Other people | Anyone named who wasn't on the call. Usually a decision-maker |
| Competitor mentioned | Who else they're talking to |

**Quote the objection verbatim.** A paraphrase loses the thing that made it useful. "It's not the price, it's that we'd have to shut down the floor for two days" is a specific problem the owner can solve. "Had concerns about implementation" is not.
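
A quote can be checked against the transcript before it is saved. This rough sketch assumes the transcript is plain text and that differences in case, line wrapping, and curly apostrophes don't count; `is_verbatim` is a hypothetical helper.

```python
def _normalize(text):
    # Assumption: case, whitespace runs, and curly apostrophes are not meaningful.
    text = text.replace("\u2019", "'").lower()
    return " ".join(text.split())


def is_verbatim(quote, transcript):
    """True if the quote appears as a contiguous passage in the transcript."""
    needle = _normalize(quote)
    # An empty string is a substring of everything, so reject it explicitly.
    return bool(needle) and needle in _normalize(transcript)
```

If the check fails, the "quote" is probably a paraphrase and is worth re-extracting.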

Write the summary in three to five lines. The transcript stays available; the summary is what gets read.

```
Call summary — Ridgeline, Jul 27, 34 min

Dana confirmed all six buildings, wants one plan not per-building. Budget
signal: "we paid around 8 last time" (that was 2 units, not 6).

Objection, her words: "the part I can't sell upstairs is another vendor
changeover — last one was a mess."

Next step: Ray sends the proposal by Wed. Dana loops in Priya (facilities
director, wasn't on the call) before they decide.
```

Everything in that summary either changes what the owner does next or explains why the deal might not close.

---

## Finding quiet deals

A deal is quiet when it has had no activity for 14 or more days, or when its close date has passed and it's still open.

Rank by what's at stake: value first, then how long the deal has been silent. Keep the list short, because an owner will act on three quiet deals and ignore a list of twenty.
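
The quiet test and the ranking can be sketched as follows. The `Deal` fields and function names are hypothetical, and two details are assumptions: closed deals are never quiet, and the list is capped at three by default.

```python
from dataclasses import dataclass
from datetime import date
from typing import Optional

QUIET_DAYS = 14


@dataclass
class Deal:
    # Hypothetical fields; map them to whatever the CRM calls them.
    name: str
    value: float
    last_activity: date
    close_date: Optional[date] = None
    is_open: bool = True


def is_quiet(deal, today):
    if not deal.is_open:  # assumption: closed deals are never quiet
        return False
    silent = (today - deal.last_activity).days >= QUIET_DAYS
    overdue = deal.close_date is not None and deal.close_date < today
    return silent or overdue


def top_quiet(deals, today, limit=3):  # limit of 3 is an assumed default
    quiet = [d for d in deals if is_quiet(d, today)]
    # Highest value first; on ties, the oldest last activity comes first.
    quiet.sort(key=lambda d: (-d.value, d.last_activity))
    return quiet[:limit]
```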

**Draft the next touch, don't just flag it.** A flag creates work. A draft removes it.

Ground each draft in what actually happened last: the last exchange, what was promised, what was left open. "Following up on our conversation" is the generic version and it converts poorly. "You were going to check with Priya on the changeover timing — any word?" is a real message.

Read [the shared voice profile](../../../shared/voice-profile.md) so drafts sound like the owner. Every draft waits for the owner's approval before it goes out.

---

## The next-step queue

Every open deal needs three things: an owner, a next action, and a date. Deals missing any of them are the ones that quietly die.

Surfacing those deals is most of the value in a standing run:

```
No next step set — these are the ones that go quiet:
  Fairmount Commercial   USD 9,400   last activity Jul 11
  Delta Park             USD 22,000  last activity Jul 19
```

Two lines, and the owner can fix both in a minute.
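
Finding these deals is a completeness check on the three fields. A minimal sketch, assuming deals arrive as dicts; the key names and `missing_next_step` are hypothetical.

```python
# Hypothetical key names for owner, next action, and date.
REQUIRED = ("owner", "next_action", "next_date")


def missing_next_step(deals):
    """Map each open deal's name to the required fields it lacks."""
    gaps = {}
    for deal in deals:
        if not deal.get("is_open"):
            continue
        # Absent keys, None, and empty strings all count as missing.
        missing = [field for field in REQUIRED if not deal.get(field)]
        if missing:
            gaps[deal["name"]] = missing
    return gaps
```

Returning the missing fields, not just the deal name, lets the report ask for exactly what is needed.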

---

## The standing-run report

Lead with what needs the owner. Never open with a list of everything logged: it reads as noise and trains the owner to skip the report.

```
## CRM — since Monday

### Needs you

  3 follow-ups drafted on quiet deals — Ridgeline, Corwin & Bay, Delta Park.
  Review and send?

  Fairmount close date passed Jul 18 and it's still open. Push the date, or
  mark it lost?

### Logged automatically

  11 emails · 4 meetings · 2 call transcripts across 9 deals

### Proposed field updates

  Ridgeline    next step: proposal by Wed (from Thursday's call)
  Corwin & Bay budget: ~USD 9,400 mentioned (from Tuesday's email)

### No next step set

  Fairmount USD 9,400 · Delta Park USD 22,000
```

The owner reads the first section and acts. Everything below it is there for when they want to check.
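
Fixing the section order in one place keeps "Needs you" on top regardless of the order a run produces its results. This is a sketch under two assumptions: empty sections are dropped, and entries arrive as ready-to-print strings. `render_report` is a hypothetical name.

```python
SECTION_ORDER = (
    "Needs you",
    "Logged automatically",
    "Proposed field updates",
    "No next step set",
)


def render_report(title, sections):
    """Render sections in SECTION_ORDER, ignoring the dict's own order."""
    unknown = set(sections) - set(SECTION_ORDER)
    if unknown:
        # Fail loudly rather than silently dropping a mistyped section.
        raise ValueError(f"unknown sections: {sorted(unknown)}")
    lines = [f"## {title}"]
    for name in SECTION_ORDER:
        entries = sections.get(name)
        if not entries:  # assumption: empty sections are omitted
            continue
        lines += ["", f"### {name}", ""]
        lines += [f"  {entry}" for entry in entries]
    return "\n".join(lines)
```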

---

## Cadence

Daily is usually too often. There isn't enough new activity, and the report becomes noise the owner stops opening.

Twice a week or weekly fits most businesses. Match the cadence to how often the owner actually talks to customers.

Ask once at setup, then leave it alone:

```
Weekly on Monday, or twice a week? Weekly works for most people — daily
ends up being a lot of empty reports.
```

---

## What standing mode must never do on its own

- Change a deal stage. Stages drive forecasts the owner reports to other people.
- Close a deal or mark it lost.
- Create a deal.
- Send a follow-up.
- Delete anything.

Everything on that list gets proposed and waits. The point of a standing run is that the owner can ignore it for a week without anything irreversible happening.
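
One way to enforce this is an allowlist: only actions known to be safe run unattended, and everything else is queued as a proposal. A minimal sketch, in which the action names, the contents of the allowlist, and `route` are all hypothetical.

```python
# Hypothetical action names; which ones count as safe is an assumption.
SAFE_UNATTENDED = {"log_activity", "save_draft", "refresh_queue"}


def route(actions):
    """Split actions into (run now, wait for the owner's approval)."""
    run_now, proposed = [], []
    for action in actions:
        # Anything not on the allowlist waits, including unrecognized types.
        if action["type"] in SAFE_UNATTENDED:
            run_now.append(action)
        else:
            proposed.append(action)
    return run_now, proposed
```

An allowlist is the safer default here: a new action type nobody has reviewed waits for approval instead of running.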
