# Compliance matrix, then drafting

Mechanics first, prose second. A technically excellent response that misses a required form scores zero.

---

## Part 1 — The compliance matrix

Build it before any writing starts. It is the checklist the submission is validated against.

**Extract from the solicitation:**

- Every required section, in the order the solicitation names them
- Page limits, per section and overall
- Format constraints — font, size, margins, line spacing, file type, file size
- Every required form, certification, and attachment
- Evaluation criteria with their point values
- Question deadline, submission deadline with time zone, submission method

**Map every requirement to the section that answers it:**

```
Req    Source        Requirement                     Answered in    Status
L-3.1  Sec L p.14    Technical approach, ≤10 pages   Vol I §2       Draft
L-3.2  Sec L p.14    Past performance, 3 refs        Vol I §3       Draft
L-4    Sec L p.16    SF-33 signed                    Vol III        Not started
M-2    Sec M p.19    Key personnel resumes           Vol I §4       Missing 1
```

**Every row gets a status.** A requirement with no row is the one that gets missed, and evaluators are usually required to reject a non-compliant submission rather than allowed to overlook the gap.
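A minimal sketch of the two checks the matrix makes possible: requirements that never got a row, and rows that are not finished. The rows come from the sample matrix. The `Complete` status value, the extra requirement `L-5`, and the `Row` and `matrix_gaps` names are assumptions for illustration.

```python
from dataclasses import dataclass

# Assumption: "Complete" is the only status that clears a row.
DONE = "Complete"


@dataclass
class Row:  # hypothetical record, one per matrix line
    req: str
    source: str
    requirement: str
    answered_in: str
    status: str


def matrix_gaps(extracted_ids, rows):
    """Return (requirement IDs with no row, IDs of rows not yet complete)."""
    mapped = {row.req for row in rows}
    unmapped = [req for req in extracted_ids if req not in mapped]
    open_rows = [row.req for row in rows if row.status != DONE]
    return unmapped, open_rows


rows = [
    Row("L-3.1", "Sec L p.14", "Technical approach, ≤10 pages", "Vol I §2", "Draft"),
    Row("L-3.2", "Sec L p.14", "Past performance, 3 refs", "Vol I §3", "Draft"),
    Row("L-4", "Sec L p.16", "SF-33 signed", "Vol III", "Not started"),
    Row("M-2", "Sec M p.19", "Key personnel resumes", "Vol I §4", "Missing 1"),
]

# "L-5" is a hypothetical requirement found in the solicitation but never mapped.
extracted = ["L-3.1", "L-3.2", "L-4", "L-5", "M-2"]

unmapped, open_rows = matrix_gaps(extracted, rows)
print(unmapped)   # ['L-5']
print(open_rows)  # ['L-3.1', 'L-3.2', 'L-4', 'M-2']
```

The extracted list is kept separate from the rows on purpose: a matrix checked only against itself cannot reveal a requirement it never recorded.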

---

## Weighting the writing to the evaluation criteria

The evaluation section is the scoring rubric, published. Treat it as instruction.

```
Technical approach       40 pts
Past performance         30 pts
Key personnel            20 pts
Price                    10 pts
```

That means past performance gets three times the care of key personnel. Small organizations routinely write the section they find most interesting rather than the one worth the most points, and then lose by a margin the reallocation would have covered.
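One way to turn the point values into a starting plan is to split a fixed budget in proportion to the points. In this sketch the 50-hour budget and the `allocate` helper are hypothetical; the point values are the ones in the sample rubric.

```python
points = {
    "Technical approach": 40,
    "Past performance": 30,
    "Key personnel": 20,
    "Price": 10,
}


def allocate(points, budget):
    """Split budget across criteria in proportion to their point values."""
    total = sum(points.values())
    return {name: budget * pts / total for name, pts in points.items()}


BUDGET_HOURS = 50  # assumption: total drafting time available
hours = allocate(points, BUDGET_HOURS)
for name, share in hours.items():
    print(f"{name}: {share:.1f} h")
# Technical approach: 20.0 h
# Past performance: 15.0 h
# Key personnel: 10.0 h
# Price: 5.0 h
```

Treat the split as a first estimate. Per-section page limits in the solicitation still override it.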

**Mirror the evaluators' language.** If the criterion says "demonstrated experience with occupied-facility work," use that phrase. Evaluators score against a sheet, often quickly. Making the match easy to find is not a trick; it is basic courtesy to the reader.
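A rough sketch for spotting criterion phrases the draft never uses, ignoring case and line wrapping. The second phrase, the draft sentence, and the helper names are assumptions for illustration.

```python
import re


def normalize(text):
    """Lowercase and collapse whitespace so wrapped lines still match."""
    return re.sub(r"\s+", " ", text).strip().lower()


def missing_phrases(phrases, draft):
    """Return the criterion phrases that do not appear verbatim in the draft."""
    body = normalize(draft)
    return [phrase for phrase in phrases if normalize(phrase) not in body]


criteria = [
    "demonstrated experience with occupied-facility work",
    "quality control plan",  # hypothetical second criterion phrase
]
# Hypothetical draft text, wrapped mid-phrase.
draft = "Our team brings demonstrated experience with\noccupied-facility work."

missing = missing_phrases(criteria, draft)
print(missing)  # ['quality control plan']
```

A match only shows the phrase is present, not that the section backs it up.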

---

## Part 2 — Drafting from real material

**Start from past submissions.** Pull the closest prior response and adapt it. This is not laziness; it is how experienced bidders hit volume, and the reused language has usually already survived an evaluation.

**Adapt, do not paste.** The three reliable failures of copied text: the wrong agency name survives, an outdated number survives, and the requirement it answered last time is not the one being asked now. Read every reused paragraph against the current requirement.
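The first two failures can be partly caught by a scan. This is a minimal sketch, assuming a list of prior client names is available and that a past year is a usable hint that a nearby number may be stale. The agency name, the sample text, the current year, and `stale_hits` are hypothetical.

```python
import re

YEAR = re.compile(r"\b(?:19|20)\d{2}\b")


def stale_hits(text, old_names, current_year):
    """Return (line number, match) for prior client names and past years."""
    hits = []
    for number, line in enumerate(text.splitlines(), start=1):
        for name in old_names:
            if name.lower() in line.lower():
                hits.append((number, name))
        # Assumption: a past year suggests a figure worth re-checking.
        for year in YEAR.findall(line):
            if int(year) < current_year:
                hits.append((number, year))
    return hits


# Hypothetical reused text and prior client name.
reused = (
    "Prepared for Example County Housing Authority.\n"
    "Headcount figures are from the 2023 annual report.\n"
    "Work is phased to keep the building in use."
)
hits = stale_hits(reused, ["Example County Housing Authority"], current_year=2025)
print(hits)  # [(1, 'Example County Housing Authority'), (2, '2023')]
```

Each hit is a prompt to re-read, since past-performance sections cite old clients and years legitimately. The third failure, answering last time's question, needs a human read.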

---

## The honesty line

**Never fabricate past performance, staff credentials, program outcomes, financials, or partnerships.**

On a federal application this is not a style problem. The certification page states that the submission is true and complete, and false statements carry consequences under the False Claims Act. It is a legal exposure the organization cannot afford, and it is created by one invented sentence.

The realistic failure is not a bold lie. It is small and it looks like this:

- "Served over 500 students annually" when the real figure is 380
- A staff bio saying "certified" when the certification lapsed
- A partnership listed before the partner agreed
- A past contract described at a scope slightly larger than it was
- An outcome percentage nobody can source

**Every one of those is checkable, and several of them get checked.**
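The numeric cases can be surfaced early by keeping a ledger of sourced figures and flagging any number in the draft that is not in it. A sketch under that assumption; the ledger format, its source label, and `unsourced_figures` are hypothetical.

```python
import re

# Integers, comma-grouped numbers, decimals, and percentages.
FIGURE = re.compile(r"\d+(?:,\d{3})*(?:\.\d+)?%?")


def unsourced_figures(draft, ledger):
    """Return every figure in the draft that has no entry in the ledger."""
    return [figure for figure in FIGURE.findall(draft) if figure not in ledger]


# Hypothetical ledger: figure as written -> where it comes from.
ledger = {"380": "annual enrollment report"}

print(unsourced_figures("Served over 500 students annually", ledger))  # ['500']
print(unsourced_figures("Served 380 students annually", ledger))       # []
```

This matches on the value only. It cannot tell whether a sourced number is attached to the right claim, and it says nothing about credentials, partnerships, or contract scope.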

---

## Handling gaps

When a number, reference, or credential is missing, mark it and ask. Precisely:

```
[NEEDS RAY] Section 3, past performance ref #3 — need the contract value
and period for the Millbrook school district job. Says "approximately
USD 200k" in the 2024 proposal; the solicitation wants exact figures.
```

Three properties of a good gap marker: it names who can answer, it says exactly what is needed, and it says why the placeholder is not good enough.
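Those three properties can be enforced when the marker is written. A minimal sketch, assuming the `[NEEDS NAME]` prefix from the sample marker is the convention; the `gap_marker` helper is hypothetical.

```python
def gap_marker(who, what, why):
    """Build a gap marker, refusing to do so if any part is blank."""
    for label, value in (("who", who), ("what", what), ("why", why)):
        if not value.strip():
            raise ValueError(f"gap marker is missing '{label}'")
    # Assumption: markers use the [NEEDS NAME] prefix.
    return f"[NEEDS {who.strip().upper()}] {what.strip()} {why.strip()}"


marker = gap_marker(
    who="Ray",
    what="Section 3, ref #3: need the contract value and period.",
    why="The solicitation wants exact figures.",
)
print(marker)
```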

**A gap the owner fills in five minutes beats an invented figure that survives into three future proposals** because it was already written down and looked authoritative.

**Never let a placeholder ship.** The pre-submission check greps for every marker and blocks on any that remain.
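A sketch of that search, assuming each document has already been exported to plain text. The `[NEEDS ...]` pattern follows the sample marker; `TBD` and `TODO` as extra placeholders, the file names, and `remaining_markers` are assumptions.

```python
import re

# [NEEDS ...] follows the sample marker; TBD and TODO are assumed extras.
MARKER = re.compile(r"\[NEEDS\b[^\]]*\]|\bTBD\b|\bTODO\b")


def remaining_markers(documents):
    """Return (file name, line number, marker) for every placeholder left."""
    found = []
    for name, text in documents.items():
        for number, line in enumerate(text.splitlines(), start=1):
            for match in MARKER.finditer(line):
                found.append((name, number, match.group(0)))
    return found


# Hypothetical file names mapped to their exported text.
documents = {
    "vol1.txt": "Past performance\n[NEEDS RAY] contract value and period",
    "vol3.txt": "Forms attached",
}

found = remaining_markers(documents)
print(found)  # [('vol1.txt', 2, '[NEEDS RAY]')]
blocked = bool(found)  # any remaining marker blocks submission
```

Run the search on text exported from the final files, not the working drafts, so it sees what the funder will see.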

---

## Writing that scores

**Answer the question that was asked.** The single most common scoring failure is a well-written section that answers an adjacent question. Re-read the requirement after drafting and check it literally.

**Be specific.** "We have extensive experience serving at-risk youth" scores below "Since 2019 we have served 380 students annually across four school districts, with 71% advancing two grade levels in reading within twelve months." Numbers with sources beat adjectives, always.

**Respect the page limit exactly.** Over-length responses get truncated or rejected. The limit is a constraint on what to include, and deciding what to cut is part of the work.
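A small sketch of the limit check, assuming page counts are read from the final rendered files. The 10-page technical limit comes from the sample matrix; the overall limit, the measured counts, and `page_problems` are hypothetical.

```python
def page_problems(limits, measured):
    """List sections that are over their limit or were never measured."""
    problems = []
    for section, limit in limits.items():
        pages = measured.get(section)
        if pages is None:
            problems.append(f"{section}: not measured")
        elif pages > limit:
            problems.append(f"{section}: {pages - limit} page(s) over")
    return problems


limits = {"Technical approach": 10, "Overall": 25}  # overall limit is assumed
measured = {"Technical approach": 11}               # hypothetical count

problems = page_problems(limits, measured)
print(problems)  # ['Technical approach: 1 page(s) over', 'Overall: not measured']
```

An unmeasured section is reported as a problem rather than passed by default.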

**Do not pad.** Evaluators read many of these in a sitting. A tight response that answers the criteria is more pleasant to score, and pleasantness at hour six of scoring is worth real points.

---

## Cover letters and funder correspondence

Draft cover letters, question submissions, and any correspondence with a program officer from [the shared voice profile](../../../shared/voice-profile.md) so they sound like the organization rather than a proposal shop.

A program officer relationship is a real asset for a nonprofit, and correspondence that reads as boilerplate wastes it.

---

## Pre-submission check

Run before anything is sent:

1. Every compliance matrix row is complete
2. Every page and format limit is met, measured rather than estimated
3. Every form is present and signed
4. No placeholder or gap marker remains anywhere
5. Portal registration is active and credentials are tested
6. The deadline is confirmed in the solicitation's time zone
7. File names and formats match what the solicitation specifies
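The checklist above can be sketched as an all-or-nothing gate, with the deadline carried as a time-zone-aware value so it converts correctly to local time. The check names, their results, the date, and both UTC offsets are hypothetical.

```python
from datetime import datetime, timedelta, timezone


def failed_checks(results):
    """Return the names of checks that did not pass."""
    return [name for name, passed in results.items() if not passed]


# Hypothetical results, one entry per checklist item.
results = {
    "matrix complete": True,
    "limits measured": True,
    "forms signed": False,
    "no markers": True,
    "portal tested": True,
    "deadline confirmed": True,
    "file names match": True,
}
failures = failed_checks(results)
ready_for_owner = not failures  # one failure is enough to stop
print(failures)  # ['forms signed']

# Assumed deadline: 5:00 pm at UTC-4, viewed from an office at UTC-7.
deadline = datetime.fromisoformat("2025-03-14T17:00:00-04:00")
local = deadline.astimezone(timezone(timedelta(hours=-7)))
print(local.strftime("%Y-%m-%d %H:%M"))  # 2025-03-14 14:00
```

Fixed offsets keep the sketch short, but they must be the offsets in force on the deadline date, since daylight saving time shifts them.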

**Then the owner approves the submission explicitly.** They see what is being sent, to whom, by when, and what it commits the organization to: the certifications, the delivery obligation, and the reporting that follows a win.

**Submit early.** Portal traffic on deadline day is a real and recurring cause of missed submissions, and there is no appeal.
