# Go / no-go

The checks that come before anyone writes a word, in order of how fast they kill a bid.

---

## Why this comes first

Writing a response the organization is disqualified from is the most common and most expensive failure in this work. It costs an evening, often several, from a person who has very few of them, and the proposal is rejected without ever being scored.

**A fast, well-reasoned no is the product.** It is what makes working through 50 bids a week possible. The filter is the skill; the writing is the easy part.

---

## Check 1 — Eligibility

Hard stops. Any single miss ends it.

- **Entity type:** nonprofit, for-profit, government, educational, tribal. Read exactly which are named
- **Registration status:** SAM.gov active and unexpired, UEI issued, state charity registration current
- **Certification requirements:** whether this is set aside for 8(a), HUBZone, WOSB, SDVOSB, or small business, and whether the organization holds that status
- **Size standard:** under the threshold for the stated NAICS code, by the stated measure (receipts or employee count)
- **Geography:** limits on place of performance, service area, or state of incorporation
- **Prior award status:** some programs exclude current or recent grantees

**Read the eligibility section literally.** "Eligible applicants are units of local government" excludes the nonprofit that partners with one. Partnering is sometimes the answer, but it is a different bid with a different lead.
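
A minimal sketch of the gate, assuming the solicitation's terms have already been copied out by hand. The field names, function name, and sample values are hypothetical, only five of the checks are modeled, and the size standard is assumed to be receipts-based.

```python
from dataclasses import dataclass
from datetime import date
from typing import Optional


@dataclass
class Applicant:  # hypothetical record of the organization
    entity_type: str
    sam_expires: date
    certifications: set[str]
    annual_receipts: int
    state: str


@dataclass
class Solicitation:  # hypothetical record of the stated terms
    eligible_entities: set[str]
    due: date
    set_aside: Optional[str] = None             # None: open competition
    receipts_limit: Optional[int] = None        # assumption: receipts-based size standard
    eligible_states: Optional[set[str]] = None  # None: no geographic limit


def eligibility_misses(org: Applicant, sol: Solicitation) -> list[str]:
    """Return every hard stop that fails. A non-empty list means no-bid."""
    misses = []
    # Literal match only: a partner's entity type does not count.
    if org.entity_type not in sol.eligible_entities:
        misses.append("entity type")
    # Assumption: registration must still be active on the due date.
    if org.sam_expires < sol.due:
        misses.append("registration")
    if sol.set_aside is not None and sol.set_aside not in org.certifications:
        misses.append("certification")
    if sol.receipts_limit is not None and org.annual_receipts > sol.receipts_limit:
        misses.append("size standard")
    if sol.eligible_states is not None and org.state not in sol.eligible_states:
        misses.append("geography")
    return misses


nonprofit = Applicant("nonprofit", date(2027, 1, 31), set(), 900_000, "OH")
local_gov_only = Solicitation({"local government"}, date(2026, 9, 15))
print(eligibility_misses(nonprofit, local_gov_only))  # ['entity type']
```

One miss is enough to end the bid, but collecting all of them gives the no-bid record a complete reason.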

---

## Check 2 — Mandatory qualifications

The requirements written with "shall," "must," or "will be required to." These are disqualifiers, not preferences.

Common ones that end bids:

- **Past performance thresholds** — "three contracts of similar scope within five years." No amount of good writing substitutes for the third contract
- **Licensing** — state contractor license, professional licensure, program-specific certification
- **Bonding** — bid, performance, and payment bond capacity at the stated amount
- **Insurance** — coverage types and limits, sometimes with named-insured requirements
- **Facility or personnel clearances** — long lead times, frequently fatal to a first-time bidder
- **Staffing** — named key personnel with stated credentials, committed at stated percentages
- **Accounting system** — a DCAA-adequate system for some cost-reimbursement work
- **Match or cost share** — a hard cash requirement the organization has to actually have

**Distinguish "must" from "should."** Evaluators are usually required to reject on a missed "must" and merely allowed to score down a missed "should." Getting this backwards either kills a winnable bid or wastes an evening on a dead one.
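
A rough first pass can be sketched as a keyword sort, assuming the solicitation has already been split into sentences. The trigger words are the ones named in this check; the function name, labels, and sample sentences are hypothetical.

```python
import re

# Trigger words from this check; real solicitations may use others.
MANDATORY = re.compile(r"\b(shall|must|will be required to)\b", re.IGNORECASE)
SCORED = re.compile(r"\bshould\b", re.IGNORECASE)


def classify(sentence: str) -> str:  # hypothetical helper
    """Label a sentence by its strongest requirement word."""
    # Test mandatory language first so a sentence containing both is a disqualifier.
    if MANDATORY.search(sentence):
        return "disqualifier"
    if SCORED.search(sentence):
        return "scored"
    return "read manually"


print(classify("Offerors shall hold a state contractor license."))  # disqualifier
print(classify("Applicants should describe prior partnerships."))   # scored
```

A keyword match cannot tell who the sentence binds ("the agency shall notify offerors" also matches), so the output is a reading list rather than a decision.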

---

## Check 3 — Compliance mechanics

Not disqualifying in themselves, but they decide whether the deadline is reachable.

- **Submission deadline:** the date, the time zone, and how many working days remain
- **Portal registration:** SAM.gov and several agency systems take days to weeks. An incomplete registration kills more finished proposals than anything else on the list
- **Format constraints:** page limits, font and margin requirements, file format, file size
- **Required forms and attachments:** the full list, and which need wet or electronic signatures
- **Question deadline:** usually well before the submission deadline, and the only chance to resolve an ambiguity
- **Pre-bid conference or site visit:** sometimes mandatory, in which case missing it disqualifies

**Count backwards from the deadline.** Include signature routing, a partner's letter of support, and an audit copy someone has to find. A three-week window is not three weeks of writing time.
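
A minimal sketch of the backwards count, showing how much of a three-week window is left for writing. The dates, step names, lead times, and function names are all assumptions, and the steps are treated as running one after another.

```python
from datetime import date, timedelta


def is_working(day: date, holidays: set[date]) -> bool:
    # weekday() is 0 for Monday through 6 for Sunday.
    return day.weekday() < 5 and day not in holidays


def back_working_days(start: date, count: int, holidays: set[date]) -> date:
    """Step back `count` working days, not counting `start` itself."""
    day = start
    while count > 0:
        day -= timedelta(days=1)
        if is_working(day, holidays):
            count -= 1
    return day


def working_days(start: date, end: date, holidays: set[date]) -> int:
    """Count working days from `start` up to, but not including, `end`."""
    span = (end - start).days
    return sum(is_working(start + timedelta(days=i), holidays) for i in range(span))


# Hypothetical three-week window with one holiday inside it.
today, deadline = date(2026, 6, 5), date(2026, 6, 26)
holidays = {date(2026, 6, 19)}
# Assumed lead times, in working days, for everything after the draft.
after_draft = {"final review": 2, "signature routing": 3, "portal upload": 1}

review_starts = back_working_days(deadline, sum(after_draft.values()), holidays)
print(review_starts)                                 # 2026-06-17
print(working_days(today, review_starts, holidays))  # 8
```

Under these assumptions, 21 calendar days leave 8 for writing. Items that can run in parallel, such as a letter of support, get their own backwards count to find the date they have to be requested.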

---

## Check 4 — Capacity to deliver

The uncomfortable question: if this is won, can it actually be delivered?

Check staff availability, cash flow through a reimbursement-based award, the reporting burden against admin capacity, and geographic reach.

**Winning something the organization cannot deliver is worse than losing it.** It damages past performance, which is the asset that wins everything after it, and for a small organization one bad performance record closes a lot of doors.
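
The cash flow part of this check can be estimated with a small sketch: the most the organization has to front before reimbursement catches up. It assumes costs are invoiced monthly and repaid in full after a fixed lag; the function name, monthly cost, and lag are hypothetical.

```python
def peak_cash_gap(monthly_costs: list[int], lag_months: int) -> int:
    """Largest amount spent but not yet reimbursed at any point."""
    outstanding = 0
    peak = 0
    for month, cost in enumerate(monthly_costs):
        outstanding += cost
        # Measure before this month's repayment lands, the worst moment.
        peak = max(peak, outstanding)
        # Assumption: month m is repaid in full at the end of month m + lag.
        if month >= lag_months:
            outstanding -= monthly_costs[month - lag_months]
    return peak


# Hypothetical: USD 7,500 a month for 24 months, repaid two months later.
print(peak_cash_gap([7_500] * 24, lag_months=2))  # 22500
```

If that figure exceeds unrestricted cash plus available credit, the award is a capacity problem however well it fits.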

---

## Check 5 — Fit and odds

Only reached if everything above passed.

- **Incumbent:** whether there is one, and whether the customer is happy. A recompete against an incumbent with a satisfied customer is usually a no
- **Scope alignment:** how much is core work versus a stretch
- **Competition:** set-aside pools are smaller; open competitions can draw hundreds of bidders
- **Cost to bid:** hours to prepare, honestly counted
- **Award size against effort:** a USD 40k grant with a 60-page application and quarterly reporting may not be worth it

**Weigh cost to bid against realistic probability.** Small organizations lose more by bidding on too much than by bidding on too little, because every evening spent on a 5% chance is an evening not spent on a 40% one.
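
One way to put numbers on that trade-off is a plain expected-value calculation. The 5% and 40% odds come from the text; the hours, hourly cost, award value, and function names are assumptions for illustration.

```python
def expected_net(p_win: float, value: float, hours: float, rate: float) -> float:
    """Probability-weighted value of winning, minus the cost to bid."""
    return p_win * value - hours * rate


def break_even_odds(value: float, hours: float, rate: float) -> float:
    """Win probability at which the bid just covers its own cost."""
    return hours * rate / value


# Assumptions: 40 hours at USD 60, and USD 30k of value to the organization
# (what it keeps after delivery costs, not the face amount of the award).
value, hours, rate = 30_000, 40, 60

print(round(expected_net(0.05, value, hours, rate)))  # -900
print(round(expected_net(0.40, value, hours, rate)))  # 9600
print(f"{break_even_odds(value, hours, rate):.0%}")   # 8%
```

The win probability is a guess, so the break-even figure is often the more useful output: it asks only whether the odds are plausibly above that line.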

---

## Writing the decision

Both answers are short and both name the reason.

**No-bid:**

```
NO-BID — Solicitation W912-26-R-0043, HVAC maintenance, Fort Whitfield

Reason: mandatory past performance requires 3 federal contracts over USD 500k
in 5 years. Okonkwo Mechanical has 1 (USD 310k, 2024). Hard disqualifier in
Section L.

Worth noting: this recompetes in 2029. Two more qualifying contracts by
then makes it a real target.
```

**Go:**

```
GO — Riverbend adult literacy expansion, State DOE, due Sep 15

Eligible: 501(c)(3), in-state, current registrations.
Mandatories: all met. Match is 10% in-kind, coverable with volunteer hours.
Mechanics: 20 pages, portal registration active, questions due Aug 8.
Capacity: 24 working days. Reimbursement basis — cash flow is the real risk.
Odds: no incumbent, new program. Award USD 180k over 2 years.

Recommend go. Flag: get the DOE portal password confirmed this week.
```

---

## Recording it

Every no-bid goes in the pipeline with its reason. Solicitations recur, and next year the decision takes ninety seconds instead of an evening.

**Revisit a no-bid when the reason changes.** Past performance grows, certifications get issued, bonding capacity rises. A no-bid list reviewed once a year turns into a target list, which is the most useful thing this skill produces over time.
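
A minimal sketch of that yearly review for one kind of reason, a past performance threshold. The record fields, function name, and every figure are hypothetical, and the lookback window is approximated in whole years.

```python
from dataclasses import dataclass


@dataclass
class NoBid:  # hypothetical pipeline entry with the reason stored as numbers
    name: str
    contracts_required: int
    min_value: int       # a contract must exceed this to count
    lookback_years: int
    reissue_year: int    # when the solicitation is expected to recur


def shortfall(entry: NoBid, history: list[tuple[int, int]]) -> int:
    """Contracts still needed; `history` holds (value, year) pairs."""
    # Count back from the reissue year, since older work ages out by then.
    earliest = entry.reissue_year - entry.lookback_years
    qualifying = sum(
        1 for value, year in history if value > entry.min_value and year >= earliest
    )
    return max(0, entry.contracts_required - qualifying)


entry = NoBid("example recompete", 3, 250_000, 5, 2028)
history = [(200_000, 2025), (400_000, 2022), (300_000, 2026), (600_000, 2027)]
print(shortfall(entry, history))  # 1 (one contract is too small, one too old)
```

A shortfall of zero moves the entry to the target list, where it goes through all five checks again.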
