# Gotchas

Failure modes that waste an evening, lose a winnable bid, or put the organization at legal risk.

---

## Gotcha: drafting before the go/no-go

**Why it matters:** This is the most expensive failure in the whole skill. A person with very few free evenings spends one, often several, on a response the organization was never eligible to submit. The rejection arrives without the proposal ever being scored.

### Bad

```
"I'll start on the technical approach section for the Fort Whitfield HVAC
solicitation."
```

Section L required three federal contracts over USD 500k. There is one.

### Good

```
NO-BID — mandatory past performance requires 3 federal contracts over USD 500k
in 5 years. You have 1 (USD 310k, 2024). Hard disqualifier in Section L.
Recompetes in 2029; two more qualifying contracts makes it a real target.
```

Ninety seconds, and the evening stays free for a bid that can be won.

---

## Gotcha: inventing past performance or outcomes

**Why it matters:** On a federal application the certification page states the submission is true and complete. False statements carry consequences under the False Claims Act. This is a legal exposure, not a writing choice, and it is created by one sentence.

### Bad

```
Riverbend has served over 500 students annually since 2019, with strong
outcomes in reading advancement.
```

The real figure is 380 and "strong outcomes" has no source.

### Good

```
[NEEDS DIRECTOR] Section 2 — need the exact annual served count and the
reading advancement figure with its source. The 2024 proposal said "over
400" with no citation; this solicitation asks for documented outcomes.
```

Then, once answered:

```
Since 2019 Riverbend has served 380 students annually across four school
districts. 71% advanced two grade levels in reading within twelve months
(internal pre/post assessment, 2024 program year).
```
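
The rule behind both versions is that a claim enters the draft only with its source attached. A minimal sketch of that rule follows; `render_claim` is a hypothetical helper, and the exact flag wording is an assumption modeled on the `[NEEDS DIRECTOR]` note.

```python
def render_claim(section, text, source=None):
    """Hypothetical helper: cite the claim, or flag it when it has no source."""
    if not source:
        # No source means no prose, only a question for the director.
        return f"[NEEDS DIRECTOR] Section {section}: need a source for: {text}"
    return f"{text} ({source})."


print(render_claim(2, "strong outcomes in reading advancement"))
print(render_claim(
    2,
    "71% advanced two grade levels in reading within twelve months",
    "internal pre/post assessment, 2024 program year",
))
```

This only enforces that a source was named. Someone still has to confirm that the source says what the sentence claims.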

---

## Gotcha: writing prose before the compliance matrix

**Why it matters:** A submission missing a required form scores zero regardless of how good the narrative is. Evaluators are usually required to reject it and have no discretion to overlook the gap.

### Bad

Write a strong technical approach, discover on submission day that SF-33 needs a wet signature and the director is out of town.

### Good

Build the matrix first: every requirement, mapped to a section, with a status. Count signature routing backwards from the deadline like any other task.
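
One way to model this is a matrix row per requirement plus a lead time, so that each open item gets a start-by date. In this sketch the field names, section labels, lead times, and deadline are all made up for illustration, and lead times are calendar days.

```python
from dataclasses import dataclass
from datetime import date, timedelta


@dataclass
class Requirement:
    """Hypothetical compliance matrix row."""
    item: str
    section: str
    status: str     # assumption: "open" or "done"
    lead_days: int  # calendar days needed before the deadline


def start_by_dates(matrix, deadline):
    """Return (start_by, item) for every unfinished row, earliest first."""
    return sorted(
        (deadline - timedelta(days=r.lead_days), r.item)
        for r in matrix
        if r.status != "done"
    )


# Illustrative rows and dates only.
matrix = [
    Requirement("SF-33 wet signature", "Forms", "open", 7),
    Requirement("Technical approach", "Volume I", "open", 21),
    Requirement("Past performance", "Volume II", "done", 14),
]
for start, item in start_by_dates(matrix, date(2025, 6, 30)):
    print(start, item)
# 2025-06-09 Technical approach
# 2025-06-23 SF-33 wet signature
```

With a start-by date on the signature row, the director's travel shows up as a conflict a week early instead of on submission day.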

---

## Gotcha: ignoring the evaluation weights

**Why it matters:** The evaluation section is a published scoring rubric. Putting the effort into the interesting section instead of the heavily weighted one loses by a margin that reallocating that effort would have covered.

### Bad

Eight polished pages on the management plan (10 points). Two thin pages on past performance (30 points).

### Good

```
Scoring: technical 40, past performance 30, key personnel 20, price 10.
Past performance is worth 3x key personnel — that's where the pages go.
```
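
As a starting point, the page budget can be split in proportion to the points. The weights below come from the scoring line; the 20-page limit and the function name are assumptions, as is treating price as part of the same page count.

```python
def allocate_pages(weights, page_budget):
    """Split a page budget in proportion to evaluation points."""
    total = sum(weights.values())
    return {name: page_budget * points / total for name, points in weights.items()}


weights = {"technical": 40, "past performance": 30, "key personnel": 20, "price": 10}
# Assumption: a single 20-page limit covers all four factors.
print(allocate_pages(weights, 20))
# {'technical': 8.0, 'past performance': 6.0, 'key personnel': 4.0, 'price': 2.0}
```

Treat the result as a sanity check on the outline. Per-section page limits in the solicitation override it.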

---

## Gotcha: leaving portal registration late

**Why it matters:** Registration in SAM.gov and several agency systems takes days to weeks. A finished, winnable proposal that cannot be uploaded is the most avoidable loss in this work, and it happens every year.

### Bad

Draft for three weeks, start the portal registration two days out.

### Good

Portal status is checked in the go/no-go, before the go decision. If registration will not complete in time, that is a no-bid with a note to register now for the next cycle.
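
The decision comes down to date arithmetic on the worst-case processing time. In this rough sketch the 21-day worst case, the 3-day buffer, the dates, and the function name are placeholders, not published figures for any portal.

```python
from datetime import date, timedelta


def portal_check(registered, today, deadline, worst_case_days=21, buffer_days=3):
    """Hypothetical go/no-go check; the default durations are assumptions."""
    if registered:
        return "PASS"
    ready_on = today + timedelta(days=worst_case_days)
    # Registration has to finish with upload time to spare.
    if ready_on <= deadline - timedelta(days=buffer_days):
        return "PASS: start registration today"
    return "NO-BID: register now for the next cycle"


deadline = date(2025, 6, 30)  # illustrative date
print(portal_check(False, date(2025, 6, 1), deadline))   # PASS: start registration today
print(portal_check(False, date(2025, 6, 28), deadline))  # NO-BID: register now for the next cycle
```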

---

## Gotcha: copied text from the last proposal

**Why it matters:** Copied text fails in three predictable ways: the wrong agency name survives, an outdated number survives, or the paragraph answers last time's requirement instead of the one being asked now. Any of the three reads as carelessness to an evaluator.

### Bad

```
Okonkwo Mechanical is pleased to submit this response to the Department of
Veterans Affairs...
```

This went out in a submission to the Army Corps of Engineers.

### Good

Reuse aggressively, then read every reused paragraph against the current requirement and the current recipient before it stays.
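
A mechanical pass can catch the first two failures before the read-through. This is a sketch, assuming a hand-kept list of previous recipients; `reuse_flags` is a hypothetical helper, and it flags every number for checking because it cannot tell which ones are stale.

```python
import re


def reuse_flags(paragraph, previous_recipients):
    """Hypothetical helper: list leftover recipient names and numbers to verify."""
    # Collapse whitespace so a name split across lines still matches.
    text = " ".join(paragraph.split())
    flags = [
        f"stale name: {name}"
        for name in previous_recipients
        if name.lower() in text.lower()
    ]
    # Matches integers, decimals, comma-grouped numbers, and percentages.
    flags += [f"verify number: {n}" for n in re.findall(r"\d+(?:[.,]\d+)*%?", text)]
    return flags


reused = (
    "Okonkwo Mechanical is pleased to submit this response to the Department of\n"
    "Veterans Affairs..."
)
print(reuse_flags(reused, ["Department of Veterans Affairs"]))
# ['stale name: Department of Veterans Affairs']
```

The third failure, a paragraph that answers the old requirement, only shows up when someone reads it.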

---

## Gotcha: answering an adjacent question

**Why it matters:** The most common scoring failure is a well-written section that answers something near the requirement but not the requirement. It reads fine and scores badly, and the writer never understands why.

### Bad

Requirement: "Describe your approach to maintaining service in occupied facilities."

Response: three pages on the company's general maintenance methodology.

### Good

Re-read the requirement after drafting and check it literally, phrase by phrase. Occupied facilities means occupied facilities: noise, hours, access, disruption, safety around building users.
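
A crude keyword pass can show when a draft never touches the requirement's topics at all. In this sketch the topic words come from the occupied-facilities list, while the sample draft and the function name are invented for illustration.

```python
import re


def missing_topics(draft, topics):
    """Hypothetical helper: return single-word topics absent from the draft."""
    words = set(re.findall(r"[a-z]+", draft.lower()))
    return [topic for topic in topics if topic not in words]


topics = ["occupied", "noise", "hours", "access", "disruption", "safety"]
# Invented draft sentence that answers the adjacent question.
draft = "Our maintenance methodology covers scheduling, parts, and technician safety."
print(missing_topics(draft, topics))
# ['occupied', 'noise', 'hours', 'access', 'disruption']
```

A missing word is a useful warning, but a present word proves little. "Safety" passes here even though the draft means technicians, not building users.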

---

## Gotcha: winning something the organization cannot deliver

**Why it matters:** Bad performance damages the past performance record, which is the asset that wins everything afterward. For a small organization, one bad record closes a lot of doors for years.

### Bad

Bid it because the dollar figure is attractive and worry about staffing later.

### Good

Capacity is check 4 of the go/no-go, before fit and odds. Reimbursement-basis awards get a specific cash-flow question, because floating six months of costs has broken small nonprofits that won.
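
The cash-flow question can be put in numbers. This is a simplified sketch that assumes level monthly costs and a fixed reimbursement lag; the six-month lag echoes the text, and the dollar amounts, award term, and function names are hypothetical.

```python
def peak_float(monthly_cost, lag_months, term_months):
    """Largest unreimbursed balance, assuming level costs and a fixed lag."""
    # The balance grows until reimbursements start, or until the award ends.
    return monthly_cost * min(lag_months, term_months)


def cash_shortfall(monthly_cost, lag_months, term_months, available_cash):
    """Amount the organization cannot cover; 0 means the float is affordable."""
    return max(0, peak_float(monthly_cost, lag_months, term_months) - available_cash)


# Hypothetical figures: USD 15k a month, 6-month lag, 12-month award, USD 60k on hand.
print(peak_float(15_000, 6, 12))              # 90000
print(cash_shortfall(15_000, 6, 12, 60_000))  # 30000
```

Any shortfall above zero needs an answer before the go decision, not after the award.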

---

## Gotcha: submitting without explicit approval

**Why it matters:** A submission is a binding commitment with certifications attached. It obligates delivery, pricing, and reporting, and there is no editing it after the portal closes.

### Bad

Complete the package and upload it because the deadline is close.

### Good

State exactly what is being submitted, to whom, by when, and what it commits the organization to, including the reporting burden that follows a win. Wait for a yes. Then submit, early enough that deadline-day portal traffic is not a risk.
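
The approval step amounts to a gate with two conditions: a complete summary and an explicit yes. A minimal sketch follows; the field names, the sample values, and the strict match on "yes" are assumptions.

```python
# Hypothetical field names for the approval summary.
REQUIRED_FIELDS = ("what", "recipient", "deadline", "commitments")


def may_submit(summary, reply):
    """True only when the summary is complete and the reply is an explicit yes."""
    complete = all(summary.get(field) for field in REQUIRED_FIELDS)
    # Assumption: silence or a vague reply does not count as approval.
    return complete and reply.strip().lower() == "yes"


summary = {  # illustrative values
    "what": "technical and price volumes, signed certifications",
    "recipient": "Army Corps of Engineers",
    "deadline": "2025-06-30",
    "commitments": "delivery, pricing, and post-award reporting",
}
print(may_submit(summary, "looks fine I think"))  # False
print(may_submit(summary, "Yes"))                 # True
```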

---

## Gotcha: dropping the post-award obligations

**Why it matters:** A missed grant report can cost the next award and sometimes triggers a clawback of the current one. It is a more common failure than losing the bid, and it happens because the work feels finished at submission.

### Bad

Award announced, celebrate, close the file.

### Good

On award, put every reporting date, drawdown deadline, and renewal date on the calendar with lead time. Say plainly what the ongoing burden is: for a small nonprofit, quarterly narrative and financial reporting is real work that has to be staffed.
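
One simple approach is two calendar entries per obligation, a start date and a due date. In this sketch the lead times, dates, and names are placeholders; the real dates come from the award documents.

```python
from datetime import date, timedelta

# Assumed lead times in calendar days, by obligation type.
LEAD_DAYS = {"report": 14, "drawdown": 7, "renewal": 60}


def calendar_entries(obligations):
    """Hypothetical helper: return dated start and due entries in date order."""
    entries = []
    for name, kind, due in obligations:
        entries.append((due - timedelta(days=LEAD_DAYS[kind]), f"Start: {name}"))
        entries.append((due, f"Due: {name}"))
    return sorted(entries)


obligations = [  # illustrative dates
    ("Quarterly narrative and financial report", "report", date(2026, 1, 30)),
    ("Renewal application", "renewal", date(2026, 9, 1)),
    ("Final drawdown", "drawdown", date(2026, 12, 15)),
]
for day, label in calendar_entries(obligations):
    print(day, label)
```

The start entry is the one that matters, since a reminder on the due date arrives too late to staff the work.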
