# Opportunity sources

Where opportunities live, and how to filter a daily feed down to the few worth reading.

---

## Federal contracting

**SAM.gov**: the central system for federal contract opportunities. Search by NAICS, set-aside type, agency, place of performance, and posting date. For a small business, the set-aside filters are the most valuable.

**DLA DIBBS**: the Defense Logistics Agency's Internet Bid Board System. High volume, short turnarounds, largely commodity items. This is the feed behind a workflow of 50 bids a week in under two hours a day, which works only because the filter is brutal and qualification is fast.

**Agency-specific portals**: several agencies post outside SAM or ahead of it. Check these directly for the two or three agencies that matter to the organization.

**Prime contractor subcontracting pages**: large primes carry small-business subcontracting obligations and publish opportunities. Small businesses consistently under-work these pages, and the win rate is often better than bidding as a prime.

---

## Grants

**Grants.gov** — federal discretionary grants. Filter by eligibility category, CFDA or Assistance Listing number, and agency.

**Agency grant pages and forecasts** — many agencies publish a forecast months before the notice. That lead time is worth more than anything else on this list, because it is the only way to prepare rather than react.

**Foundation directories** — Candid and equivalents. Foundation 990s are public and show exactly who they funded, for how much, and for what. That is the highest-signal free research available in the nonprofit space.

**State and municipal portals** — smaller, less competitive, and frequently a better fit for a small organization than federal money.

**Corporate and community foundations** — local giving programs, often relationship-driven rather than competitive.

---

## Filtering a daily feed

The whole point of a daily feed is that almost none of it is for you. Screen before anything reaches the owner.

**The filter, in order (cheapest checks first):**

1. **Eligibility category**: entity type and set-aside status. Kills most of the list instantly.
2. **NAICS or program area**: is this work the organization actually does?
3. **Geography**: place of performance or service area.
4. **Dollar size**: measured against realistic capacity, both floor and ceiling.
5. **Deadline feasibility**: a good fit due in four days that also requires portal registration is a no.
6. **Incumbent presence**: a recompete with a happy incumbent is usually a no.
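
The six checks can be sketched as a short-circuit screen: each opportunity stops at the first check it fails, and that check is recorded as the reason. This is a minimal sketch. The field names, the `Profile` shape, and the lead times (4 days, plus 10 when registration is needed) are all hypothetical.

```python
from dataclasses import dataclass
from datetime import date


@dataclass(frozen=True)
class Opportunity:
    # Hypothetical fields; map them from whatever the feed exports.
    title: str
    set_aside: str
    naics: str
    state: str
    value_usd: int
    due: date
    needs_registration: bool
    happy_incumbent: bool


@dataclass(frozen=True)
class Profile:
    # Hypothetical description of the organization's limits.
    set_asides: frozenset
    naics: frozenset
    states: frozenset
    min_usd: int
    max_usd: int
    min_days: int = 4            # assumed minimum lead time to bid
    registration_days: int = 10  # assumed extra time to register on a portal


def screen(feed, profile, today):
    """Return (kept, cut), where cut maps each check to what it removed."""

    def feasible(o):
        extra = profile.registration_days if o.needs_registration else 0
        return (o.due - today).days >= profile.min_days + extra

    # Same order as the list: cheapest checks first.
    checks = [
        ("eligibility", lambda o: o.set_aside in profile.set_asides),
        ("naics", lambda o: o.naics in profile.naics),
        ("geography", lambda o: o.state in profile.states),
        ("size", lambda o: profile.min_usd <= o.value_usd <= profile.max_usd),
        ("deadline", feasible),
        ("incumbent", lambda o: not o.happy_incumbent),
    ]

    kept = []
    cut = {name: [] for name, _ in checks}
    for o in feed:
        # next() stops at the first failure, so later checks never run.
        failed = next((name for name, ok in checks if not ok(o)), None)
        if failed is None:
            kept.append(o)
        else:
            cut[failed].append(o)
    return kept, cut
```

The sketch treats a happy incumbent as a hard cut. Since that check is only "usually" a no, flagging those for a quick look is a reasonable alternative.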

**Report the counts.** The filter is only trusted if the owner can see what it threw away:

```
DIBBS, Jul 24: 312 solicitations
  → 47 in your NAICS
  → 19 small-business set-aside
  → 11 within your size range
  → 4 with feasible deadlines
  → 2 recommended for full go/no-go review

Cut for deadline: 5 (all due within 3 days)
Cut for size: 8 (over USD 2M, above your bonding)
```
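
One way to keep a report like this honest is to derive each "Cut for" number from the funnel instead of typing it by hand. A minimal sketch, assuming a hypothetical `funnel_report` helper that takes each stage as a `(key, label, remaining)` tuple:

```python
def funnel_report(header, total, stages, cut_notes):
    """Hypothetical helper: build the daily report text from stage counts."""
    lines = [f"{header}: {total} solicitations"]
    dropped = {}
    previous = total
    for key, label, remaining in stages:
        # A filter can only shrink the list; growth means bad input.
        if remaining > previous:
            raise ValueError(f"stage {key!r} grew from {previous} to {remaining}")
        dropped[key] = previous - remaining
        lines.append(f"  → {remaining} {label}")
        previous = remaining

    lines.append("")
    # Only the stages with a note get a "Cut for" line.
    for key, note in cut_notes.items():
        lines.append(f"Cut for {key}: {dropped[key]} ({note})")
    return "\n".join(lines)
```

A size stage that goes from 19 to 11 always reports 8 cut, so the funnel and the cut lines cannot drift apart.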

**Show the near-misses once a week, not daily.** Repeated patterns in what gets cut are strategic information. If bonding capacity is killing eight bids a week, that is a business decision worth raising, not just a filter statistic.
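
The weekly roll-up can be as small as a tally by cut reason. This sketch assumes cuts are logged as `(title, reason)` pairs, that only late-stage cuts count as near-misses, and a threshold of 5; all three are hypothetical choices.

```python
from collections import Counter

# Assumption: these opportunities fit the work and failed on capacity or timing.
NEAR_MISS_REASONS = {"size", "deadline", "incumbent"}


def weekly_patterns(cuts, threshold=5):
    """Return (reason, count) pairs worth raising, most frequent first."""
    counts = Counter(reason for _, reason in cuts if reason in NEAR_MISS_REASONS)
    return [(reason, n) for reason, n in counts.most_common() if n >= threshold]
```

Eligibility and NAICS cuts are left out because they dominate the raw counts and say little about capacity.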

---

## The pipeline record

Keep every opportunity ever touched, in one place, with a state:

| State | Meaning |
|---|---|
| Watching | Forecast or anticipated, not yet posted |
| Reviewing | Posted, go/no-go in progress |
| Pursuing | Go decision made, drafting |
| Submitted | In, with the submission date and confirmation |
| Won | Awarded — post-award obligations now apply |
| Lost | Not awarded, with the debrief if one was taken |
| No-bid | Declined, with the reason |
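
The table can be read as a small state machine in which some states require extra data. A minimal sketch: the states come from the table, while the allowed transitions and the field names (`submitted_on`, `confirmation`, `reason`) are the sketch's own.

```python
from enum import Enum


class State(Enum):
    WATCHING = "Watching"
    REVIEWING = "Reviewing"
    PURSUING = "Pursuing"
    SUBMITTED = "Submitted"
    WON = "Won"
    LOST = "Lost"
    NO_BID = "No-bid"


# The sketch's own transitions; a No-bid is revisited when its reason changes.
ALLOWED = {
    State.WATCHING: {State.REVIEWING, State.NO_BID},
    State.REVIEWING: {State.PURSUING, State.NO_BID},
    State.PURSUING: {State.SUBMITTED, State.NO_BID},
    State.SUBMITTED: {State.WON, State.LOST},
    State.NO_BID: {State.WATCHING, State.REVIEWING},
}

# Hypothetical field names for the data a state carries.
# Every no-bid and every loss needs a reason; a debrief is optional.
REQUIRED = {
    State.SUBMITTED: ("submitted_on", "confirmation"),
    State.LOST: ("reason",),
    State.NO_BID: ("reason",),
}


def advance(record, new_state, **details):
    """Return a copy of the record in the new state, or raise ValueError."""
    current = record["state"]
    if new_state not in ALLOWED.get(current, set()):
        raise ValueError(f"cannot move from {current.value} to {new_state.value}")
    missing = [f for f in REQUIRED.get(new_state, ()) if not details.get(f)]
    if missing:
        raise ValueError(f"{new_state.value} requires: {', '.join(missing)}")
    return {**record, **details, "state": new_state}
```

Refusing a No-bid without a reason is the useful part: the reasoning gets written down at the moment the decision is made.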

**The no-bid reasons are the most valuable column in the table.** Nearly every solicitation recurs annually, and next year's decision takes ninety seconds instead of an evening because the reasoning is already written down.

**Take the debrief on federal losses.** It is usually available on request, most small businesses skip it, and it is the only place the actual scoring becomes visible.

---

## Frequency

**Daily** for high-volume commodity feeds like DIBBS, where speed is the entire advantage.

**Weekly** for grants and most contracting. Grant cycles are slow and a daily check finds nothing most days.

**Quarterly** for agency forecasts. Forecasts are how a small organization gets ahead of a solicitation instead of scrambling after it, and a quarterly review is enough to catch them.
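
The three cadences reduce to one question each morning: which sources are due? A minimal sketch, assuming a quarter is 91 days and that last-checked dates are kept per source; the `due_sources` helper and the source mapping are hypothetical.

```python
from datetime import date

CADENCE_DAYS = {"daily": 1, "weekly": 7, "quarterly": 91}  # 91 is an assumption

# Hypothetical mapping of sources to cadences.
SOURCES = {
    "DIBBS": "daily",
    "SAM.gov": "weekly",
    "Grants.gov": "weekly",
    "Agency forecasts": "quarterly",
}


def due_sources(last_checked, today, sources=SOURCES):
    """Return the sources whose interval has elapsed."""
    due = []
    for name, cadence in sources.items():
        last = last_checked.get(name)
        # A source that has never been checked is due immediately.
        if last is None or (today - last).days >= CADENCE_DAYS[cadence]:
            due.append(name)
    return due


checked = {
    "DIBBS": date(2025, 7, 23),
    "SAM.gov": date(2025, 7, 21),
    "Grants.gov": date(2025, 7, 17),
    "Agency forecasts": date(2025, 7, 1),
}
todo = due_sources(checked, date(2025, 7, 24))  # ["DIBBS", "Grants.gov"]
```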
