# Organization profile

Built once, read by every later step. Without it, every search is guesswork and every go/no-go is slow.

---

## What it holds

**Identity and registration**

| Field | Why it matters |
|---|---|
| Legal name and entity type | Eligibility rules routinely turn on both |
| EIN | Required on nearly every application |
| UEI (Unique Entity ID) | Mandatory for federal awards |
| CAGE code | Required for federal contracting |
| SAM.gov status and expiry | Expired registration is an instant disqualification |
| State charity registration | Required in most states to solicit funds |
| 501(c)(3) determination letter | Attached to nearly every foundation application |

**Classification**

- NAICS codes for contracting
- NTEE code for nonprofits
- Size status against the size standard for each relevant NAICS code
- Any set-aside certifications: 8(a), HUBZone, WOSB or EDWOSB, SDVOSB, minority-owned, and state and local equivalents

**Certifications are the highest-leverage field in the profile.** They cut the pool of eligible bidders down to one a small organization can actually compete in, and set-aside solicitations are where the realistic wins live.

**Capacity**

- Annual budget or revenue
- Staff count
- Service area
- Bonding capacity
- Insurance limits and carriers
- Audit status and most recent audit date
- Indirect cost rate and whether it is federally negotiated
- Accounting system adequacy where a funder tests it

**Programs**

Program areas with the outcome data behind each: who is served, how many, over what period, with what results. Real numbers with real sources.

**People**

Key staff with actual credentials, degrees, licenses, and years of experience. Board composition where funders ask for it.
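
One way to hold these fields is a structured record that can report its own gaps. A minimal sketch covering a subset of them; the names `ProgramOutcome`, `OrgProfile`, and `missing_fields` are hypothetical, as are all field names.

```python
from dataclasses import dataclass, field, fields
from datetime import date
from typing import Optional

# All class, field, and function names here are hypothetical.


@dataclass
class ProgramOutcome:
    program: str
    population: str  # who is served
    count: int       # how many
    period: str      # over what period
    result: str      # with what results
    source: str      # no default, so every number has to carry a source


@dataclass
class OrgProfile:
    # Identity and registration
    legal_name: Optional[str] = None
    entity_type: Optional[str] = None
    ein: Optional[str] = None
    uei: Optional[str] = None
    cage_code: Optional[str] = None
    sam_expiry: Optional[date] = None
    # Classification
    naics_codes: list[str] = field(default_factory=list)
    ntee_code: Optional[str] = None
    certifications: list[str] = field(default_factory=list)
    # Capacity
    annual_budget: Optional[float] = None
    bonding_capacity: Optional[float] = None
    last_audit: Optional[date] = None
    # Programs and people
    outcomes: list[ProgramOutcome] = field(default_factory=list)
    key_staff: list[str] = field(default_factory=list)


def missing_fields(profile: OrgProfile) -> list[str]:
    """Return the names of fields that are still None, blank, or empty."""
    return [
        f.name
        for f in fields(profile)
        if getattr(profile, f.name) in (None, "", [])
    ]


# Hypothetical organization with only its identity started.
draft = OrgProfile(legal_name="Example Org", entity_type="nonprofit")
print(missing_fields(draft))
```

An empty field is a question for the organization, not a blank to fill with a guess. Some will stay empty legitimately, such as an NTEE code for a contractor.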

---

## Past submissions — the real asset

Past applications and proposals, won and lost, are the single most valuable input to every future draft.

**Gather them** from Drive, M365, or uploads. Use only a store confirmed as the organization's, and search it by the organization's name, per `../../../shared/tenant-scope.md`. Index each submission with: funder or agency, opportunity title and number, date, amount requested, outcome, and the score or debrief if there was one.
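
A minimal sketch of that index, assuming one record per submission and lookup by funder name. `Submission`, `history_with`, and the sample rows are hypothetical.

```python
from dataclasses import dataclass
from datetime import date
from typing import Optional


@dataclass
class Submission:  # hypothetical record; fields mirror the index list
    funder: str
    title: str
    number: str
    submitted: date
    amount_requested: float
    outcome: str                   # assumed values: "won", "lost", "pending"
    debrief: Optional[str] = None  # score or debrief, if there was one


def history_with(index: list[Submission], funder: str) -> list[Submission]:
    """Return submissions to one funder, newest first, ignoring case."""
    matches = [s for s in index if s.funder.casefold() == funder.casefold()]
    return sorted(matches, key=lambda s: s.submitted, reverse=True)


# Hypothetical sample rows.
index = [
    Submission("Funder A", "Program X", "A-1", date(2023, 5, 1), 25000, "lost", "Weak evaluation plan"),
    Submission("Funder B", "Program Y", "B-1", date(2024, 2, 1), 40000, "won"),
    Submission("Funder A", "Program X", "A-2", date(2024, 5, 1), 30000, "won"),
]
print([s.number for s in history_with(index, "funder a")])  # ['A-2', 'A-1']
```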

**Extract the reusable pieces:**

- Organizational background and history boilerplate
- Program descriptions, by program
- Staff bios
- Past performance write-ups, by contract or grant
- Logic models, theories of change, evaluation plans
- Budget narratives and standard cost categories
- Letters of support and who provided them

**Losses are more instructive than wins.** A debrief that says the past performance section scored 12 of 40 tells you exactly what to rebuild, and most organizations file the loss and never read it again.
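
One way to turn a scored debrief into a rebuild order is to rank sections by points lost. A rough sketch, assuming the debrief gives earned and possible points per section; `rebuild_order` and every score except the 12 of 40 are hypothetical.

```python
def rebuild_order(scores: dict[str, tuple[int, int]]) -> list[tuple[str, int]]:
    """Hypothetical helper: rank sections by points lost, largest first.

    `scores` maps a section name to (earned, possible).
    """
    lost = {name: possible - earned for name, (earned, possible) in scores.items()}
    return sorted(lost.items(), key=lambda item: item[1], reverse=True)


debrief = {
    "technical approach": (31, 35),  # hypothetical
    "past performance": (12, 40),
    "budget": (18, 25),              # hypothetical
}
print(rebuild_order(debrief))
# [('past performance', 28), ('budget', 7), ('technical approach', 4)]
```

Ranking by points lost rather than by percentage puts heavily weighted sections first, since those move the total score most.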

---

## Keeping it current

The fields that expire will silently disqualify a submission if nobody watches them:

- **SAM.gov registration** — annual renewal, and lapses are common
- **State charity registrations** — annual, per state
- **Insurance certificates** — annual
- **Audit** — the most recent one, which funders date-check
- **Certifications** — 8(a) has a nine-year term; HUBZone requires recertification

Put each expiry on the calendar with at least 60 days of lead time. An expired SAM registration discovered on submission day has ended otherwise-winning bids.
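
A minimal sketch of both the 60-day reminder and a pre-submission check. The function names and dates are hypothetical, and treating an item that expires on the deadline itself as lapsed is a conservative assumption.

```python
from datetime import date, timedelta

LEAD_DAYS = 60  # minimum lead time before each expiry


def reminders(expiries: dict[str, date], lead_days: int = LEAD_DAYS) -> list[tuple[date, str]]:
    """Hypothetical helper: (reminder date, item) pairs, earliest first."""
    return sorted((expiry - timedelta(days=lead_days), name) for name, expiry in expiries.items())


def lapsed_by(expiries: dict[str, date], deadline: date) -> list[str]:
    """Hypothetical helper: items expiring on or before the deadline.

    Assumption: expiry on the deadline day counts as lapsed.
    """
    return sorted(name for name, expiry in expiries.items() if expiry <= deadline)


# Hypothetical expiry dates.
expiries = {
    "Insurance certificate": date(2026, 7, 1),
    "SAM.gov registration": date(2026, 3, 31),
}
for remind_on, name in reminders(expiries):
    print(remind_on.isoformat(), name)
# 2026-01-30 SAM.gov registration
# 2026-05-02 Insurance certificate

print(lapsed_by(expiries, date(2026, 4, 15)))  # ['SAM.gov registration']
```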

---

## Two shapes of organization

**The nonprofit.** Take Riverbend Literacy Council, a four-person nonprofit running adult reading programs. Its profile is heavy on program outcomes, 501(c)(3) status, board composition, audit, and foundation relationships. The material that wins is outcome data and a credible theory of change.

**The contractor.** Take Okonkwo Mechanical, bidding public-facility HVAC work. Its profile is heavy on NAICS codes, bonding capacity, past performance on comparable contracts, licensed staff, and set-aside certifications. The material that wins is past performance on similar-size, similar-scope jobs.

**The go/no-go differs sharply between them.** A nonprofit's hard stops are usually eligibility and geography. A contractor's are usually past performance thresholds and bonding. Build the profile knowing which one the organization is, because it determines which checks kill a bid fastest.
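
The go/no-go could be sketched as one check sequence, stopping at the first failure. The names `CHECK_ORDER` and `first_hard_stop` are hypothetical, and the order is the one `SKILL.md` gives for the disqualifying checks.

```python
from typing import Optional

# The disqualifying checks, in the order SKILL.md runs them.
# Geography falls under eligibility; past performance and bonding fall under mandatory qualifications.
CHECK_ORDER = [
    "eligibility",
    "mandatory_qualifications",
    "compliance_mechanics",
    "capacity",
    "fit_and_odds",
]


def first_hard_stop(passed: dict[str, bool]) -> Optional[str]:
    """Return the first failed check, or None if none failed.

    A check absent from `passed` is skipped.
    """
    for check in CHECK_ORDER:
        if passed.get(check) is False:
            return check
    return None


# Hypothetical results: the nonprofit misses on geography, the contractor on bonding.
nonprofit = {"eligibility": False}
contractor = {"eligibility": True, "mandatory_qualifications": False}
print(first_hard_stop(nonprofit))   # eligibility
print(first_hard_stop(contractor))  # mandatory_qualifications
```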
