---
name: grow-pipeline
description: Fills the funnel end to end without the owner babysitting it — reads the market and the competition for context, builds a ranked list of named prospects with a reason attached to each, writes personalized outreach in the owner's own voice, and logs every touch to the CRM. Chains lead-finder, outreach-composer, and crm-autopilot behind a web-native market read, with an owner approval at every handoff. Use this whenever the owner wants more pipeline rather than one specific piece of it, including phrasings like "I need more leads," "fill my funnel," "who should I be calling and what do I say," "find me customers like my best ones and reach out," "build me a prospect list and write the emails," or "sales has gone quiet, get something moving." Reach for it when the owner describes wanting new business generally rather than asking for a list or a single email.
---

Run the pipeline-building chain: a web-native market read for context, then `lead-finder` for the list, `outreach-composer` for the copy, and `crm-autopilot` for the record. Each skill keeps its own gates, and this command does not loosen any of them.

Connectors: Apollo (or Clay) plus HubSpot is the full path. Mail (Gmail or Microsoft 365) adds sending. Zoom adds recorded discovery and sales calls to Step 4's logging. It is read-only and covers only meetings the owner hosted or attended. Its recordings list returns at most a one-month window per request, so a sweep asks month by month rather than for a range it cannot return. With no connectors at all, web research and an uploaded customer CSV go in, a ranked list and drafted outreach come out for the owner to send by hand, and the log lives in a spreadsheet. That is a complete run.
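
The month-by-month sweep comes down to splitting a date range into windows. A minimal sketch, assuming calendar-month boundaries satisfy the one-month limit; `month_windows` is a hypothetical helper, not part of the Zoom connector.

```python
from datetime import date, timedelta
from typing import Iterator, Tuple


def month_windows(start: date, end: date) -> Iterator[Tuple[date, date]]:
    """Hypothetical helper: yield inclusive (from, to) pairs within one calendar month."""
    cursor = start
    while cursor <= end:
        # First day of the following month; December rolls into January.
        next_month = date(cursor.year + cursor.month // 12, cursor.month % 12 + 1, 1)
        # Assumption: a calendar month fits inside the one-month request limit.
        yield cursor, min(end, next_month - timedelta(days=1))
        cursor = next_month
```

Each pair becomes one recordings request. The windows neither overlap nor leave gaps.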

## Step 1 — Market context first (web research)

Run this step inline and keep it scoped to what informs targeting; it is not a full weekly brief. Scan public sources on the owner's competitors and their market: sites and pricing, ad and social activity, job postings, and press.

**In:** the competitor watchlist if one exists, plus public sources. When HubSpot is connected, add its win-loss data, which is the sharpest signal available and is not public.

**Out:** what changed in the market, which competitors show up in lost deals, and where demand is moving. Always label observed facts and inferences separately.
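
One way to keep the two labels honest is to let the source decide. A minimal sketch, assuming a finding counts as observed only when it carries a source; `Finding` and `format_market_read` are hypothetical names.

```python
from dataclasses import dataclass
from typing import List, Optional


@dataclass(frozen=True)
class Finding:  # hypothetical record
    text: str
    source: Optional[str] = None  # assumption: no source means it is an inference


def format_market_read(findings: List[Finding]) -> str:
    """Render observed facts and inferences under separate labels."""
    observed = [f"- {f.text} (source: {f.source})" for f in findings if f.source]
    inferred = [f"- {f.text}" for f in findings if not f.source]
    # Both labels always print, so an empty side is visible rather than missing.
    lines = ["Observed:"] + (observed or ["- none"])
    lines += ["Inferred:"] + (inferred or ["- none"])
    return "\n".join(lines)
```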

**Gate:** show the owner the read and ask whether it changes who to target. One question. If nothing material changed, say so in three lines and move on — a quiet market is a valid answer and does not stall the chain.

## Step 2 — Build the list (lead-finder)

Trigger the `lead-finder` skill workflow, carrying Step 1's context in as targeting input.

**In:** the owner's real customer base from QuickBooks, HubSpot, or an uploaded CSV, plus the market read. The ideal customer profile is derived from who actually pays, never asked for in the abstract.

**Out:** 40 to 60 ranked companies, each with a named person, a reason to call, and a fit-signal-reachability score. Inferred contacts are marked as inferred.
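
The shape of that output can be sketched as a filter, a sort, and a cap. The real scoring belongs to `lead-finder`, and the weights here are its weights; the names `Prospect` and `build_list` are placeholders for illustration.

```python
from dataclasses import dataclass
from typing import List, Tuple

MIN_ROWS, MAX_ROWS = 40, 60


@dataclass(frozen=True)
class Prospect:  # hypothetical record
    company: str
    person: str  # name and title, or "unknown"
    reason: str
    fit: int
    signal: int
    reachability: int
    inferred: bool = False

    @property
    def score(self) -> float:
        # lead-finder's weights; each component runs 0 to 10.
        return self.fit * 0.4 + self.signal * 0.4 + self.reachability * 0.2


def build_list(candidates: List[Prospect]) -> Tuple[List[Prospect], bool]:
    """Return the ranked rows and whether the list came in under the target size."""
    # A row without a reason to call is dropped; an unknown contact is kept and marked.
    complete = [p for p in candidates if p.reason.strip()]
    ranked = sorted(complete, key=lambda p: p.score, reverse=True)[:MAX_ROWS]
    return ranked, len(ranked) < MIN_ROWS
```

A short list is reported as short instead of being padded with incomplete rows.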

**Gate:** the owner gets one correction pass on the profile before the list is built — "yes, but not the ones under 10 employees" is worth more than any enrichment. Then they approve the list before any copy is written.

**Gate:** writing the list into HubSpot needs its own yes, with the count of contacts and companies stated. Declining is fine; the XLSX is the deliverable.

## Step 3 — Write the outreach (outreach-composer)

Trigger the `outreach-composer` skill workflow against the approved list.

**In:** the ranked prospects with their reasons, plus the shared voice profile. If no profile exists, build one from 15 to 30 of the owner's own sent messages before writing any copy.

**Out:** a grounded sequence per prospect. The first message is under 120 words, every touch carries a fresh reason to exist, and the whole sequence is run against the slop test before the owner sees it.
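
The two mechanical rules can be checked before the copy is judged on quality. A minimal sketch, assuming each touch is a `(reason, body)` pair and words are counted on whitespace; `check_sequence` is hypothetical and does not replace the slop test.

```python
from typing import List, Tuple

WORD_LIMIT = 120  # the first message must be under this


def check_sequence(touches: List[Tuple[str, str]]) -> List[str]:
    """Hypothetical pre-check: return the problems found in one prospect's sequence."""
    problems = []
    # Assumption: words are whitespace-separated tokens.
    if touches and len(touches[0][1].split()) >= WORD_LIMIT:
        problems.append("message one is too long")
    seen = set()
    for number, (reason, _body) in enumerate(touches, start=1):
        key = reason.strip().lower()
        # An empty or already-used reason is not fresh.
        if not key or key in seen:
            problems.append(f"touch {number} has no fresh reason")
        seen.add(key)
    return problems
```

This only catches literal repeats. A reworded version of the same reason still needs a human read.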

**Gate:** the owner reads message one in full and skims the shape of the rest, then edits. Expect edits. Every correction folds back into the voice profile so it does not have to be made twice.

**Gate:** sending needs an explicit yes for that specific batch, stating how many messages, to whom, on what schedule, from which account. Approval for message one is not approval for the follow-ups — confirm those separately or leave them as drafts.
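
One way to hold this gate is to tie each yes to the exact batch it was given for. A minimal sketch; `Batch`, its fields, and `may_send` are hypothetical names, not a mail connector API.

```python
from dataclasses import dataclass
from typing import FrozenSet, Set


@dataclass(frozen=True)
class Batch:  # hypothetical record; frozen so it can be stored in a set
    touch: int  # 1 is message one, 2 and up are follow-ups
    recipients: FrozenSet[str]
    schedule: str
    account: str

    def prompt(self) -> str:
        """State how many, to whom, on what schedule, and from which account."""
        names = ", ".join(sorted(self.recipients))
        return (
            f"Send {len(self.recipients)} messages to {names}, "
            f"{self.schedule}, from {self.account}?"
        )


def may_send(batch: Batch, approved: Set[Batch]) -> bool:
    # Only an exact match counts; anything else stays a draft.
    return batch in approved
```

Changing the touch number, a recipient, the schedule, or the account produces a different batch, which needs its own yes.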

**Gate:** prospects whose email address was inferred rather than verified are flagged and approved as their own group. Bounces at volume damage the owner's sending domain for months, and that damage reaches their real customer mail.
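
The split can be sketched as follows, using the `Contact confidence` column (verified, inferred, or unknown) from the `lead-finder` list. The helper name is a placeholder.

```python
from typing import Dict, List, Tuple

Row = Dict[str, str]


def split_by_verification(rows: List[Row]) -> Tuple[List[Row], List[Row]]:
    """Hypothetical helper: return (verified, inferred) groups for separate approval."""
    verified, inferred = [], []
    for row in rows:
        # In this sketch, anything not explicitly "verified" is treated as inferred.
        group = verified if row.get("Contact confidence") == "verified" else inferred
        group.append(row)
    return verified, inferred
```

Defaulting a missing status to inferred errs toward protecting the sending domain.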

Without a mail connector, this step runs draft-only, with each message formatted to paste anywhere.

## Step 4 — Log it (crm-autopilot)

Trigger the `crm-autopilot` skill workflow in log mode.

**In:** every touch that was sent or drafted, with its recipient, its date, and its position in the sequence.

**Out:** activity logged against the right contact and deal, a dated next step on every open row, and the rows that have gone quiet surfaced for the next pass.

**Gate:** CRM writes need the owner's approval. Contact creation is announced before it happens. Deal stage and amount are proposed, never written. Nothing is ever deleted.
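
These rules read as a small routing table. A minimal sketch; the action names and `route_crm_action` are assumptions, not HubSpot or `crm-autopilot` identifiers.

```python
# Hypothetical action names.
PROPOSE_ONLY = {"set_deal_stage", "set_deal_amount"}
PLAIN_WRITES = {"log_activity", "set_next_step"}


def route_crm_action(action: str, owner_approved: bool) -> str:
    """Return how the chain should handle one CRM action."""
    if action == "delete":
        return "refuse"  # approval does not unlock a delete
    if action in PROPOSE_ONLY:
        return "propose"  # shown to the owner, not written
    if not owner_approved:
        return "ask"
    if action == "create_contact":
        return "announce, then write"
    # Assumption: an unrecognized action goes back to the owner.
    return "write" if action in PLAIN_WRITES else "ask"
```

The delete and propose-only checks come before the approval check, so a yes cannot override them.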

Without a CRM, the log goes to the lightweight spreadsheet so the next run knows who was already contacted. Contacting someone twice with the same opener is a visible, avoidable mistake.

## Approval gates (must hold)

- No outreach sends without an explicit batch approval — drafts until then.
- Inferred contacts are flagged and approved separately from verified ones.
- No CRM write without a yes, and no deal created unprompted.
- No fabricated email address, phone number, or competitor fact enters the chain at any step.
- If a connector fails (Apollo, HubSpot, or mail), name it and ask whether to retry, fall back to files, or stop.
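
The connector-failure gate can be sketched as a loop in which the owner, not the chain, picks the next move. `ConnectorError`, `run_step`, and the answer strings are all hypothetical.

```python
from typing import Callable, TypeVar

T = TypeVar("T")


class ConnectorError(Exception):
    """Hypothetical error raised when a connector call fails."""


def run_step(
    name: str,
    call: Callable[[], T],
    fallback: Callable[[], T],
    ask: Callable[[str], str],
) -> T:
    while True:
        try:
            return call()
        except ConnectorError as error:
            # Name the connector and let the owner choose.
            choice = ask(f"{name} failed ({error}). Retry, fall back to files, or stop?")
            if choice == "retry":
                continue
            if choice == "files":
                return fallback()
            raise  # assumption: any other answer stops the run
```

There is no silent retry and no silent fallback; every failure produces a question.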

## What not to do

- **Do not skip the market step to get to the list faster.** It is what makes the reasons on each row specific instead of generic.
- **Do not pad the list.** Forty researched rows Ray Okonkwo will actually call beat five hundred scraped ones he bounces off.
- **Do not merge a company name into a template and call it personalized.** If the message could go to anyone with two words changed, it is not ready.
- **Do not treat one approval as approval for the chain.** The list, the copy, the send, and the CRM write are four separate decisions.
- **Do not send to inferred addresses in the same batch as verified ones.**
- **Do not treat a missing Apollo connection as a blocker.** Web research plus a customer export is a designed path.

## Output

**Deliver the pipeline package per the owner's stored output preference — never default to a markdown file.** Check the `## Business context` block's `Output preference` (shared style guide rule, `../../shared/artifact-style.md`):

- **Visual artifact (the default):** render the run as an HTML page in the house style — prospects found, drafted, and sent as stat tiles, the list as rows with each row's reason, and an inferred-contact pill where one applies. **Each drafted message is a copy block** so the owner can copy it and send it by hand.
- **docx / md / notion / canva preference:** deliver the same content in that form: a DOCX or markdown file, a Notion page created via the connector (named destination, never overwriting), or a Canva Doc created via the Canva connector (a new design each run, named with the date; tables become lists). If Notion or Canva is not connected, fall back to the visual artifact and tell the owner why.
- **Best for skill:** use the visual artifact — this output is a list the owner works from, not prose.
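
The choice above can be sketched as one lookup. This assumes the stored preference is a short string and connected tools are listed in lowercase; `resolve_output` is a hypothetical name.

```python
from typing import Optional, Set, Tuple


def resolve_output(
    preference: Optional[str], connected: Set[str]
) -> Tuple[str, Optional[str]]:
    """Hypothetical helper: return (format, note to tell the owner)."""
    choice = (preference or "").strip().lower()
    if choice in ("docx", "md"):
        return choice, None  # plain files need no connector
    if choice in ("notion", "canva"):
        if choice in connected:
            return choice, None
        return "html", f"{choice} is not connected, so this is the visual artifact"
    # No preference, or "best for skill": the visual artifact, not markdown.
    return "html", None
```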

End with a one-paragraph recap: what the market read said, how many prospects made the list and how it was built, how many messages were drafted versus sent and to whom, what was written to the CRM, and what still needs the owner.

Then one short close: the funnel is filled and every touch is logged. The natural next step is "leads are going cold" (`speed-to-lead`), which catches the replies and new inbound this outreach generates before they cool. Also nearby: "win back quiet customers" (`/reactivate`) for past customers who have stopped buying, and "is my marketing working" (`growth-pulse`) to see whether the pipeline push shows up in the numbers. Offer at most three, and skip any offer the owner already declined this session.
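
A minimal sketch of the offer rule, assuming declined offers are tracked by name for the session; `next_offers` is a hypothetical helper.

```python
from typing import List, Set

# Priority order: the natural next step comes first.
OFFERS = ["speed-to-lead", "/reactivate", "growth-pulse"]


def next_offers(declined: Set[str], limit: int = 3) -> List[str]:
    """Hypothetical helper: drop declined offers, then cap the count."""
    return [offer for offer in OFFERS if offer not in declined][:limit]
```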

## Using a tool that isn't listed

The connectors named in this skill are the tested paths, not the only ones allowed. If the owner wants this flow to use a tool that isn't connected or listed, offer `build-connector`. It checks the connector directory first and otherwise connects through Zapier, never hand-building against a raw API. Once the connection exists, the tool joins this skill like any other optional connector, under the same approval gates.
