---
name: growth-pulse
description: >
  Answers one question for an SMB owner — is the growth engine actually working?
  Pulls sales trend by channel, funnel conversion, campaign return, best and
  worst performing products, and customer sentiment from whatever is connected,
  then ends with the three growth actions worth taking this week. The growth-side
  twin of business-pulse, which covers the finance side. Use this whenever the
  owner asks how marketing or sales is performing, whether a campaign paid off,
  where leads are coming from, why the pipeline is stalling, which products are
  moving, or says anything like "is my marketing working," "growth check,"
  "how's the funnel," or "where should I put my money next month." Reach for it
  even when the owner names a single channel rather than growth overall.
---

# Growth Pulse

One page that answers whether the growth engine is working, and what to do about it this week.

Owners describe pulling numbers from three dashboards and trying to find the story themselves. The deliverable here is the story, not the dashboards.

## Step 1 — Pull everything in parallel

Dispatch all connector calls in a single batch. See `reference/data_sources.md` for the metric-to-tool mapping. Serial pulls turn this into a wait nobody sits through twice.

- **HubSpot** — deals by stage, new contacts, lead source, win rate, cycle time, stalled deals
- **PayPal, Stripe, Square** — revenue trend, transaction counts, refunds
- **Shopify** — orders, SKU-level revenue, repeat purchase rate
- **QuickBooks** — realized revenue, the number the books agree with
- **TikTok Ads** — last week's spend, impressions, clicks, results, and cost per result per campaign, from the native connector (`report_integrated_get`, last 7 days against the prior 7), so paid spend sits beside the sales it claims to drive
- **Mailchimp** — campaign, e-commerce, and audience-growth analytics, with revenue attribution on campaigns
- **Gmail or Microsoft 365** — inbound inquiry volume and response times
- **Public reviews** — recent ratings and review text, via web research
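
The "last 7 days against the prior 7" comparison only holds if the two windows are the same length and never overlap. A minimal sketch of that date arithmetic follows; `comparison_windows` is a hypothetical helper, and ending the current window yesterday is an assumption, not a connector requirement.

```python
from datetime import date, timedelta


def comparison_windows(today, days=7):
    """Hypothetical helper: return (current, prior) inclusive (start, end) pairs."""
    # Assumption: end yesterday so today's partial numbers are left out.
    current_end = today - timedelta(days=1)
    current_start = current_end - timedelta(days=days - 1)
    # The prior window ends the day before the current one starts.
    prior_end = current_start - timedelta(days=1)
    prior_start = prior_end - timedelta(days=days - 1)
    return (current_start, current_end), (prior_start, prior_end)


current, prior = comparison_windows(date(2025, 3, 15))
# current covers March 8 to 14, prior covers March 1 to 7
```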

If a source errors or is missing, record it and move on. This skill is designed to say something useful on one connector and something excellent on six.
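
The batch-and-record pattern can be sketched as follows, assuming each source is an async callable. `pull_all`, `fake_hubspot`, and `fake_shopify` are hypothetical stand-ins with made-up data, not real connector calls.

```python
import asyncio


async def pull_all(sources):
    """Hypothetical helper: run every pull at once, split results from failures."""
    names = list(sources)
    # return_exceptions=True keeps one failing source from aborting the batch.
    results = await asyncio.gather(
        *(sources[name]() for name in names), return_exceptions=True
    )
    data, missing = {}, {}
    for name, result in zip(names, results):
        if isinstance(result, BaseException):
            missing[name] = str(result)  # record the failure and move on
        else:
            data[name] = result
    return data, missing


async def fake_hubspot():
    return {"new_contacts": 12}  # made-up sample value


async def fake_shopify():
    raise ConnectionError("not connected")  # simulated missing source


data, missing = asyncio.run(
    pull_all({"hubspot": fake_hubspot, "shopify": fake_shopify})
)
```

Keeping `missing` as its own record means the failed sources can be named later instead of disappearing.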

**Zero connectors is a supported path.** Ask for exports (a CRM deal export, a sales report, an ads performance CSV) and build the same pulse from files. Say plainly that nothing is connected and name the exports you need rather than stalling.
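
As a rough sketch of the file path, an ads export is enough to produce cost per lead. The column names (`campaign`, `spend`, `leads`), the sample rows, and the `cost_per_lead` helper are all assumptions; real exports will label their columns differently.

```python
import csv
import io

# Hypothetical export: column names and values are made up.
ADS_EXPORT = """campaign,spend,leads
spring_promo,738,41
retargeting,200,0
"""


def cost_per_lead(csv_text):
    """Hypothetical helper: map each campaign to spend divided by leads."""
    costs = {}
    for row in csv.DictReader(io.StringIO(csv_text)):
        spend, leads = float(row["spend"]), int(row["leads"])
        # Zero leads has no cost per lead, so store None instead of dividing.
        costs[row["campaign"]] = spend / leads if leads else None
    return costs


costs = cost_per_lead(ADS_EXPORT)
# {'spring_promo': 18.0, 'retargeting': None}
```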

## Step 2 — Compute the five views

Read `reference/thresholds.md` for the cutoffs. Compute each view and assign it a status.

1. **Channel trend** — revenue by channel this period versus last, and versus the same period last year where available
2. **Funnel conversion** — leads in, qualified, opportunities, won; the conversion rate between each step and where the biggest drop-off sits
3. **Campaign return** — spend versus attributed revenue per campaign, and cost per lead
4. **Product performance** — top three and bottom three by revenue and by growth rate
5. **Customer sentiment** — recent review scores, review themes, disputes, churn signals
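
The channel trend and funnel conversion views come down to two small calculations. This is a minimal sketch, assuming "biggest drop-off" means the step with the lowest conversion rate; `period_change`, `funnel_conversion`, and the sample counts are hypothetical.

```python
def period_change(current, previous):
    """Hypothetical helper: fractional change, or None with no usable baseline."""
    if not previous:
        return None
    return (current - previous) / previous


def funnel_conversion(stages):
    """Hypothetical helper: per-step rates plus the weakest step."""
    steps = []
    for (start, n_start), (end, n_end) in zip(stages, stages[1:]):
        rate = n_end / n_start if n_start else None
        steps.append((start, end, rate))
    measurable = [step for step in steps if step[2] is not None]
    # Assumption: the biggest drop-off is the lowest conversion rate.
    weakest = min(measurable, key=lambda step: step[2], default=None)
    return steps, weakest


# Made-up sample counts, in funnel order.
stages = [("leads", 200), ("qualified", 120), ("opportunities", 30), ("won", 15)]
steps, weakest = funnel_conversion(stages)
# weakest is ('qualified', 'opportunities', 0.25)
```

Ranking by rate rather than by raw count keeps the widest stage from always looking like the worst one.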

A view with no data gets marked "n/a" and named in the appendix. It does not silently vanish.
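
One way to keep an empty view visible is to make "n/a" a status like any other. In this sketch, `assign_status` and the sample values are placeholders, and higher is assumed to be better; the cutoffs for each view live in `reference/thresholds.md`.

```python
def assign_status(value, good_at, warn_at):
    """Hypothetical helper: assumes a higher value is better."""
    if value is None:
        return "n/a"  # no data still yields a status
    if value >= good_at:
        return "good"
    if value >= warn_at:
        return "warn"
    return "critical"


# Made-up period-over-period changes; None means the view had no data.
views = {
    "channel_trend": 0.08,
    "funnel_conversion": -0.12,
    "customer_sentiment": None,
}
# Channel-trend cutoffs for revenue versus prior period in reference/thresholds.md,
# reused here for brevity; the other views have their own cutoffs in that file.
statuses = {
    name: assign_status(value, good_at=0.0, warn_at=-0.10)
    for name, value in views.items()
}
appendix = [name for name, status in statuses.items() if status == "n/a"]
```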

## Step 3 — Find the actual story

This is where the skill earns its keep. Five views on their own are still a dashboard. The job is to connect them.

The connections that matter most:

- **Spend rising while cost per lead rises** means the channel is saturating, not scaling
- **Strong lead volume with falling win rate** points at lead quality or response speed, not at marketing
- **One product carrying the whole trend** means the growth is more fragile than the total suggests
- **Sentiment dropping while revenue holds** is an early warning; the damage shows up in revenue two months later
- **A stage where the funnel drops off sharply** is usually worth more than any new campaign
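
The first four connections can be sketched as checks that span views. The key names and reading "strong" lead volume as "not falling" are this sketch's own choices, and the 50% product share cutoff comes from `reference/thresholds.md`; a match is a candidate for the story, not the story itself.

```python
def cross_view_signals(metrics):
    """Hypothetical helper: metrics holds fractional changes versus last period."""

    def rising(key):
        return metrics.get(key) is not None and metrics[key] > 0

    def falling(key):
        return metrics.get(key) is not None and metrics[key] < 0

    def holding(key):
        # Known and not falling; a missing metric never triggers a signal.
        return metrics.get(key) is not None and metrics[key] >= 0

    signals = []
    if rising("spend") and rising("cost_per_lead"):
        signals.append("channel saturating")
    if holding("leads") and falling("win_rate"):
        signals.append("lead quality or response speed")
    # This key is a share of revenue; above 50% is red in reference/thresholds.md.
    if (metrics.get("top_product_share_of_revenue") or 0) > 0.5:
        signals.append("growth rests on one product")
    if falling("sentiment") and holding("revenue"):
        signals.append("sentiment early warning")
    return signals


# Made-up sample values.
found = cross_view_signals(
    {"spend": 0.20, "cost_per_lead": 0.15, "sentiment": -0.05, "revenue": 0.0}
)
```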

Look for the single sentence that explains the period. Lead with it.

## Step 4 — Write the three actions

Unless nothing needs to change, every pulse ends with exactly three actions. Not five, and not a list of everything noticed.

Each action needs three things or it isn't an action:

- **What to do** — specific enough to start today
- **Why** — the number from this pulse that justifies it
- **What it's worth** — the rough size of the opportunity or the risk

Rank them by size of impact, not by ease. Owners can decide what's easy; only this pulse can tell them what's big.

If the honest answer is that nothing needs to change, say that. A pulse that manufactures three actions every week trains the owner to ignore them.
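
The selection rule can be sketched as a filter followed by a sort. `Action`, `top_actions`, and the sample candidates are hypothetical, and expressing worth as a single USD figure is an assumption.

```python
from dataclasses import dataclass
from typing import Optional


@dataclass
class Action:
    """Hypothetical shape for a candidate action."""

    what: str
    why: str
    worth_usd: Optional[float]  # assumption: impact as one rough USD figure


def top_actions(candidates, limit=3):
    """Drop incomplete candidates, then rank by impact. May return an empty list."""
    complete = [
        a for a in candidates if a.what and a.why and a.worth_usd is not None
    ]
    return sorted(complete, key=lambda a: a.worth_usd, reverse=True)[:limit]


# Made-up candidates; the last one has no sizing, so it is not an action.
ranked = top_actions([
    Action("Reply to stalled deals", "6 deals idle", 9000),
    Action("Pause weak campaign", "cost per lead doubled", 1200),
    Action("Restock top product", "sold out 4 days", 4000),
    Action("Answer recent reviews", "rating slipped", 500),
    Action("Refresh the logo", "looks dated", None),
])
```

The sketch never pads the list: an empty result is the cue to say that nothing needs to change.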

## Step 5 — Compose

Use the exact structure in `reference/output_template.md`. Include only sections with real data; views marked "n/a" are named in the appendix instead.

Writing rules:

- Numbers lead, words follow. Not "paid social performed well" but "paid social drove 41 leads at USD 18 each, down from USD 31 last month."
- Every number carries its comparison. A figure with no baseline is a missed insight.
- Name the specific campaign, product, channel, or customer. "Some campaigns underperformed" is unusable.
- No marketing vocabulary the owner doesn't use. Not "top of funnel velocity" but "how many new leads came in and how fast."
- If a section has nothing worth saying, write "No material change" and move on.
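
The first two rules can be enforced by making the baseline a required input. This is a sketch only: `lead_cost_line` is a hypothetical helper, and the wording for the unchanged and missing-baseline cases is assumed.

```python
def lead_cost_line(channel, leads, cost, prior_cost):
    """Hypothetical helper: state the numbers, then attach the comparison."""
    line = f"{channel} drove {leads} leads at USD {cost:.0f} each"
    if prior_cost is None:
        # Assumed wording: name the gap instead of printing a bare figure.
        return f"{line}, no baseline for last month"
    if round(cost) == round(prior_cost):
        return f"{line}, unchanged from last month"
    direction = "down" if cost < prior_cost else "up"
    return f"{line}, {direction} from USD {prior_cost:.0f} last month"


sentence = lead_cost_line("paid social", 41, 18, 31)
# paid social drove 41 leads at USD 18 each, down from USD 31 last month
```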

## Step 6 — Deliver the pulse page

In addition to the chat pulse (never as a replacement for it), deliver the full pulse according to the owner's stored output preference. Never default to a markdown file. Check `Output preference` in the `## Business context` block (shared style guide rule, `../../shared/artifact-style.md`):

- **Visual artifact (the default):** render the pulse as an HTML page in the house style. Each of the five views gets a panel; revenue trend, cost per lead, and win rate are stat tiles with their comparison as the context line; campaign return and product performance are tables with tabular-nums spend and revenue columns; each view's status becomes a status pill (good, warn, critical, or n/a in plain text); the three actions close the page in their own panel, ranked.
- **docx / md / notion / canva preference:** deliver the same content in that form: a DOCX or markdown file, a Notion page created via the connector (named destination, never overwriting), or a Canva Doc created via the Canva connector (a new design each run, named with the date; tables become lists). If Notion or Canva is not connected, fall back to the visual artifact and tell the owner why.
- **Best for skill:** use the visual artifact — five views compare best side by side on one screen.
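
The routing above can be sketched as one function that returns the format and, on a fallback, the reason to give the owner. `choose_format`, the lowercase string values, and the note wording are assumptions; the shared style guide remains the source of truth.

```python
def choose_format(preference, connected):
    """Hypothetical helper: return (format, note); note explains a fallback."""
    # Assumption: preferences and connector names are stored as plain strings.
    preference = (preference or "").strip().lower()
    if preference in ("docx", "md"):
        return preference, None
    if preference in ("notion", "canva"):
        if preference in connected:
            return preference, None
        return "visual artifact", f"{preference} is not connected"
    # No preference, "best for skill", or an unknown value: use the default.
    return "visual artifact", None


choice = choose_format("notion", connected={"canva"})
# ('visual artifact', 'notion is not connected')
```

Markdown is reachable only through an explicit `md` preference, never through the default branch.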

## Step 7 — Offer to save, once

After presenting, offer once to save the pulse as a file or post it to Slack. Posting to Slack is an outward write, so it happens only on an explicit yes; the offer is the approval gate. If the owner says yes, do it. If they decline or don't respond, move on. Do not ask twice.

Then close with a one-line summary of what the pulse found, the single most relevant next step, and at most two related ones:

- If the actions point at content or promotion: "what should I promote" runs `content-strategy`.
- If the funnel is the problem: "fill my funnel" runs `/grow-pipeline`.
- For the finance-side twin: "how's the business doing" runs `business-pulse`.

Max three offers. Never repeat an offer the owner declined this session.
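
Both limits fit in a short filter. This sketch assumes the offers arrive already ordered by relevance and that declines are tracked as a set for the session; `pick_offers` is a hypothetical helper.

```python
def pick_offers(ranked, declined, limit=3):
    """Hypothetical helper: skip declined offers, then cap the list."""
    # Filter before slicing so a declined offer does not use up a slot.
    return [offer for offer in ranked if offer not in declined][:limit]


# Assumed order: most relevant first.
offers = pick_offers(
    ["/grow-pipeline", "content-strategy", "business-pulse"],
    declined={"content-strategy"},
)
# ['/grow-pipeline', 'business-pulse']
```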

## Scope variants

Owners often want a slice rather than the whole pulse:

- **"How did the campaign do"** — campaign return only, plus the sentiment check
- **"How's the pipeline"** — funnel conversion and stalled deals only
- **"What's selling"** — product performance only
- **"Are we getting reviews"** — sentiment only
- **"Where should I spend next month"** — channel trend and campaign return, with the three actions weighted toward budget

Give them the slice they asked for. Don't force the full pulse on a narrow question.
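
The variants amount to a lookup from the owner's question to the parts worth computing. In this sketch the intent labels, the part names, and `parts_for` are hypothetical, and matching a question to a label is left out.

```python
FULL_PULSE = [
    "channel_trend",
    "funnel_conversion",
    "campaign_return",
    "product_performance",
    "customer_sentiment",
]

# Hypothetical intent labels, one per scope variant.
SCOPES = {
    "campaign": ["campaign_return", "customer_sentiment"],
    "pipeline": ["funnel_conversion", "stalled_deals"],
    "selling": ["product_performance"],
    "reviews": ["customer_sentiment"],
    "budget": ["channel_trend", "campaign_return", "budget_weighted_actions"],
}


def parts_for(intent):
    """Hypothetical helper: a known slice, or all five views otherwise."""
    return SCOPES.get(intent, FULL_PULSE)
```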

## What not to do

- **Do not ask permission before pulling data.** The skill was invoked. Run it.
- **Do not invent attribution.** If a campaign's revenue can't be traced, say the attribution is unavailable rather than assigning revenue on a guess. Fake attribution has moved real budgets.
- **Do not report CRM forecast value as revenue.** Deal values are hopes; invoices are facts. Label which is which.
- **Do not double-count across sources.** A Shopify order settled in Stripe is one sale. Pick one revenue source and name it.
- **Do not double-count inside one source.** The sales-by-customer summary returns both a parent summary row and a separate total row for the same customer. Filter out rows marked as totals before you rank customers or compute concentration; otherwise the same customer lands in the list twice and the concentration figure comes out too high.
- **Do not manufacture urgency.** If growth is steady, the pulse should read as steady.
- **Do not read expenses or margin from the QuickBooks P&L summary.** Total the rows (`../../shared/quickbooks-report-traps.md`, Trap 2).
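
The double-count inside one source is easiest to see with numbers. A minimal sketch follows, where `is_total` stands in for the metadata type that marks a row as a total; the field names (`customer`, `amount`, `is_total`), the sample rows, and `top_customer_share` are hypothetical and do not describe the real report schema.

```python
from collections import defaultdict

# Made-up rows; is_total stands in for the metadata type that marks total rows.
ROWS = [
    {"customer": "A", "amount": 600, "is_total": False},
    {"customer": "A", "amount": 600, "is_total": True},  # repeats the row above
    {"customer": "B", "amount": 300, "is_total": False},
    {"customer": "C", "amount": 100, "is_total": False},
]


def top_customer_share(rows):
    """Hypothetical helper: largest customer's share of the summed amounts."""
    by_customer = defaultdict(float)
    for row in rows:
        by_customer[row["customer"]] += row["amount"]
    total = sum(by_customer.values())
    return max(by_customer.values()) / total if total else None


inflated = top_customer_share(ROWS)  # 1200 / 1600 = 0.75
correct = top_customer_share(
    [row for row in ROWS if not row["is_total"]]
)  # 600 / 1000 = 0.6
```

In this sample, one leftover total row moves the top customer from 60% to 75% of sales.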

## Reference files

- `reference/data_sources.md` — connector to metric mapping, with fallbacks
- `reference/thresholds.md` — status cutoffs for each of the five views
- `reference/output_template.md` — exact output structure
- `reference/gotchas.md` — the failure modes that produce confidently wrong growth advice

## Using a tool that isn't listed

The connectors named in this skill are the tested paths, not a wall. If the owner wants this flow to use a tool that isn't connected or listed, offer `build-connector`, which checks the connector directory first, connects through Zapier otherwise, and never hand-builds against a raw API. Once the connection exists, the tool joins this skill like any other optional connector, under the same approval gates.
