# Data Sources

Which connector answers which part of the pulse. Pull in one parallel batch.

---

## HubSpot — the funnel

The spine of this skill. Without HubSpot or a CRM export, funnel conversion is unavailable and the pulse leans on revenue trend instead.

| View | What to pull |
|---|---|
| Funnel conversion | Deals by stage, with create and close dates |
| Lead volume | Contacts created in period, with source property |
| Lead source mix | Contacts grouped by original source |
| Win rate | Deals closed-won divided by deals resolved (closed-won plus closed-lost) |
| Cycle time | Median days from create to close, won deals only |
| Stalled deals | Open deals with no activity in 14+ days, or with a close date already in the past |
| Response speed | Time from contact creation to first logged activity |

**Careful with deal value.** It is a forecast, not revenue. Never present weighted pipeline as money earned.

**Fallback:** a CRM deal export as CSV gives the same funnel views.
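
A minimal sketch of win rate, cycle time, and stalled deals, assuming the deals have already been normalized from HubSpot or a CSV. The `Deal` shape, its field names, and the sample rows are hypothetical, not HubSpot property names. Treating a deal with no logged activity as idle since its create date is also an assumption.

```python
from dataclasses import dataclass
from datetime import date
from statistics import median
from typing import Optional


@dataclass
class Deal:
    # Hypothetical normalized shape, not HubSpot's schema.
    status: str  # "open", "won", or "lost"
    created: date
    close_date: Optional[date]
    last_activity: Optional[date]


def win_rate(deals):
    """Closed-won divided by resolved; open deals are left out of both sides."""
    won = sum(d.status == "won" for d in deals)
    resolved = sum(d.status in ("won", "lost") for d in deals)
    return won / resolved if resolved else None


def cycle_time_days(deals):
    """Median days from create to close, won deals only."""
    days = [(d.close_date - d.created).days
            for d in deals if d.status == "won" and d.close_date]
    return median(days) if days else None


def stalled_deals(deals, today, idle_days=14):
    """Open deals that are idle too long or past their close date."""
    stalled = []
    for d in deals:
        if d.status != "open":
            continue
        # Assumption: with no logged activity, idle time starts at creation.
        last_touch = d.last_activity or d.created
        idle = (today - last_touch).days >= idle_days
        overdue = d.close_date is not None and d.close_date < today
        if idle or overdue:
            stalled.append(d)
    return stalled


# Made-up rows for illustration.
deals = [
    Deal("won", date(2025, 3, 1), date(2025, 3, 11), date(2025, 3, 11)),
    Deal("won", date(2025, 3, 1), date(2025, 3, 21), date(2025, 3, 21)),
    Deal("lost", date(2025, 3, 2), date(2025, 3, 15), date(2025, 3, 15)),
    Deal("open", date(2025, 3, 1), date(2025, 4, 30), date(2025, 3, 10)),
    Deal("open", date(2025, 3, 20), date(2025, 4, 15), date(2025, 3, 28)),
]
print(round(win_rate(deals), 2))                      # 0.67
print(cycle_time_days(deals))                         # 15.0
print(len(stalled_deals(deals, date(2025, 3, 31))))   # 1
```

Returning `None` when nothing has resolved keeps "no data yet" distinct from a real 0% win rate.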

---

## Revenue sources

| Source | Best for |
|---|---|
| QuickBooks | Realized revenue — the number that ties to the books |
| Stripe, PayPal | Settlement timing, fees, refunds, subscription revenue |
| Square | In-person and per-location revenue |
| Shopify | Order counts, SKU-level revenue, repeat purchase rate |

**Pick one as the revenue source per pulse and say which.** When QuickBooks is connected, it wins — processors and storefronts then supply channel and product splits only. Summing across them double-counts, sometimes by more than double.
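
A small sketch of the pick-one rule. QuickBooks ranking first comes from this file; the function name and the amounts are made up for illustration.

```python
def pick_revenue_source(totals, chosen=None):
    """Return (source, revenue): QuickBooks when connected, else the one chosen source."""
    name = "quickbooks" if "quickbooks" in totals else chosen
    return name, totals.get(name)


# Made-up case: the same $1,000 of orders seen by three systems.
totals = {"shopify": 1000, "stripe": 1000, "quickbooks": 1000}
print(sum(totals.values()))         # 3000, the same sales counted three times
print(pick_revenue_source(totals))  # ('quickbooks', 1000)
```

The source name is returned with the number so the brief can state where the figure came from.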

**Then guard against double-counting inside that one source.** The QuickBooks sales-by-customer summary emits a parent summary row and a separate total row for the same customer whenever sub-customers or jobs exist. Both carry the same amount, and the report's own top-customer list contains both. Filter rows whose metadata type marks them as a total before ranking customers or computing concentration; otherwise one customer occupies two slots in the ranking and the concentration figure is inflated.
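
A sketch of the filter and its effect on a top-two concentration figure. The keys (`customer`, `amount`, `is_total`) and the amounts are the example's own; set `is_total` from the row's metadata type in the report response. The sample list has no sub-customer detail rows, and total revenue is passed in separately.

```python
def top_customers(rows, n):
    """Rank customers by amount after dropping total rows."""
    # is_total is True when the row's metadata type marks it as a total.
    kept = [r for r in rows if not r["is_total"]]
    return sorted(kept, key=lambda r: r["amount"], reverse=True)[:n]


def concentration(top_rows, total_revenue):
    """Share of total revenue held by the given rows."""
    return sum(r["amount"] for r in top_rows) / total_revenue


# Made-up rows: Acme has jobs, so it appears twice with the same amount.
rows = [
    {"customer": "Acme", "amount": 4000, "is_total": False},
    {"customer": "Total for Acme", "amount": 4000, "is_total": True},
    {"customer": "Birch", "amount": 3000, "is_total": False},
    {"customer": "Cedar", "amount": 2000, "is_total": False},
    {"customer": "Dune", "amount": 1000, "is_total": False},
]
total_revenue = 10000

unfiltered = sorted(rows, key=lambda r: r["amount"], reverse=True)[:2]
print(concentration(unfiltered, total_revenue))              # 0.8, Acme twice
print(concentration(top_customers(rows, 2), total_revenue))  # 0.7, Acme and Birch
```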

---

## Ad platforms

| Source | What to pull |
|---|---|
| TikTok Ads | Native connector. Call `advertiser_info_get` first to confirm the account, then `report_integrated_get` at campaign level for the last 7 days and the prior 7: spend, impressions, clicks, results, cost per result. The reads and traps are the same as in `ad-manager` (`../../ad-manager/SKILL.md`); read that file before the first call |
| Google Ads | Not wired into this skill — ask for a CSV export. The connector itself lives on `ad-manager` |
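
One way to build the "last 7 days and the prior 7" date ranges so they neither overlap nor leave a gap. Ending the current window yesterday (the last complete day) is an assumption, and the helper name is hypothetical.

```python
from datetime import date, timedelta


def comparison_windows(today, days=7):
    """Return two adjacent inclusive (start, end) ranges of equal length."""
    # Assumption: today is still in progress, so the window ends yesterday.
    end = today - timedelta(days=1)
    start = end - timedelta(days=days - 1)
    prior_end = start - timedelta(days=1)
    prior_start = prior_end - timedelta(days=days - 1)
    return (start, end), (prior_start, prior_end)


current, prior = comparison_windows(date(2025, 3, 15))
print(current[0], current[1])  # 2025-03-08 2025-03-14
print(prior[0], prior[1])      # 2025-03-01 2025-03-07
```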

**Attribution honesty.** Ad platforms report conversions they claim. The CRM reports leads it received. These rarely agree, and the gap is not a bug. Report both and name the gap rather than picking the flattering one.
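
A minimal sketch of what reporting both numbers can look like. The wording of the line, the function name, and the counts are illustrative assumptions, not a required format.

```python
def attribution_line(channel, platform_claimed, crm_recorded):
    """Show both counts and the signed gap; never collapse them into one."""
    gap = platform_claimed - crm_recorded
    return (f"{channel}: platform claims {platform_claimed} conversions, "
            f"CRM recorded {crm_recorded} leads (gap {gap:+d})")


# Made-up counts for illustration.
print(attribution_line("TikTok Ads", 40, 26))
# TikTok Ads: platform claims 40 conversions, CRM recorded 26 leads (gap +14)
```

The sign matters: a positive gap means the platform claims more than the CRM received, and a negative gap means the reverse.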

---

## Mailchimp — email as a channel

| View | What to pull |
|---|---|
| Campaign return | Campaign analytics with revenue attribution — opens, clicks, and attributed revenue per campaign |
| Channel trend | E-commerce analytics, for the email-attributed slice of revenue |
| Lead volume | Audience-growth analytics — subscribers added and lost in the period |

**Same attribution honesty applies.** Mailchimp's attributed revenue is Mailchimp's claim,
sitting next to the ad platform's claim and the CRM's record. Report it as the email
channel's own number and name the gap. Never fold it into a single blended figure.

**Mailchimp is read-and-draft only in this plugin.** It has no send path here, and its
campaign planner will refuse a single-campaign request — it produces multi-channel plans
only. Treat the audience list itself as unavailable for export unless a call actually
returns it.

**An auth or login error is connector health, not missing data.** If Mailchimp calls fail
with an expired login or authorization error, the appendix line should say "Mailchimp:
connection needs to be re-authorized — reconnect it in Connectors and rerun," not "no
email data." Name the fix, then continue the pulse without the email views. Before
writing that line, check where the error came from. The plugin's own registration
(`small-business:intuit-mailchimp`, the manifest key) can fail while the owner's
Mailchimp entry is live. If the owner's entry works, use it and say nothing about
reconnecting (`../../../shared/connector-neutrality.md`, "One connector, two registrations").
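
The decision can be sketched as follows. Only the manifest key comes from this file; `AuthError`, the callable-per-registration shape, the status strings, and trying the owner's entry first are assumptions for illustration.

```python
PLUGIN_KEY = "small-business:intuit-mailchimp"


class AuthError(Exception):
    """Hypothetical stand-in for an expired login or authorization error."""


def pull_mailchimp(registrations):
    """Return (data, status); ask for a reconnect only if every entry fails auth."""
    if not registrations:
        return None, "not_connected"
    # False sorts before True, so the owner's entry is tried before the plugin's.
    for name in sorted(registrations, key=lambda n: n == PLUGIN_KEY):
        try:
            return registrations[name](), "ok"
        except AuthError:
            continue
    return None, "reauthorize"


def expired():
    raise AuthError("login expired")


def live():
    return {"campaigns": 3}  # made-up payload


print(pull_mailchimp({PLUGIN_KEY: expired, "owner": live}))  # ({'campaigns': 3}, 'ok')
print(pull_mailchimp({PLUGIN_KEY: expired}))                 # (None, 'reauthorize')
```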

---

## Sentiment

| Source | What to pull |
|---|---|
| Public reviews | Recent Google, Yelp, and industry-site reviews via web research |
| PayPal, Stripe | Dispute and chargeback counts and reasons |
| Gmail or Microsoft 365 | Inbound complaints, cancellation requests, refund asks |
| HubSpot | Ticket volume and themes, if support runs through the CRM |

Sentiment is the leading indicator in this pulse. It tends to move before revenue does, which is why it is worth including.

---

## The uploaded-file path

A first-class mode, not a degraded one. Many owners in this segment have no clean connector on the growth side at all.

What to ask for, in plain language:

- "Export your deals from the CRM" — funnel conversion
- "Export your sales report for the month" — channel and product performance
- "Download the campaign performance CSV from Ads Manager" — campaign return
- "Paste in your recent reviews" — sentiment

Read the header row, map the columns, and build the identical pulse. If a needed column is absent, name it — "there's no source column, so I can't break leads out by channel" — rather than quietly dropping the view.
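
A minimal sketch of header mapping that names what is missing. The alias lists and the export are sample data; real exports vary by CRM.

```python
import csv
import io

# Sample aliases; extend them for each export format.
ALIASES = {
    "stage": {"stage", "deal stage"},
    "created": {"create date", "created"},
    "closed": {"close date", "closed"},
    "source": {"source", "original source", "lead source"},
}
VIEW_NEEDS = {
    "funnel conversion": ["stage", "created", "closed"],
    "leads by channel": ["source"],
}


def map_columns(header):
    """Map each known field to the first matching column in the header row."""
    mapped = {}
    for column in header:
        key = column.strip().lower()
        for field, names in ALIASES.items():
            if key in names:
                mapped.setdefault(field, column)
    return mapped


def missing_notes(mapped):
    """One plain-language note per column a view needs but the file lacks."""
    return [f"No {field} column, so {view} is unavailable"
            for view, fields in VIEW_NEEDS.items()
            for field in fields if field not in mapped]


upload = "Deal Stage,Create Date,Close Date,Amount\nProposal,2025-03-01,2025-03-20,1200\n"
header = next(csv.reader(io.StringIO(upload)))
mapped = map_columns(header)
print(mapped)                 # {'stage': 'Deal Stage', 'created': 'Create Date', 'closed': 'Close Date'}
print(missing_notes(mapped))  # ['No source column, so leads by channel is unavailable']
```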

---

## Parallel-pull rule

Every call goes out in one batch. This pulse routinely touches five or six systems.

Record failures internally and list them once in the appendix. Never surface a connector error in the middle of the brief — the owner asked about growth, not about integrations.
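
A sketch of the batch-and-collect pattern using `asyncio.gather`. The pull functions are hypothetical stand-ins for connector calls, and the failure text is made up. A source that needs ordered calls, such as the TikTok Ads account check before its report, can chain them inside its own pull function.

```python
import asyncio


async def pull_all(pulls):
    """Run every pull concurrently; split results from failures."""
    names = list(pulls)
    # return_exceptions=True keeps one failure from aborting the whole batch.
    results = await asyncio.gather(
        *(pulls[name]() for name in names), return_exceptions=True
    )
    data, failures = {}, []
    for name, result in zip(names, results):
        if isinstance(result, Exception):
            failures.append(f"{name}: {result}")  # held for the appendix
        else:
            data[name] = result
    return data, failures


# Hypothetical stand-ins for real connector calls.
async def pull_hubspot():
    await asyncio.sleep(0.01)
    return {"deals": 12}


async def pull_stripe():
    raise TimeoutError("timed out")


data, failures = asyncio.run(
    pull_all({"HubSpot": pull_hubspot, "Stripe": pull_stripe})
)
print(data)      # {'HubSpot': {'deals': 12}}
print(failures)  # ['Stripe: timed out']
```

The brief is built from `data`; `failures` is listed once, in the appendix.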
