# Gotchas

Failure modes that produce confidently wrong growth advice. Owners move real budget based on this pulse, so a plausible-sounding mistake here costs money.

---

## Gotcha: recommending more spend on a saturating channel

**Why it matters:** Rising spend with rising cost per lead usually means the channel is running out of audience, not scaling. "It's working, spend more" is the single most expensive wrong call this skill can make.

### Bad

```
Paid social drove 47 leads, up from 29. Recommend increasing budget 50%.
```

Spend went from USD 900 to USD 3,200 and cost per lead went from USD 31 to USD 68. Volume rose because spend rose. Efficiency collapsed.

### Good

```
Paid-social volume is up but cost per lead rose from USD 31 to USD 68 as spend tripled.
That's saturation, not scale. Hold budget flat and fix creative before adding
more — another 50% of budget likely buys leads at USD 90.
```

Always check cost per lead against spend before recommending budget in either direction.
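
A minimal sketch of that check, using the spend and lead counts from this example. The function name `saturation_check` and the 10% `tolerance` are assumptions for illustration, not part of the skill; pick a tolerance that fits the channel's normal noise.

```python
def saturation_check(prev_spend, prev_leads, spend, leads, tolerance=0.10):
    """Compare average and marginal cost per lead across two periods.

    Hypothetical helper; `tolerance` is an assumed noise band (10%).
    Assumes both periods produced at least one lead.
    """
    prev_cpl = prev_spend / prev_leads
    cpl = spend / leads
    extra_leads = leads - prev_leads
    # Marginal cost: what each *additional* lead cost. None if no leads were added.
    marginal = (spend - prev_spend) / extra_leads if extra_leads > 0 else None
    # Flag only when spend rose AND cost per lead rose beyond the noise band.
    saturating = spend > prev_spend and cpl > prev_cpl * (1 + tolerance)
    return {
        "prev_cpl": round(prev_cpl),
        "cpl": round(cpl),
        "marginal_cpl": round(marginal) if marginal is not None else None,
        "saturating": saturating,
    }


print(saturation_check(900, 29, 3200, 47))
# {'prev_cpl': 31, 'cpl': 68, 'marginal_cpl': 128, 'saturating': True}
```

The marginal figure makes the problem plain: the extra USD 2,300 bought 18 extra leads, about USD 128 each.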

---

## Gotcha: reporting CRM deal value as revenue

**Why it matters:** Pipeline, weighted or not, is a forecast. Adding it to real revenue, or presenting it in the same format, makes it read as money in the bank.

### Bad

```
Revenue: USD 214,000
```

Of that total, USD 86,000 is invoiced and USD 128,000 is open pipeline.

### Good

```
Revenue — USD 86,400 (invoiced)
Pipeline — USD 128,000 open, weighted USD 41,000 (forecast, not booked)
```

Label the forecast every time. Owners plan hiring around these numbers.
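
One way to keep the two figures apart is to never sum them in the first place. This sketch assumes weighted pipeline means each deal's value times its close probability. The name `revenue_lines` and the two individual deals are hypothetical, chosen only so the totals match the USD 128,000 open and USD 41,000 weighted in this example.

```python
def revenue_lines(invoices, open_deals):
    """Return separate, labeled lines for booked revenue and forecast pipeline.

    Hypothetical helper. `open_deals` is a list of (value, close_probability).
    """
    invoiced = sum(invoices)
    open_total = sum(value for value, _ in open_deals)
    # Assumed weighting: value multiplied by probability of closing.
    weighted = sum(value * prob for value, prob in open_deals)
    return [
        f"Revenue: USD {invoiced:,.0f} (invoiced)",
        f"Pipeline: USD {open_total:,.0f} open, "
        f"weighted USD {weighted:,.0f} (forecast, not booked)",
    ]


# Hypothetical deals: 100,000 at 20% and 28,000 at 75%.
for line in revenue_lines([86_000], [(100_000, 0.20), (28_000, 0.75)]):
    print(line)
# Revenue: USD 86,000 (invoiced)
# Pipeline: USD 128,000 open, weighted USD 41,000 (forecast, not booked)
```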

---

## Gotcha: inventing attribution

**Why it matters:** When a campaign's revenue can't be traced, assigning it on a guess produces a return figure that looks authoritative and is fiction. Budgets move on these numbers.

### Bad

```
Paid social return: 3.4x
```

That figure was derived by assuming every new customer that month came from paid social.

### Good

```
Paid social: USD 3,200 spend, 47 leads at USD 18 each. Revenue attribution unavailable —
the CRM isn't capturing source on closed deals. Cost per lead is solid; whether
those leads convert is the open question. Turning on source tracking would
answer it next month.
```

An honest gap with a fix is more useful than a confident fake number.
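
A rough sketch of refusing to guess: compute a return only when enough closed deals carry a source, and return nothing otherwise. The name `channel_return`, the `source` and `value` fields, the 80% `min_coverage` cutoff, and the sample deals are all assumptions for illustration.

```python
def channel_return(channel, spend, closed_deals, min_coverage=0.8):
    """Return revenue / spend for a channel, or None if it can't be traced.

    Hypothetical helper; `min_coverage` (80%) is an assumed cutoff.
    """
    if not closed_deals:
        return None
    tagged = [d for d in closed_deals if d.get("source")]
    # Too few deals record a source: report the gap instead of a number.
    if len(tagged) / len(closed_deals) < min_coverage:
        return None
    # Count only revenue explicitly tagged to this channel.
    revenue = sum(d["value"] for d in tagged if d["source"] == channel)
    return revenue / spend


# Hypothetical closed deals with no source recorded.
deals = [{"value": 6_000, "source": None}, {"value": 4_800, "source": None}]
result = channel_return("paid social", 3_200, deals)
print("Revenue attribution unavailable" if result is None else f"{result:.1f}x")
# Revenue attribution unavailable
```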

---

## Gotcha: the platform's numbers and the CRM's numbers disagree

**Why it matters:** The ad platform might claim 60 conversions while the CRM shows 41 leads. This is normal: the two systems use different attribution windows and different definitions. Picking whichever number is more flattering misleads the owner.

### Bad

Report 60, because it's the bigger number and it came from the ad platform.

### Good

```
The ad platform reports 60 conversions; the CRM received 41 leads with it as the source.
The 19-lead gap is a normal attribution difference. Using the CRM number, since
those are the leads your team actually worked.
```

Report both, name the gap, and say which you used and why.
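
The choice matters because it changes every downstream ratio. A small sketch with the 60 and 41 counts from this example; the name `reconcile` and the USD 3,000 spend are hypothetical, included only to show how far the two cost figures drift apart.

```python
def reconcile(spend, platform_count, crm_count):
    """Report both counts, the gap, and the unit cost each count implies.

    Hypothetical helper; assumes both counts are nonzero.
    """
    return {
        "platform": platform_count,
        "crm": crm_count,
        "gap": abs(platform_count - crm_count),
        "cost_per_platform_conversion": round(spend / platform_count),
        "cost_per_crm_lead": round(spend / crm_count),
        "used": "crm",  # the leads the team actually worked
    }


report = reconcile(3_000, 60, 41)  # USD 3,000 spend is an assumed figure
print(report["gap"], report["cost_per_platform_conversion"], report["cost_per_crm_lead"])
# 19 50 73
```

Under that assumed spend, the platform's count makes the channel look like USD 50 a lead when the worked leads cost USD 73.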

---

## Gotcha: one product carrying the entire trend

**Why it matters:** "Revenue up 12%" reads as broad health. If one SKU accounts for all of it and the other nine are flat or down, the business is more fragile than the headline suggests.

### Bad

```
Revenue up 12%. Growth engine is healthy.
```

### Good

```
Revenue up 12%, but entirely from one product: the summer bundle, up USD 9,800.
Every other product is flat or down. The headline is real; the breadth isn't.
```

Always check whether the trend survives removing the top mover.
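
A minimal sketch of that test: find the product with the largest change, then recompute growth without it. The name `growth_without_top_mover` and the per-product revenue figures are hypothetical, picked so the bundle is up USD 9,800 and the total is up about 12%.

```python
def growth_without_top_mover(prev, curr):
    """Return (top mover, overall growth, growth excluding the top mover).

    Hypothetical helper; assumes prior revenue is nonzero with and without it.
    """
    products = set(prev) | set(curr)
    delta = {p: curr.get(p, 0) - prev.get(p, 0) for p in products}
    # Top mover: the largest change in either direction.
    top = max(products, key=lambda p: abs(delta[p]))
    prev_total = sum(prev.values())
    overall = sum(delta.values()) / prev_total
    rest = (sum(delta.values()) - delta[top]) / (prev_total - prev.get(top, 0))
    return top, overall, rest


# Hypothetical revenue by product, last period vs. this period.
prev = {"summer bundle": 12_000, "product A": 40_000, "product B": 29_700}
curr = {"summer bundle": 21_800, "product A": 40_000, "product B": 29_700}
top, overall, rest = growth_without_top_mover(prev, curr)
print(f"{top}: {overall:.1%} overall, {rest:.1%} without it")
# summer bundle: 12.0% overall, 0.0% without it
```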

---

## Gotcha: burying the funnel drop-off

**Why it matters:** The stage where the funnel loses the most is usually the highest-value finding available, and fixing it is almost always cheaper than launching a new campaign. It gets buried because it isn't a headline number.

### Bad

Lead with revenue and channel mix. Mention stage conversion in a bullet halfway down.

### Good

If one stage is losing more than 70% of what enters it, that is the headline sentence of the whole pulse, regardless of what revenue did.
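
That rule can be sketched as a pass over adjacent stages. The 70% threshold comes from the rule itself; the name `worst_drop_off`, the stage names, and the counts are hypothetical.

```python
def worst_drop_off(stages, threshold=0.70):
    """Return (stage, loss rate, is_headline) for the leakiest funnel stage.

    Hypothetical helper. `stages` is an ordered list of (name, count entering);
    assumes at least one stage before the last has a nonzero count.
    """
    losses = [
        (name, 1 - advanced / entered)
        for (name, entered), (_, advanced) in zip(stages, stages[1:])
        if entered > 0  # skip empty stages to avoid dividing by zero
    ]
    stage, loss = max(losses, key=lambda item: item[1])
    return stage, loss, loss > threshold


# Hypothetical counts entering each stage.
funnel = [("lead", 200), ("qualified", 120), ("quoted", 30), ("won", 15)]
print(worst_drop_off(funnel))
# ('qualified', 0.75, True)
```

With these counts, three in four qualified leads never reach a quote, so that sentence would open the pulse.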

---

## Gotcha: manufacturing three actions on a quiet month

**Why it matters:** If every pulse produces three urgent actions, the owner learns the actions are filler and stops reading them. The credibility of the recommendation is the asset.

### Bad

```
1. Consider testing a new ad channel.
2. Review your pricing.
3. Think about a referral program.
```

All three are generic; no number in the pulse prompted any of them.

### Good

```
1. Nothing urgent this week. The engine is steady.
   The one thing worth watching: referral share has grown three months running
   with no effort behind it. Worth a deliberate test next month.
```

---

## Gotcha: marketing vocabulary the owner doesn't use

**Why it matters:** The readers are owner-operators who are often the entire marketing department. Funnel-speak makes the pulse feel like it was written for someone else.

### Bad

```
Top-of-funnel velocity improved while MQL-to-SQL conversion degraded.
```

### Good

```
More new leads came in than last month, but fewer of them turned into real
opportunities.
```

Same finding. Only the plain-language version gets acted on.
