# Output Template

One page. The story first, the numbers underneath, three actions at the end.

---

## Structure

```
## Growth pulse — <period>

<One sentence: what this period actually says about the growth engine.>

### The numbers

**Revenue** — <value>, <delta> · <channel breakdown in one line>
**Leads** — <count>, <delta> · <top source>
**Win rate** — <percent>, <delta>
**Ad return** — <multiple> on <spend> · <cost per lead, with trend>
**Sentiment** — <score>, <delta> · <dispute or churn signal>

### What's working

- <Specific, with the number>

### What isn't

- <Specific, with the number and the likely cause>

### Do these three things

1. **<Action>** — <why, citing the number> · <what it's worth>
2. **<Action>** — <why> · <what it's worth>
3. **<Action>** — <why> · <what it's worth>

<Appendix: sources unavailable this run, if any.>
```

Omit any section with no data, and never print an empty header. If a section is empty because a source was unavailable, name that source in the appendix.
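
If the page is assembled in code, the omit-empty rule can be enforced in one place. A minimal sketch, assuming each section arrives as a header plus a list of already formatted lines; `render_sections` is a hypothetical helper, not part of this skill.

```python
# Hypothetical helper: the input shape (header, lines) is an assumption.
def render_sections(sections: list[tuple[str, list[str]]]) -> str:
    """Join sections into one page body, skipping any section with no content."""
    blocks = []
    for header, lines in sections:
        # Blank strings do not count as data.
        content = [line for line in lines if line.strip()]
        if not content:
            continue  # no data, so the header is never printed
        blocks.append("\n".join([f"### {header}", "", *content]))
    return "\n\n".join(blocks)


page = render_sections([
    ("What's working", ["- Referral revenue is up 22% with no spend behind it."]),
    ("What isn't", []),  # dropped entirely
])
print(page)
```

The header and its lines are emitted together, so a header cannot appear without content under it.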

---

## Worked example

```
## Growth pulse — July

Lead volume is the best it's been all year, but the funnel is losing those
leads at the quote stage.

### The numbers

**Revenue** — USD 86,400, up 4% vs. June · 61% direct, 24% paid social, 15% referral
**Leads** — 112, up 38% vs. June · paid social is the top source at 47
**Win rate** — 11%, down from 19%
**Ad return** — 2.1x on USD 3,200 · cost per lead USD 18, down from USD 31
**Sentiment** — 4.4 stars, flat · 1 dispute, no change

### What's working

- Paid social is performing better than it ever has. Cost per lead fell 42% to USD 18
  and volume nearly doubled. The creative refresh on Jun 12 is the likely cause.
- Referral revenue is up 22% with no spend behind it.

### What isn't

- 38% more leads produced 4% more revenue. The funnel is losing them: 68 leads
  reached quote stage and 12 closed. That single step is where the growth went.
- Median first response is 31 hours. Paid-social leads arrive at all hours and sit
  overnight.

### Do these three things

1. **Fix quote-stage follow-up.** 56 quoted deals went nowhere last month. At
   the current average deal of USD 740, recovering even a quarter of them is
   ~USD 10,000. This is the largest number on the page.
2. **Answer inbound faster.** 31 hours to first response on leads that cost USD 18
   each. Same-day replies would likely move win rate more than any new campaign.
3. **Hold paid-social spend where it is.** It is performing, but do not scale yet —
   one more month of data will show whether USD 18 per lead holds at higher volume.

Sources unavailable this run: Google Ads (not connected here; export a CSV and
I'll add it next time).
```

Notice the shape. The headline names the problem. The actions are ranked by money, not by ease. The third action is a deliberate "don't do anything yet," which is a real recommendation.
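
The arithmetic behind the ranking is short enough to check. A minimal sketch using the July figures, under two assumptions the example does not state: win rate is closed deals over all leads, and actions with no dollar estimate rank after priced ones. `Action` and `rank_actions` are hypothetical names.

```python
from dataclasses import dataclass
from typing import Optional


@dataclass
class Action:  # hypothetical record, for illustration only
    title: str
    value_usd: Optional[float] = None  # None when no estimate is defensible


def rank_actions(actions: list[Action], limit: int = 3) -> list[Action]:
    """Order by dollar value, highest first, and keep at most `limit` actions."""
    # Assumption: unpriced actions go last. sorted() is stable, so they keep
    # their input order.
    ordered = sorted(actions, key=lambda a: (a.value_usd is None, -(a.value_usd or 0)))
    return ordered[:limit]


# Inputs from the worked example.
leads, quoted, closed, avg_deal = 112, 68, 12, 740

win_rate = round(closed / leads * 100)   # 11 (assumed definition: closed / leads)
cpl_drop = round((31 - 18) / 31 * 100)   # 42
stalled = quoted - closed                # 56
recoverable = stalled * 0.25 * avg_deal  # 10360.0, reported as ~USD 10,000

ranked = rank_actions([
    Action("Answer inbound faster"),
    Action("Hold paid-social spend where it is"),
    Action("Fix quote-stage follow-up", recoverable),
])
for position, action in enumerate(ranked, start=1):
    print(position, action.title)
```

Leaving `value_usd` as `None` keeps an unpriced action on the list without inventing a figure for it.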

---

## When the honest answer is "steady"

Do not manufacture drama. A calm month should read calm, even if that leaves fewer than three actions:

```
## Growth pulse — July

Nothing moved much. Revenue, leads, and win rate are all within a few points
of June, and sentiment is unchanged.

...

### Do these three things

1. **Nothing urgent this week.** The engine is steady. The one thing to watch
   is referral share, which has grown three months running with no effort
   behind it. That earns a deliberate test next month.
```

A pulse that invents three urgent actions on every run trains the owner to stop reading it.
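
"Within a few points" can be made explicit so the call is consistent from run to run. A minimal sketch, assuming a 5-point threshold (a placeholder, since this template does not set one) and a hypothetical `is_steady` helper. Revenue and leads are percent changes; win rate is a change in percentage points.

```python
# Hypothetical helper: the 5-point default is an assumption, tune it per business.
def is_steady(deltas: dict[str, float], threshold: float = 5.0) -> bool:
    """Return True when every metric moved no more than `threshold` points."""
    # An empty dict means no data, which is not the same as steady.
    return bool(deltas) and all(abs(d) <= threshold for d in deltas.values())


# Deltas from the worked example: win rate fell from 19% to 11%.
busy_july = {"revenue": 4, "leads": 38, "win_rate": -8}
# Made-up deltas for a calm month, for illustration only.
calm_july = {"revenue": 2, "leads": -3, "win_rate": 1}

print(is_steady(busy_july))  # False
print(is_steady(calm_july))  # True
```

A single-period check like this misses slow trends such as three months of referral growth, so it decides the tone of the page, not what is worth mentioning.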

---

## When data is missing

Name each missing source once, at the bottom, and say what would fix it:

```
Sources unavailable this run: HubSpot (auth expired; reconnect to restore funnel
conversion), Google Ads (not connected here; export the campaign CSV).
```

Never surface a connector error mid-brief, and never let a missing source remove a section silently.
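
One way to satisfy both rules is to catch failures while gathering data and hold them for the footer. A minimal sketch, assuming each source is a zero-argument function; `SourceUnavailable`, `collect`, and the fetchers are hypothetical stand-ins, not a real connector API.

```python
from typing import Any, Callable


class SourceUnavailable(Exception):
    """Hypothetical error carrying the cause and the owner's fix."""

    def __init__(self, reason: str, fix: str):
        super().__init__(reason)
        self.reason = reason
        self.fix = fix


def collect(fetchers: dict[str, Callable[[], Any]]) -> tuple[dict[str, Any], str]:
    """Run every fetcher; return the data plus one footer line for the failures."""
    data, missing = {}, []
    for name, fetch in fetchers.items():
        try:
            data[name] = fetch()
        except SourceUnavailable as exc:
            # Record the failure instead of printing it mid-brief.
            missing.append(f"{name} ({exc.reason}; {exc.fix})")
    footer = f"Sources unavailable this run: {', '.join(missing)}." if missing else ""
    return data, footer


def fetch_sales() -> dict[str, int]:  # hypothetical source that succeeds
    return {"revenue_usd": 86_400}


def fetch_google_ads() -> dict[str, int]:  # hypothetical source that fails
    raise SourceUnavailable("not connected here", "export the campaign CSV")


data, footer = collect({"Sales": fetch_sales, "Google Ads": fetch_google_ads})
print(footer)
```

Every source ends up either in `data` or in the footer, so none can drop out unmentioned. When all sources respond, the footer is empty and the appendix is omitted.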
