# Thresholds

Status cutoffs for each view. These are small-business (SMB) defaults; tune them to the owner's actual targets.

Any threshold still marked "confirm with owner" should produce a one-line note at the top of the first pulse so the owner knows to correct it.
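
One way to produce those notes is sketched here, assuming each threshold is stored as a dict. The `confirmation_notes` function, the `name` and `confirm_with_owner` keys, and the note wording are all hypothetical.

```python
def confirmation_notes(thresholds, is_first_pulse):
    """Return one single-line note per unconfirmed threshold, first pulse only."""
    if not is_first_pulse:
        return []
    # Hypothetical keys: "name" and "confirm_with_owner".
    return [
        f"{t['name']} uses a default cutoff. Confirm it matches your target."
        for t in thresholds
        if t.get("confirm_with_owner")
    ]


thresholds = [
    {"name": "Win rate", "confirm_with_owner": True},
    {"name": "Return on ad spend"},
]
print(confirmation_notes(thresholds, is_first_pulse=True))
```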

---

## Channel trend

**Revenue versus prior period**
- Green: flat or growing
- Yellow: down 0% to 10%
- Red: down more than 10%

**Revenue versus same period last year**
- Green: up 10% or more
- Yellow: down up to 5%, flat, or up less than 10%
- Red: down more than 5%

**Channel concentration**
- Green: no single channel above 60% of revenue
- Yellow: one channel above 60%, up to 80%
- Red: one channel above 80% (a fragility flag even when the trend is up)
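
A minimal sketch of the three channel checks, mainly to pin down the boundary values. It assumes revenue arrives as plain numbers and that a value sitting exactly on a cutoff takes the better color. The function names and sample figures are hypothetical.

```python
def pct_change(current, baseline):
    """Fractional change, e.g. -0.10 for a 10% decline."""
    if baseline <= 0:
        raise ValueError("baseline must be positive")
    # Round away float noise so exact-cutoff values compare cleanly.
    return round((current - baseline) / baseline, 6)


def revenue_vs_prior(current, prior):
    change = pct_change(current, prior)
    if change >= 0:
        return "green"
    return "yellow" if change >= -0.10 else "red"


def revenue_vs_last_year(current, last_year):
    change = pct_change(current, last_year)
    if change >= 0.10:
        return "green"
    return "yellow" if change >= -0.05 else "red"


def channel_concentration(revenue_by_channel):
    """Return (status, name of the largest channel)."""
    total = sum(revenue_by_channel.values())
    top = max(revenue_by_channel, key=revenue_by_channel.get)
    share = round(revenue_by_channel[top] / total, 6)
    # Assumption: exactly 60% is green and exactly 80% is yellow.
    if share <= 0.60:
        return "green", top
    return ("yellow" if share <= 0.80 else "red"), top


# Hypothetical figures: revenue is growing but depends on one channel.
print(revenue_vs_prior(105, 100))                            # green
print(channel_concentration({"online": 85, "retail": 15}))   # ('red', 'online')
```

The concentration check runs independently of the trend checks, so a growing business can still be flagged as fragile.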

---

## Funnel conversion

**Lead volume versus prior period**
- Green: flat or growing
- Yellow: down 0% to 20%
- Red: down more than 20%

**Win rate**
- Green: 20% or higher (confirm with owner; this varies enormously by industry)
- Yellow: 10% to under 20%
- Red: below 10%

**Stage drop-off**
- Green: no single stage loses more than 50% of what enters it
- Yellow: one stage loses more than 50%, up to 70%
- Red: one stage loses more than 70% (almost always the highest-value finding in the pulse)
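
Drop-off is measured against what enters each stage, not against the top of the funnel. A sketch, assuming an ordered list of `(stage, count entering)` pairs where each stage's survivors are the next stage's entries. The function name, stage names, and counts are hypothetical.

```python
def worst_stage_dropoff(stages):
    """Return (status, stage name, fraction lost) for the leakiest stage."""
    worst_stage, worst_loss = None, 0.0
    # Assumption: the count entering stage N+1 is the count that survived stage N.
    for (name, entered), (_, advanced) in zip(stages, stages[1:]):
        if entered == 0:
            continue  # nothing entered, so there is no rate to compute
        loss = round((entered - advanced) / entered, 6)
        if loss > worst_loss:
            worst_stage, worst_loss = name, loss

    if worst_loss <= 0.50:
        status = "green"
    elif worst_loss <= 0.70:
        status = "yellow"
    else:
        status = "red"
    return status, worst_stage, worst_loss


# Hypothetical funnel: 120 leads qualify, but only 30 get a quote.
funnel = [("lead", 200), ("qualified", 120), ("quote", 30), ("won", 18)]
print(worst_stage_dropoff(funnel))  # ('red', 'qualified', 0.75)
```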

**Response speed**
- Green: median first response under 1 hour
- Yellow: 1 to 24 hours
- Red: over 24 hours

Response speed deserves more attention than one small metric would suggest. Inbound leads go cold fast, and slow response is the cheapest problem on this list to fix.
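
A sketch of the response check, assuming first-response times are already converted to hours per lead. The function name and sample values are hypothetical.

```python
from statistics import median


def response_speed(hours_to_first_response):
    """Status from the median first-response time, in hours."""
    # Assumption: the list holds one value per lead that got a response.
    typical = median(hours_to_first_response)
    if typical < 1:
        return "green"
    return "yellow" if typical <= 24 else "red"


# Hypothetical values: one very slow reply does not move the median much.
print(response_speed([0.5, 0.75, 30]))  # green
```

Because the median ignores outliers, a green status can still hide a few badly neglected leads, and leads with no response at all are not counted here.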

---

## Campaign return

**Return on ad spend**
- Green: 3x or better
- Yellow: 1.5x to under 3x
- Red: below 1.5x

**Cost per lead, trend**
- Green: flat or falling
- Yellow: rising 0% to 25%
- Red: rising more than 25%

A rising cost per lead alongside rising spend means the channel is saturating. More budget will not fix it, and recommending more budget there is the most common way this pulse gives bad advice.
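
A sketch that computes both campaign statuses and the saturation warning together, so a budget recommendation can check it first. It assumes return on ad spend is attributed revenue divided by spend, cost per lead is spend divided by leads, and the trend compares against the prior period. The function, keys, and figures are hypothetical.

```python
def campaign_status(prior, current):
    """prior and current are dicts with hypothetical keys: spend, leads, revenue."""
    # Assumption: revenue is the amount attributed to this campaign.
    roas = current["revenue"] / current["spend"]
    if roas >= 3:
        roas_status = "green"
    else:
        roas_status = "yellow" if roas >= 1.5 else "red"

    # Cost per lead in each period, and its fractional change.
    cpl_prior = prior["spend"] / prior["leads"]
    cpl_current = current["spend"] / current["leads"]
    cpl_change = round((cpl_current - cpl_prior) / cpl_prior, 6)
    if cpl_change <= 0:
        cpl_status = "green"
    else:
        cpl_status = "yellow" if cpl_change <= 0.25 else "red"

    # Saturation: cost per lead and spend are both rising.
    saturating = cpl_change > 0 and current["spend"] > prior["spend"]
    return {"roas": roas_status, "cpl": cpl_status, "saturating": saturating}


# Hypothetical: 50% more spend, same number of leads.
prior = {"spend": 1000, "leads": 50, "revenue": 4000}
current = {"spend": 1500, "leads": 50, "revenue": 4800}
print(campaign_status(prior, current))
# {'roas': 'green', 'cpl': 'red', 'saturating': True}
```

In the sample, return on ad spend is still green at 3.2x, so looking at that number alone would point toward more budget for a saturating channel.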

---

## Product performance

**Top and bottom**
- Always name the top 3 and bottom 3 by revenue
- Flag any product whose revenue moved more than 25% in either direction

**Concentration**
- Green: top product under 30% of revenue
- Yellow: 30% to 50%
- Red: above 50% (name the product, because the overall trend is really that one product's trend)
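
A sketch of the product view, assuming revenue per product for two periods and that "moved more than 25%" is measured against the prior period. The function name, product names, and figures are hypothetical.

```python
def product_summary(prior, current):
    """prior and current map product name to revenue."""
    ranked = sorted(current, key=current.get, reverse=True)

    # Assumption: movement is relative to the prior period.
    # Products with no prior revenue are skipped, since no percentage exists.
    movers = [
        name for name in ranked
        if prior.get(name, 0) > 0
        and round(abs(current[name] - prior[name]) / prior[name], 6) > 0.25
    ]

    top_share = round(current[ranked[0]] / sum(current.values()), 6)
    if top_share < 0.30:
        concentration = "green"
    else:
        concentration = "yellow" if top_share <= 0.50 else "red"

    return {
        "top": ranked[:3],
        "bottom": ranked[-3:],
        "movers": movers,
        "concentration": (concentration, ranked[0]),
    }


# Hypothetical revenue by product.
prior = {"A": 40, "B": 20, "C": 10, "D": 10, "E": 5, "F": 2}
current = {"A": 55, "B": 20, "C": 12, "D": 7, "E": 4, "F": 2}
print(product_summary(prior, current))
```

With fewer than six products, the top and bottom lists overlap, which is worth saying in the pulse rather than listing the same product twice.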

---

## Customer sentiment

**Average review score, trailing 90 days**
- Green: 4.3 or higher
- Yellow: 3.8 to under 4.3
- Red: below 3.8

**Review score trend**
- Green: flat or improving
- Yellow: down up to 0.3 points
- Red: down more than 0.3 points

**Disputes and chargebacks**
- Green: under 0.5% of transactions
- Yellow: 0.5% to 1%
- Red: above 1%

**Repeat purchase rate**
- Green: flat or improving
- Red: down more than 10% versus prior period
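
A sketch of the four sentiment checks. It assumes reviews are `(date, score)` pairs and returns no status for a repeat purchase decline of up to 10%, since only green and red are defined for that check. The function names and sample values are hypothetical.

```python
from datetime import date, timedelta
from statistics import mean


def review_score(reviews, as_of):
    """Status of the average score over the trailing 90 days."""
    start = as_of - timedelta(days=90)
    recent = [score for day, score in reviews if start < day <= as_of]
    if not recent:
        return None  # no recent reviews, so no status to report
    average = round(mean(recent), 6)
    if average >= 4.3:
        return "green"
    return "yellow" if average >= 3.8 else "red"


def review_trend(current, prior):
    # Rounding keeps float noise from pushing an exact 0.3 drop into red.
    drop = round(prior - current, 6)
    if drop <= 0:
        return "green"
    return "yellow" if drop <= 0.3 else "red"


def dispute_rate(disputes, transactions):
    rate = disputes / transactions
    if rate < 0.005:
        return "green"
    return "yellow" if rate <= 0.01 else "red"


def repeat_purchase(current_rate, prior_rate):
    # Only green and red are defined, so a decline of up to 10% has no status.
    change = round((current_rate - prior_rate) / prior_rate, 6)
    if change >= 0:
        return "green"
    return None if change >= -0.10 else "red"


# Hypothetical reviews: the January score falls outside the window.
reviews = [(date(2024, 1, 5), 1), (date(2024, 5, 1), 4), (date(2024, 6, 1), 5)]
print(review_score(reviews, as_of=date(2024, 6, 30)))  # green
```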

---

## A note on applying these

Thresholds set the status color. They do not write the finding.

"Win rate is yellow" is not useful. "Win rate fell to 14% from 22%, and the drop is entirely in leads from the trade show list" is. Use the cutoffs to decide what deserves attention, then go look at why.
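
One way to start looking at why is to split the metric by lead source and find the segment that moved most. This sketch assumes win rate is wins divided by leads. The function is hypothetical, and the counts are made up to reproduce the 22% to 14% example.

```python
def explain_win_rate(prior, current):
    """prior and current map lead source to (wins, leads)."""

    def overall(period):
        # Assumption: win rate is total wins over total leads.
        wins = sum(w for w, _ in period.values())
        leads = sum(n for _, n in period.values())
        return wins / leads

    # Per-source (before, after) rates for sources present in both periods.
    rates = {
        source: (prior[source][0] / prior[source][1],
                 current[source][0] / current[source][1])
        for source in prior
        if source in current
    }
    worst = max(rates, key=lambda s: rates[s][0] - rates[s][1])
    before, after = rates[worst]
    return (
        f"Win rate went from {overall(prior):.0%} to {overall(current):.0%}; "
        f"largest drop is {worst} ({before:.0%} to {after:.0%})."
    )


# Made-up counts for illustration.
prior = {"referral": (11, 50), "trade show list": (11, 50)}
current = {"referral": (11, 50), "trade show list": (3, 50)}
print(explain_win_rate(prior, current))
# Win rate went from 22% to 14%; largest drop is trade show list (22% to 6%).
```

This only catches a source whose own rate fell. A shift in lead mix toward a weaker source lowers the overall rate too and needs a separate look.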
