# Candidate communications

Everyone who applied hears back. Every message is drafted in the owner's voice and sent only with approval.

Read [the shared voice profile](../../../shared/voice-profile.md) before drafting. When a four-truck company sends a hiring email that sounds like a corporate HR department, it reads as fake, and candidates notice.

---

## Why every candidate gets a reply

For an SMB this is reputation management, not courtesy. The candidate who never heard back tells people. In a trade in a mid-size town, that reaches the exact person the owner wants to hire next year.

It is also cheap. Three drafted messages cover the entire field.

---

## Invite to interview

Short. The point is to get a time on the calendar, not to sell the job yet.

Carries: that they are moving forward, what the interview is (who, how long, in person or by phone), two or three specific time options, and anything to bring (license, references, tools).

```
Hi Marcus,

Thanks for applying for the commercial service tech role. I'd like to talk.

It's about 45 minutes with me at the shop on Vernon. Any of these work?
  Tue Jul 29, 8am
  Tue Jul 29, 2pm
  Thu Jul 31, 8am

Bring your 608 card if you have it handy.

Thanks, Ray
```

---

## Hold

For strong candidates who are not first in line. Tell them honestly that they are still in the running, and give a date.

Carries: that they are under consideration, roughly where things stand, and a specific date by which they will hear. The date is the whole value of the message.

```
Hi Dana,

Wanted to update you rather than leave you hanging. You're still in
consideration for the service tech role — I'm talking to a couple of people
this week and will know by Friday Aug 8.

I'll let you know either way by then.

Thanks, Ray
```

**Then actually follow up on that date.** A hold message with a broken promise is worse than no message. Put the date on the calendar as part of sending it.
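
One way to get the date onto a calendar is an all-day iCalendar (`.ics`) event. This is a minimal sketch, not a required format: the function names, the `PRODID` value, the summary wording, and the year 2025 are all assumptions. It also skips line folding, so it assumes a short summary.

```python
from datetime import date, datetime, timedelta, timezone
from uuid import uuid4


def escape_text(value: str) -> str:
    """Escape the characters iCalendar reserves in text values (hypothetical helper)."""
    # Backslash goes first so the later escapes are not doubled.
    for raw, escaped in (("\\", "\\\\"), (";", "\\;"), (",", "\\,"), ("\n", "\\n")):
        value = value.replace(raw, escaped)
    return value


def hold_follow_up_ics(candidate: str, role: str, promised: date) -> str:
    """Return an all-day reminder for the date promised in a hold (hypothetical helper)."""
    stamp = datetime.now(timezone.utc).strftime("%Y%m%dT%H%M%SZ")
    # DTEND is exclusive, so a one-day event ends on the following date.
    end = promised + timedelta(days=1)
    summary = escape_text(f"Follow up with {candidate} ({role})")
    lines = [
        "BEGIN:VCALENDAR",
        "VERSION:2.0",
        "PRODID:-//example//hiring-screener//EN",  # assumed placeholder value
        "BEGIN:VEVENT",
        f"UID:{uuid4()}",
        f"DTSTAMP:{stamp}",
        f"DTSTART;VALUE=DATE:{promised:%Y%m%d}",
        f"DTEND;VALUE=DATE:{end:%Y%m%d}",
        f"SUMMARY:{summary}",
        "END:VEVENT",
        "END:VCALENDAR",
    ]
    # iCalendar lines end in CRLF; long-line folding is left out of this sketch.
    return "\r\n".join(lines) + "\r\n"


# Assumed year: Aug 8 falls on a Friday in 2025.
reminder = hold_follow_up_ics("Luis T.", "service tech", date(2025, 8, 8))
```

Feeding the same date value to both the message and the reminder keeps the two from drifting apart.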

---

## Decline

Kind, prompt, honest. In that order.

Carries: a clear no, thanks for the time they spent, and by default nothing else. It does not need a reason, and it must never carry an invented one.

```
Hi Sam,

Thanks for applying for the service tech role, and for taking the time.

We're moving forward with other candidates for this one. I appreciate you
putting your name in.

Thanks, Ray
```

**Fast beats gentle.** Two weeks of silence costs the owner far more goodwill than a clear no on day three. Send declines as soon as the decision is real.

---

## Reasons in a decline

**Do not invent one.** "We went with someone with more experience" when that is not what happened is a lie the candidate may be able to check, and it is the kind that circulates.

**A specific reason is a gift when it is factual and the candidate can act on it:**

```
For what it's worth: the 608 Universal is the piece that ruled it out for
this role. If you get it, send me a note — we hire a couple of times a year.
```

That is honest and actionable, and it keeps a good person available.

**When the reason is a judgment call rather than a fact, stay general.** Kind and vague beats specific and arguable. Never write a reason that touches anything from the off-limits list, even as a compliment.

---

## Special cases

**The internal or referred candidate.** The owner may want to make that call personally. Ask before drafting anything.

**The overqualified applicant.** Being overqualified is not a rejection reason on its own; it calls for a conversation. Flag it for the owner rather than deciding it.

**The candidate who applied before.** Note it. Someone applying a second time is showing real interest, and the owner will want to know.

**The angry reply to a decline.** Draft nothing automatically. Show it to the owner and let them decide whether to respond at all.
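
The four cases come down to one check before drafting: may a draft be written yet, and what does the owner need to hear? A minimal sketch, where the `Candidate` fields and the `triage` function are hypothetical names:

```python
from dataclasses import dataclass


@dataclass
class Candidate:  # hypothetical record; field names are assumptions
    name: str
    internal_or_referred: bool = False
    overqualified: bool = False
    applied_before: bool = False
    angry_reply: bool = False


def triage(c: Candidate) -> tuple[bool, list[str]]:
    """Return (may_draft, notes_for_owner). Hypothetical helper."""
    may_draft = True
    notes = []
    if c.internal_or_referred:
        may_draft = False  # ask the owner first
        notes.append(f"{c.name}: internal or referred. Handle personally?")
    if c.overqualified:
        # Flag it for the owner rather than deciding it.
        notes.append(f"{c.name}: looks overqualified. Your call.")
    if c.applied_before:
        # Worth noting, but it does not block a draft.
        notes.append(f"{c.name}: has applied before.")
    if c.angry_reply:
        may_draft = False  # the owner decides whether to respond at all
        notes.append(f"{c.name}: angry reply to a decline. Respond at all?")
    return may_draft, notes
```

The checks are separate `if` statements because one person can fit several cases, such as a referral who also applied last year.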

---

## Approval

**Every message and every calendar invite is shown to the owner before it sends.** No exceptions, and no batch goes out unseen.

Present them grouped, with counts, so approving forty is one decision and not forty:

```
Ready to send, pending your yes:
  3 interview invites — Marcus R., Dana W., Priya S. (times below)
  2 holds — through Aug 8 — Luis T., Ana G.
  31 declines — Alvarez, Brennan, Cho, Deng, Ferro, … (full list below)
  4 question emails — the "cannot assess" group — Kim, Osei, Vance, Whitlock

Want to read any of them before I send?
```

**Name every recipient, including the declines.** A bare count of 31 is unauditable, and the whole point of the approval step is that the owner can spot the name that is in the wrong group.

A misdirected rejection cannot be recalled, and a decline sent to someone who was supposed to get an invite is the kind of mistake an owner remembers for years.
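
Two sorting mistakes can be caught before the owner sees the list: a name in two groups, and an applicant in none. A minimal sketch, assuming names are unique within the batch; `approval_summary`, its parameters, and the line layout are illustrative, not a fixed format.

```python
from collections import Counter


def approval_summary(applicants: list[str], groups: dict[str, list[str]]) -> str:
    """Build the grouped approval list, naming every recipient (hypothetical helper)."""
    # Assumption: a name identifies one person. Use email addresses if it does not.
    counts = Counter(name for names in groups.values() for name in names)

    repeated = sorted(name for name, n in counts.items() if n > 1)
    if repeated:
        raise ValueError(f"Listed more than once: {', '.join(repeated)}")

    missing = sorted(set(applicants) - set(counts))
    if missing:
        raise ValueError(f"Would never hear back: {', '.join(missing)}")

    lines = ["Ready to send, pending your yes:"]
    for label, names in groups.items():
        if names:  # skip empty groups
            # The count comes from the list itself, so the two always match.
            lines.append(f"  {len(names)} {label}: {', '.join(names)}")
    lines += ["", "Want to read any of them before I send?"]
    return "\n".join(lines)


# Shortened sample batch, for illustration only.
summary = approval_summary(
    ["Marcus R.", "Priya S.", "Luis T.", "Ana G."],
    {"interview invites": ["Marcus R.", "Priya S."], "holds": ["Luis T.", "Ana G."]},
)
```

These checks cannot tell that someone sits in the wrong single group. Only the owner reading the names catches that.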

**Without a mail connector**, the same grouped list is the deliverable: every message in full, labelled with its recipient, ready for the owner to paste and send. That is not a lesser result, because the writing and the sorting were the work.
