# Gotchas

Failure modes that produce an unfair shortlist, an indefensible one, or a candidate experience that costs the owner their reputation.

---

## Gotcha: screening without a rubric

**Why it matters:** With no rubric, scoring runs on impressions. Impressions are where bias lives, and there is nothing to show the owner or the candidate when someone asks why.

### Bad

```
"I've read all 40. Here are the 5 strongest."
```

Strongest by what measure? Nobody can check it, including the model that wrote it.

### Good

```
"Before I read any of these — there's no scoring rubric from the job post.
Ten minutes to build one and every score afterward is defensible. Want to
do that now?"
```

---

## Gotcha: scoring something the rubric does not name

**Why it matters:** Several off-rubric factors are unlawful to score on, all of them are noise, and the owner cannot see it happening because the score looks the same either way.

### Bad

```
Candidate 12: 5 years commercial rooftop, strong diagnostics.
Note: two-year gap 2022-2024, and the resume has several typos.
```

Neither of those is in the rubric. Both just moved the ranking.

### Good

```
Candidate 12: 5 years commercial rooftop (3), diagnostics on packaged
units (3), direct customer contact (2). Work orders and controls not
evidenced — scored as dashes.
73.3 points earned of 80 assessed weight = 92.
Evidence quoted for each.
```

That number is reproducible: 35 + 25 + (20 × 2/3) = 73.3 points earned, and 73.3 divided by the 80 points of weight actually assessed is about 92%. The 20 points behind the two dashes drop out of both the numerator and the denominator, per `rubric.md`.
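
A minimal sketch of that arithmetic, using the 0 to 3 scale per criterion and the 15/5 split of the unassessed 20 points from `rubric.md`. The function name and the criterion keys are hypothetical; `rubric.md` remains the source of truth.

```python
from typing import Dict, Optional

MAX_SCORE = 3  # each criterion is scored 0 to 3, per rubric.md


def rubric_score(weights: Dict[str, int],
                 scores: Dict[str, Optional[int]]) -> Optional[int]:
    """Hypothetical helper: 0-100 score over assessed weight. None is a dash."""
    # Refuse anything the rubric does not name, such as a gap or typos.
    unknown = set(scores) - set(weights)
    if unknown:
        raise ValueError(f"not in the rubric: {sorted(unknown)}")

    earned = 0.0
    assessed = 0
    for criterion, weight in weights.items():
        score = scores.get(criterion)
        if score is None:
            continue  # a dash adds to neither the numerator nor the denominator
        earned += weight * score / MAX_SCORE
        assessed += weight

    if assessed == 0:
        return None  # nothing was evidenced, so there is no score to report
    return round(100 * earned / assessed)


# Hypothetical keys; the weights are the ones in rubric.md.
weights = {"rooftop": 35, "diagnostics": 25, "customer_contact": 20,
           "work_orders": 15, "controls": 5}
candidate_12 = {"rooftop": 3, "diagnostics": 3, "customer_contact": 2,
                "work_orders": None, "controls": None}

print(rubric_score(weights, candidate_12))  # prints 92
```

Raising an error on an unknown key, instead of ignoring it, makes an off-rubric factor visible the moment someone tries to score it.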

Never raise the employment gap yourself. If the owner brings it up first, say plainly that it cannot be scored, and offer the legitimate alternative: an interview question you can draft for them. It is never a score.

---

## Gotcha: the prestige proxy

**Why it matters:** School name, resume polish, and job-title inflation all track money and schooling far more than they track competence in the work. In the trades particularly, the best candidate frequently has the worst-looking document.

### Bad

Rank the tidy two-page resume from the well-known company above the one-page list from the small shop, without comparing what each person actually did.

### Good

Strip names, schools, and formatting before scoring. Compare the described work against the criteria. Bring identity back only once the ranking is done.
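
One way to sketch that order of operations, assuming each application is already plain text split into hypothetical `name`, `school`, and `work` fields. The keyword counter is a toy stand-in for real rubric scoring, and all names here are illustrative.

```python
from typing import Callable, Dict, List, Tuple


def blind(candidate: Dict[str, str]) -> str:
    """Hypothetical helper: return only the described work, identity removed."""
    text = candidate["work"]
    for field in ("name", "school"):  # assumed field names
        if candidate[field]:
            text = text.replace(candidate[field], "[redacted]")
    return " ".join(text.split())  # collapse whitespace and line layout


def rank_blind(candidates: List[Dict[str, str]],
               score: Callable[[str], int]) -> List[Tuple[str, int]]:
    """Score blinded text, sort, and only then reattach names."""
    scored = [(score(blind(c)), i) for i, c in enumerate(candidates)]
    scored.sort(key=lambda pair: pair[0], reverse=True)
    return [(candidates[i]["name"], points) for points, i in scored]


def toy_score(text: str) -> int:
    """Stand-in for rubric scoring: count criterion keywords in the text."""
    return sum(word in text.lower() for word in ("rooftop", "diagnostics"))


applicants = [
    {"name": "Candidate A", "school": "State Tech",
     "work": "Led   vendor meetings after State Tech."},
    {"name": "Candidate B", "school": "",
     "work": "Rooftop units, diagnostics."},
]

print(rank_blind(applicants, toy_score))
# prints [('Candidate B', 2), ('Candidate A', 0)]
```

The scorer only ever receives a string, so it has no identity field to look at. Exact-match redaction will miss nicknames and abbreviations, so the blinded text still deserves a read before scoring.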

---

## Gotcha: rejecting for a missing fact

**Why it matters:** People who are bad at resumes are not necessarily bad at the job. Silently dropping them is how a small business loses the hire it wanted over a formatting problem.

### Bad

```
Candidate 23: no EPA cert listed. Declined.
```

### Good

```
Candidate 23: cannot assess — 608 not mentioned, everything else scores
well. Drafted a two-line question. 4 candidates are in this band.
```
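
The difference between the two outcomes is treating "not mentioned" as a third state rather than as "no". A minimal sketch, assuming each must-have is recorded as met, confirmed absent, or unknown; the function name, band labels, and keys are hypothetical.

```python
from typing import Dict, List, Optional, Tuple


def triage(must_haves: Dict[str, Optional[bool]]) -> Tuple[str, List[str]]:
    """Hypothetical helper. True = met, False = confirmed absent, None = not mentioned."""
    absent = [name for name, met in must_haves.items() if met is False]
    if absent:
        return "draft decline", absent  # the candidate confirmed they lack it

    unknown = [name for name, met in must_haves.items() if met is None]
    if unknown:
        return "cannot assess", unknown  # ask a question instead of declining

    return "score", []


# Assumed key for the 608 certification.
print(triage({"epa_608": None}))  # prints ('cannot assess', ['epa_608'])
```

The `is False` check matters: a plain `not met` would also match `None` and decline the candidate for a fact they simply left off.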

---

## Gotcha: the invented rejection reason

**Why it matters:** It is a lie the candidate can sometimes check, and in a mid-size town that story circulates. It also invites an argument the owner never needed to have.

### Bad

```
"We've decided to go with candidates who have more experience."
```

Written about someone with more experience than the person hired.

### Good

Either a true and useful reason:

```
"The 608 Universal is what ruled it out for this role. If you get it,
send me a note."
```

Or no reason at all, kindly. Both are honest. The invented middle is not.

---

## Gotcha: silence

**Why it matters:** The two-week no-reply costs more goodwill than any decline. The candidate tells people, and in a trade in a mid-size town that reaches the person the owner wants to hire next year.

### Bad

Send the three invites. Deal with the other 37 later, which means never.

### Good

Draft all 40 replies in the same pass. Declines go out as soon as the decision is final, not when the role closes.
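
Whether a pass is complete can be checked mechanically: every applicant has exactly one draft. A small sketch, assuming applicants are identified by number; the function name is hypothetical.

```python
from collections import Counter
from typing import List, Tuple


def reply_gaps(applicants: List[int],
               drafted_for: List[int]) -> Tuple[List[int], List[int]]:
    """Hypothetical helper: return (applicants with no draft, with more than one)."""
    counts = Counter(drafted_for)  # a Counter reports 0 for missing keys
    missing = [a for a in applicants if counts[a] == 0]
    duplicated = [a for a in applicants if counts[a] > 1]
    return missing, duplicated


# Assumption: applicants are numbered 1 to 40, and only three invites are drafted.
everyone = list(range(1, 41))
missing, duplicated = reply_gaps(everyone, [1, 2, 3])
print(len(missing), len(duplicated))  # prints 37 0
```

The pass is done when both lists are empty. The duplicate check also catches a candidate who ended up with both an invite and a decline.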

---

## Gotcha: sending without approval

**Why it matters:** A rejection sent to the person who was supposed to get an interview cannot be recalled. It is the kind of mistake an owner remembers for years, and it is one mis-sorted list away.

### Bad

Send the batch and report it afterward.

### Good

```
Ready to send, pending your yes:
  3 interview invites — Marcus O., Dana R., Priya S.
  2 holds through Aug 8 — Luis T., Ana G.
  31 declines — Alvarez, Brennan, Cho, Deng, Ferro, … (full list below)
  4 question emails (cannot-assess) — Kim, Osei, Vance, Whitlock
Want to read any before I send?
```

Grouped, so approving forty is one decision. But it is still a decision.
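
One way to enforce that decision is to tie the approval to the exact summary the owner read. A minimal sketch: the function names and batch layout are hypothetical, and `send` stands in for whatever email tool is connected.

```python
from typing import Callable, Dict, List, Optional


def summarize(batch: Dict[str, List[str]]) -> str:
    """Hypothetical helper: one line per group, with count and full name list."""
    return "\n".join(f"{len(names)} {group}: {', '.join(names)}"
                     for group, names in batch.items())


def send_batch(batch: Dict[str, List[str]], approved_summary: Optional[str],
               send: Callable[[str, str], None]) -> int:
    """Send only if the owner approved a summary matching this batch."""
    if approved_summary != summarize(batch):
        raise PermissionError("batch not approved, or changed since approval")
    sent = 0
    for group, names in batch.items():
        for name in names:
            send(group, name)
            sent += 1
    return sent


batch = {"interview invites": ["Marcus O.", "Dana R.", "Priya S."],
         "holds": ["Luis T.", "Ana G."]}
outbox = []

shown_to_owner = summarize(batch)
# Assumption: the owner has read shown_to_owner and said yes.
count = send_batch(batch, shown_to_owner,
                   lambda group, name: outbox.append((group, name)))
print(count)  # prints 5
```

Comparing against the summary instead of a yes/no flag means that moving a name to another group after approval blocks the send until the owner sees the new list.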

---

## Gotcha: deciding the hire

**Why it matters:** The owner has context no resume carries — a reference they trust, how the person fits the crew, what happened in the room. Presenting a ranking as a decision takes that away and puts the responsibility somewhere it does not belong.

### Bad

```
"Marcus is your hire."
```

### Good

```
"Ranked by the rubric: Marcus 89, Dana 84, Priya 81. Evidence on each below.
Dana scores lower on rooftop specifically but higher on customer contact,
which you weighted at 20 — worth a look if that's the bigger gap on the crew."
```

---

## Gotcha: auto-creating the payroll record

**Why it matters:** Pay rate, classification, and start date have legal and tax consequences. A misclassification found six months later is expensive, and nobody remembers who typed it.

### Bad

Push the new hire to Gusto as part of the onboarding checklist.

### Good

Show the exact values, confirm each with the owner, then hand off. When employee-versus-contractor or exempt-versus-non-exempt status is genuinely unclear, say so and point the owner to their accountant rather than picking one.
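
A minimal sketch of that check, assuming the owner's confirmations are recorded field by field. The field names, messages, and sample values are hypothetical, and nothing here calls a payroll system.

```python
from typing import Dict, List, Optional

FIELDS = ("pay_rate", "classification", "start_date")  # assumed field names


def handoff_blockers(proposed: Dict[str, Optional[str]],
                     confirmed: Dict[str, str]) -> List[str]:
    """Hypothetical helper: list what still blocks the payroll handoff."""
    blockers = []
    for field in FIELDS:
        value = proposed.get(field)
        if value is None and field == "classification":
            blockers.append("classification unclear: ask the accountant")
        elif value is None:
            blockers.append(f"{field} missing")
        elif confirmed.get(field) != value:
            # The owner must have confirmed this exact value.
            blockers.append(f"{field} not confirmed: {value}")
    return blockers


# Illustrative values only; None marks a classification nobody should guess.
proposed = {"pay_rate": "30.00/hour", "classification": None,
            "start_date": "Aug 18"}
print(handoff_blockers(proposed, {"pay_rate": "30.00/hour"}))
# prints ['classification unclear: ask the accountant', 'start_date not confirmed: Aug 18']
```

The handoff happens only when the list is empty, and there is deliberately no default value for classification.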
