# Onboarding

From "they said yes" to the end of the first 30 days.

---

## The checklist

Six groups. Generate the checklist as soon as the owner picks a candidate, with a responsible person and a due date on every line.

**Paperwork.** Offer letter, employment agreement, right-to-work and tax-withholding forms, direct deposit, emergency contact, any policy acknowledgments, and role-specific items such as a driving record consent for a driving role or certification copies where the work requires them. In the US, the forms are the I-9 with its supporting documents, the W-4, and the state equivalent; elsewhere, substitute the local equivalents per `Country` in the `## Business context` block.

**Payroll and benefits.** Employee record, pay rate, pay schedule, classification, tax withholding, benefits enrollment and its deadline, PTO accrual start.

**Access and accounts.** Email, phone, any software they need, building or shop keys, alarm code, vehicle assignment and fuel card.

**Equipment.** Tools, laptop or tablet, uniforms, PPE, vehicle. Order them early enough that day one is not spent waiting.

**People and schedule.** Who they report to, who they shadow in week one, the day-one schedule hour by hour, and introductions to everyone they will work with.

**Learning.** The SOPs relevant to the role, in reading order, from whatever the business already has written down. Safety and compliance training with its deadline. The first-week goal, stated concretely.
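
The rule above (six groups, a person and a date on every line) is easy to check mechanically. A minimal sketch, assuming each task's due date is an offset in days from the start date. `Item`, `build_checklist`, the offsets, the sample tasks, and the assignments to Ray and Marcus are all hypothetical.

```python
from datetime import date, timedelta
from typing import NamedTuple

GROUPS = (
    "Paperwork", "Payroll and benefits", "Access and accounts",
    "Equipment", "People and schedule", "Learning",
)


class Item(NamedTuple):  # hypothetical shape of one checklist line
    group: str
    task: str
    assignee: str
    due: date


def build_checklist(start, rows):
    """Turn (group, task, assignee, day_offset) rows into dated items."""
    items = []
    for group, task, assignee, offset in rows:
        if group not in GROUPS:
            raise ValueError(f"unknown group: {group}")
        if not assignee.strip():
            raise ValueError(f"no one is assigned to: {task}")
        items.append(Item(group, task, assignee, start + timedelta(days=offset)))

    # Reject a checklist that skips any of the six groups.
    missing = set(GROUPS) - {item.group for item in items}
    if missing:
        raise ValueError(f"empty groups: {sorted(missing)}")
    return sorted(items, key=lambda item: item.due)


# Hypothetical rows; a negative offset means "before day one".
checklist = build_checklist(date(2025, 3, 5), [
    ("Paperwork", "Offer letter signed", "Ray", -9),
    ("Payroll and benefits", "Pay details confirmed", "Ray", -5),
    ("Access and accounts", "Keys and alarm code tested", "Marcus", -1),
    ("Equipment", "Uniforms and PPE ordered", "Marcus", -7),
    ("People and schedule", "Day-one schedule written", "Ray", -2),
    ("Learning", "Safety training done", "Marcus", 2),
])
```

Sorting by due date rather than by group puts the longest lead times at the top, where they get done first.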

---

## The payroll handoff

Hand off to `payroll-prep` and Gusto with: legal name, start date, pay rate and basis, classification (employee or contractor, exempt or non-exempt), work location, and pay schedule.

**The owner confirms every one of those values before anything is created.** Wage, classification, and start date carry legal and tax consequences, and a misclassification is expensive to unwind months later.

**Never create a payroll record automatically.** Show the values, get an explicit yes on each, then hand off.

**Classification is not a guess.** If it is unclear whether a role is employee or contractor, or exempt or non-exempt, say so and refer the owner to their accountant or counsel. Getting it wrong is a real liability, and this skill is not the place to decide it.
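
These rules amount to a gate in front of the handoff. A minimal sketch, assuming the owner's yes is recorded as the exact value they approved. The field names, the `"unclear"` marker, the function name, and the sample values are hypothetical, not the `payroll-prep` or Gusto interface, and nothing here creates a record.

```python
# Hypothetical field names for the six handoff values, with rate and basis split.
REQUIRED = (
    "legal_name", "start_date", "pay_rate", "pay_basis",
    "classification", "work_location", "pay_schedule",
)


def handoff_blockers(values, confirmed):
    """List reasons the handoff cannot proceed; an empty list means go."""
    blockers = []
    for field in REQUIRED:
        value = values.get(field)
        if value in (None, ""):
            blockers.append(f"{field}: missing")
        elif field == "classification" and value == "unclear":
            # Never resolved here, even if the owner said yes to it.
            blockers.append(f"{field}: refer to accountant or counsel")
        elif confirmed.get(field) != value:
            # Covers both "no yes yet" and "value changed after the yes".
            blockers.append(f"{field}: needs owner confirmation")
    return blockers


# Hypothetical hire; every value below is made up for illustration.
values = {
    "legal_name": "Sample Hire", "start_date": "2025-03-03",
    "pay_rate": "28.00", "pay_basis": "hourly",
    "classification": "employee, non-exempt",
    "work_location": "Main shop", "pay_schedule": "biweekly",
}
confirmed = dict(values)        # the owner said yes to each value
values["pay_rate"] = "29.00"    # then the rate was edited
print(handoff_blockers(values, confirmed))
```

Storing the approved value instead of a yes/no flag means any later edit voids the approval for that field.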

---

## Offer letter and signatures

The offer letter states role, start date, pay, classification, reporting line, and any conditions, such as a background check, license verification, or probation period.

**With DocuSign connected**, route for signature. **Without it**, produce the DOCX and PDF for the owner to send. Either way, the owner approves the exact document and the recipient before it goes anywhere.

**Do not send an offer before the owner has confirmed the numbers in it.** An offer letter is a commitment, and a wrong rate is hard to walk back once it is in writing.
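
One way to make "the exact document and the recipient" checkable is to fingerprint both at approval time. A minimal sketch, assuming a SHA-256 hash of the file bytes stands in for the document. The function names, route labels, and sample data are hypothetical, and no DocuSign call is shown.

```python
import hashlib


def fingerprint(document, recipient):
    """Identify one exact file sent to one exact address."""
    return hashlib.sha256(document).hexdigest(), recipient.strip().lower()


def route_offer(document, recipient, approved, docusign_connected):
    """Pick a delivery route, or refuse if anything changed since approval."""
    if fingerprint(document, recipient) != approved:
        return "blocked: owner must approve this version"
    # Hypothetical labels for the two routes described above.
    return "docusign" if docusign_connected else "owner sends DOCX and PDF"


# Hypothetical letter contents and address.
letter = b"Offer: technician, 28.00 per hour"
approved = fingerprint(letter, "hire@example.com")
print(route_offer(letter, "hire@example.com", approved, docusign_connected=True))
```

Any edit to the file, even one digit in the rate, changes the hash and sends the letter back to the owner.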

---

## Day one

A bad first day is the most common cause of a hire not sticking, and it is entirely preventable. Almost always it is the same failure: their access does not work and nobody knows what they should be doing.

The day-one schedule is specific:

```
7:00  Ray - welcome, paperwork, walk the shop
8:00  Marcus - truck, tools, inventory
9:00  Ride along with Marcus, 3 service calls
3:00  Ray - questions, what week 1 looks like
```

**Confirm access works the day before, not the morning of.** Email, keys, alarm code, vehicle. This is the single highest-value item on the checklist.

---

## The first 30 days

Three checkpoints, on the calendar before day one:

**End of week 1.** Do they have what they need? What is unclear? Cheap to fix now.

**Day 14.** How is the work going? This is the first real feedback, and it runs in both directions.

**Day 30.** An honest read on fit against the rubric that got them hired: the same criteria, now with evidence from actual work. This is the moment to address a mismatch, and the one small businesses tend to skip and then regret at month six.
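
All three checkpoints, plus the day-before access check, follow from the start date. A minimal sketch, assuming a Monday-to-Friday week, the start date counted as day 1, "end of week 1" taken as day 7, and weekend dates moved back to Friday. Holidays are ignored, and the function names and sample date are hypothetical.

```python
from datetime import date, timedelta


def back_to_weekday(day):
    """Move a Saturday or Sunday back to the preceding Friday."""
    while day.weekday() >= 5:  # Monday is 0, Saturday is 5, Sunday is 6
        day -= timedelta(days=1)
    return day


def onboarding_dates(start):
    """Return the dates to put on the calendar before day one."""
    # Assumption: the start date is day 1, so day n falls n - 1 days later.
    day_numbers = {
        "Access check": 0,
        "End of week 1": 7,
        "Day 14": 14,
        "Day 30": 30,
    }
    return {
        label: back_to_weekday(start + timedelta(days=n - 1))
        for label, n in day_numbers.items()
    }


dates = onboarding_dates(date(2025, 3, 3))  # hypothetical Monday start
for label, day in dates.items():
    print(f"{label}: {day:%a %Y-%m-%d}")
```

Moving dates back rather than forward keeps a Monday hire's access check on the prior Friday, while someone is still around to fix a dead key or login.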

---

## Closing the loop

Two things worth doing when the hire is settled:

**Feed the outcome back.** Record which rubric criteria actually predicted performance and which turned out not to matter. The next hire's rubric gets better for it, and the gains compound with each hire.

**Capture their early questions.** Every question a new person had to ask is a gap in the knowledge base. Collect them into a running list for the owner: a new hire is the best SOP auditor the company will ever have, but only for about a month.
