# The rubric

The rubric is the list of things the job actually requires. Everything downstream is measured against it and nothing else.

---

## Where it comes from

**In order of preference:**

1. **From `job-post-builder`.** That skill produces the post, the structured interview guide, and the scoring rubric together. If it ran, the rubric already exists and is already agreed.
2. **Derived from the job post.** Read the post and pull out every stated requirement, responsibility, and preference. Show it back for correction.
3. **Built with the owner now.** Fifteen minutes of questions. Use this only when there is no post.

**Do not read resumes before the rubric exists.** Once you have seen the candidates, the rubric gets written to fit whoever looked good, which is exactly backwards and impossible to defend later.

---

## What goes in it

Three tiers, and the tier matters more than the wording.

**Must-have.** Absence disqualifies. Keep this list short and honest — three or four items. A must-have that is really a nice-to-have shrinks the field for no reason and disproportionately screens out good candidates from non-traditional paths.

Examples: the license the work legally requires, a clean driving record for a driving role, availability for the actual shift.

**Should-have.** The real differentiators. Weighted, scored, and where the ranking comes from.

Examples: years doing comparable work, specific systems or equipment, scale handled, supervisory experience where the role includes it.

**Nice-to-have.** Small positive weight. Never disqualifying.
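
The three tiers behave differently, and a data structure makes that concrete. This is a minimal sketch: `Rubric`, `check_must_haves`, the criterion names, and the weights are all hypothetical. It also assumes that a must-have the resume is silent on becomes a question rather than a rejection, borrowing the dash rule from the scale.

```python
from dataclasses import dataclass, field
from typing import Optional


@dataclass
class Rubric:
    """Hypothetical container for the three tiers."""

    must_have: list[str]  # absence disqualifies
    should_have: dict[str, int]  # criterion -> weight; drives the ranking
    nice_to_have: list[str] = field(default_factory=list)  # never disqualifying


def check_must_haves(rubric: Rubric, status: dict[str, Optional[bool]]) -> str:
    """Return 'disqualified', 'ask', or 'pass', looking only at must-haves.

    status values: True = met, False = absent, None = cannot tell.
    """
    # An item missing from status is treated as "cannot tell".
    results = [status.get(item) for item in rubric.must_have]
    if any(result is False for result in results):
        return "disqualified"
    # Assumption: an unconfirmed must-have triggers a question, not a rejection.
    if any(result is None for result in results):
        return "ask"
    return "pass"


# Illustrative criteria and weights only.
rubric = Rubric(
    must_have=["license", "driving record", "shift availability"],
    should_have={"comparable work": 40, "equipment": 35, "supervision": 25},
    nice_to_have=["second language"],
)

print(check_must_haves(rubric, {"license": True, "driving record": True}))  # ask
```

The gate never reads the other two tiers, so nothing in them can knock a candidate out.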

---

## Weighting

Assign weights to the should-have criteria totaling 100. Force the owner to make the trade-off explicitly, because they are making it either way.

Ask directly: "If one candidate has five years of commercial rooftop work and no supervisory experience, and another has two years plus three years leading a crew — who do you want in the room?" The answer sets the weights faster than any abstract discussion.

**Cap any single criterion at 40.** Above that the rubric is really a one-question screen, and everything else is decoration.
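
Both weighting rules can be checked mechanically before any scoring starts. A minimal sketch, assuming whole-number weights; the `weight_problems` helper and the sample weights are hypothetical.

```python
TOTAL_WEIGHT = 100  # should-have weights must add up to this
MAX_WEIGHT = 40  # cap on any single criterion


def weight_problems(weights: dict[str, int]) -> list[str]:
    """Hypothetical helper: list every rule the weights break (empty = valid)."""
    problems = []
    total = sum(weights.values())
    if total != TOTAL_WEIGHT:
        problems.append(f"weights total {total}, not {TOTAL_WEIGHT}")
    for name, weight in weights.items():
        if weight > MAX_WEIGHT:
            problems.append(f"{name} is {weight}, above the cap of {MAX_WEIGHT}")
    return problems


# Illustrative weights: the total is right, but one criterion dominates.
print(weight_problems({"rooftop": 60, "diagnostics": 25, "supervision": 15}))
# ['rooftop is 60, above the cap of 40']
```

Together the two rules force at least three should-have criteria, since two capped at 40 reach only 80.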

---

## Writing a criterion so it can be scored

A criterion has to be checkable against a resume. Vague criteria get scored on impressions.

**Bad:** "Strong communicator." Unmeasurable from a resume, and in practice it becomes a proxy for writing polish, which is a proxy for schooling.

**Good:** "Has worked directly with commercial customers on site — scheduling, explaining work, handling complaints." Now there is something to look for and quote.

**Bad:** "Culture fit." Not a criterion. It is the place unexamined preference hides, and it will not survive being read aloud.

**Good:** Whatever the owner actually means by it, stated as behavior: "Has worked in a small team without a dispatcher, self-directed on route."

---

## The scale

Score each criterion on a four-point scale, 0 to 3. Finer granularity is false precision when the evidence is a one-page document.

| Score | Means |
|---|---|
| 3 | Clear evidence, at or above what the role needs |
| 2 | Evidence of something close or adjacent |
| 1 | Little evidence, but not contradicted |
| 0 | Absent, or evidence points the other way |
| — | Cannot assess from what was submitted |

**The dash is not a zero.** It routes the candidate to the "cannot assess" band and generates a question, not a rejection.
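
One way to keep the dash and the zero apart is to give them different values. A minimal sketch, assuming the dash is stored as `None`; the `open_questions` helper and the sample scores are hypothetical.

```python
from typing import Optional

VALID_SCORES = (0, 1, 2, 3)


def open_questions(scores: dict[str, Optional[int]]) -> list[str]:
    """Hypothetical helper: return the criteria that need a follow-up question."""
    questions = []
    for criterion, score in scores.items():
        # Assumption: None stands for the dash ("cannot assess").
        if score is None:
            questions.append(criterion)
        elif score not in VALID_SCORES:
            raise ValueError(f"{criterion}: score must be 0 to 3 or None")
    return questions


# Illustrative scores: the 0 was assessed, the None was not.
print(open_questions({"rooftop": 3, "controls": 0, "work orders": None}))
# ['work orders']
```

The test is `is None` on purpose. A looser `if not score` would catch both 0 and `None` and erase the distinction.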

---

## The scoring math

One formula, used for every candidate:

**weighted = sum(score ÷ 3 × weight) over scored criteria; dashes excluded from numerator and denominator; report as % of assessed weight.**

Read that as three rules:

1. **Each scored criterion contributes score ÷ 3 of its weight.** A 3 earns the full weight, a 2 earns two-thirds, a 1 earns one-third, a 0 earns none.
2. **A dash is excluded from both sides.** It does not earn points and its weight drops out of the total the candidate is measured against. That is what keeps a missing fact from acting like a zero.
3. **Report the result as a percentage of the weight actually assessed**, and say how much weight that was.
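
The three rules above can be written as one equation. The symbols are assumptions introduced here for illustration: $s_i$ is the 0 to 3 score on criterion $i$, $w_i$ is its weight, and $A$ is the set of criteria that received a score rather than a dash.

$$
W_{\text{assessed}} = \sum_{i \in A} w_i,
\qquad
\text{reported \%} = 100 \times \frac{\sum_{i \in A} \frac{s_i}{3}\, w_i}{W_{\text{assessed}}}
$$

If every criterion is a dash, $W_{\text{assessed}} = 0$ and the formula gives no score to report.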

Worked through, for a candidate scoring 3 on rooftop (weight 35), 3 on diagnostics (25), 2 on customer contact (20), and dashes on work orders (15) and controls (5):

```
35 × 3/3  = 35.0
25 × 3/3  = 25.0
20 × 2/3  = 13.3
                    73.3 points earned
Assessed weight     80  (100 less the 20 behind the two dashes)
Reported score      73.3 ÷ 80 ≈ 0.92, or 92%
```

Always show the assessed weight next to the score. A 92% on 80 assessed weight is a very different result from a 92% on the full 100, and the unassessed 20 marks exactly the questions worth asking the candidate.
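
The same arithmetic can be sketched as a function that never returns the score without its assessed weight. The name `weighted_score` is hypothetical, and storing the dash as `None`, rounding to a whole percent, and returning no score when nothing was assessed are assumptions.

```python
from typing import Optional


def weighted_score(
    weights: dict[str, int], scores: dict[str, Optional[int]]
) -> tuple[Optional[int], int]:
    """Hypothetical helper: return (percent of assessed weight, assessed weight)."""
    # Assumption: None stands for the dash, so those criteria drop out entirely.
    scored = {name: s for name, s in scores.items() if s is not None}
    assessed = sum(weights[name] for name in scored)
    if assessed == 0:
        return None, 0  # assumption: nothing assessed means no score
    # Each scored criterion earns score / 3 of its weight.
    earned = sum(s / 3 * weights[name] for name, s in scored.items())
    return round(100 * earned / assessed), assessed  # assumption: whole percent


# The candidate from the worked example.
weights = {"rooftop": 35, "diagnostics": 25, "customer contact": 20,
           "work orders": 15, "controls": 5}
scores = {"rooftop": 3, "diagnostics": 3, "customer contact": 2,
          "work orders": None, "controls": None}

percent, assessed = weighted_score(weights, scores)
print(f"{percent}% on {assessed} assessed weight")  # 92% on 80 assessed weight
```

Entering those two dashes as zeros would drop the same candidate to 73% on 100, which is the error the exclusion rule prevents.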

---

## Worked example — Okonkwo Mechanical, Commercial Service Tech

```
MUST-HAVE
  EPA 608 Universal certification
  Valid driver's license, insurable record
  Available weekdays 7am-4pm, on-call rotation 1 week in 4

SHOULD-HAVE (weighted to 100)
  35  Commercial rooftop unit experience — install, service, or both
  25  Diagnostic depth on packaged units and splits
  20  Direct customer contact on site
  15  Documented work orders / service records
   5  Controls and BAS familiarity

NICE-TO-HAVE
  Refrigeration experience beyond HVAC
  Spanish
```

Note what is not there: no degree, no "professional appearance," no minimum-years figure that would exclude a strong two-year tech. Everything listed is something Ray, the owner, would defend out loud to the person he did not hire.
