# Digest format

The digest is the product. Everything else this skill does is upstream of it.

**Target: ninety seconds to read.** The owner is holding coffee. If it takes longer than that, the triage was too loose, not the format too tight.
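
A rough way to check the target, assuming a skim rate of 200 words per minute. That rate and the function names are illustrative assumptions. The sketch counts only the text above the `--- DRAFTS ---` divider, since the draft bodies sit outside the digest.

```python
TARGET_SECONDS = 90
WORDS_PER_MINUTE = 200  # assumption: tune to the owner's actual reading pace
DRAFTS_DIVIDER = "--- DRAFTS ---"


def estimated_read_seconds(text: str) -> float:
    """Estimate reading time for the digest only (hypothetical helper)."""
    digest = text.split(DRAFTS_DIVIDER, 1)[0]  # drop the draft bodies
    return len(digest.split()) / WORDS_PER_MINUTE * 60


def fits_target(text: str) -> bool:
    """True when the digest fits in ninety seconds (hypothetical helper)."""
    return estimated_read_seconds(text) <= TARGET_SECONDS
```

At the assumed rate, ninety seconds is about 300 words.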

---

## Shape

1. **One-line headline** — how much came in, how much needs them.
2. **Needs you** — ranked by consequence, each with the ask in one line and what happens if it waits.
3. **Drafted and waiting** — sender, one-line summary of the reply, grouped where similar.
4. **Handed off** — one line each, naming the receiving skill *and what happens next*: where the item now sits and what the owner says to pick it up (e.g. "→ ap-processor — bill staged there; say 'process my bills' to review"). A handoff line the owner can't act on is a dead end.
5. **Covered by someone else** — threads a colleague already answered. One line each, no draft written.
6. **Handled** — a single count with categories, ending with a fixed suffix so the owner knows what "handled" means: "filed and archived — nothing needs you; ask to see any category."
7. **The approval prompt** — one question.
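
One way to keep dead-end handoffs out of the digest is to make the next step a required field. A minimal sketch, where the `Handoff` class and its field names are hypothetical:

```python
from dataclasses import dataclass

DASH = "\u2014"  # the separator the digest uses between parts of a line


@dataclass(frozen=True)
class Handoff:
    """One handed-off item (hypothetical shape)."""

    item: str       # what came in
    skill: str      # which skill received it
    next_step: str  # where it sits now and what the owner says to pick it up

    def __post_init__(self) -> None:
        # Refuse to build a line the owner cannot act on.
        if not self.skill.strip() or not self.next_step.strip():
            raise ValueError(f"handoff for {self.item!r} needs a skill and a next step")

    def line(self) -> str:
        return f"{self.item} → {self.skill} {DASH} {self.next_step}"
```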

The draft bodies come after the digest, not inside it, so the digest stays skimmable. The full text of every draft follows underneath, in the same order as the drafted list, so the owner can read any one before approving. In the artifact rendering, each draft body is a copy block (the style guide's copy-button component), so a single reply can be copied and sent by hand without approving the batch.

Needs-you always goes first. Chronological order buries the item that matters.
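
The ordering can be sketched as two steps: rank the needs-you items by consequence, then stack the sections in a fixed sequence with the drafts last. The numeric `severity` score, the earliest-deadline tiebreak, skipping empty sections, and all names here are assumptions for illustration.

```python
from dataclasses import dataclass
from datetime import date
from typing import Optional

SECTION_ORDER = ["needs_you", "drafted", "handed_off", "covered", "handled"]


@dataclass
class NeedsYou:
    """One item that needs the owner (hypothetical shape)."""

    who: str
    severity: int               # assumption: higher means worse if it waits
    due: Optional[date] = None  # None when there is no deadline


def rank(items: list[NeedsYou]) -> list[NeedsYou]:
    # Highest severity first. Assumed tiebreak: earliest deadline, undated last.
    return sorted(items, key=lambda i: (-i.severity, i.due or date.max))


def assemble(headline: str, sections: dict[str, str], prompt: str,
             drafts: list[str]) -> str:
    parts = [headline]
    # Fixed order regardless of arrival time; empty sections are skipped (assumption).
    parts += [sections[key] for key in SECTION_ORDER if sections.get(key)]
    parts.append(prompt)
    if drafts:
        parts.append("--- DRAFTS ---\n" + "\n\n".join(drafts))
    return "\n\n".join(parts)
```

Arrival time never enters the sort key, so an early low-stakes email cannot push the important one down.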

---

## Worked example — Okonkwo Mechanical

```
63 emails since yesterday. 4 need you.

NEEDS YOU
1. Bexar County — mechanical license renewal, USD 340, expires Friday.
   Needs your signature. Missing it stops three active jobs.
2. Delgado Properties — change order, USD 4,200, two extra rooftop units at
   Rosewood. Ellen needs yes or no before Thursday's board meeting.
3. Marisol Reyes — second email, unit still cycling after last week's
   service. First one was Thursday, unanswered. I've drafted an
   acknowledgement but this needs a call.
4. Fitzgerald & Co — you told Tom you'd have a price Wednesday. It's
   Wednesday.

DRAFTED — 11 ready to send
   3 scheduling replies (Dana Whitfield, Corley, Nguyen)
   2 supplier confirmations (Ferguson, Johnstone)
   4 routine service questions
   2 referral thank-yous

HANDED OFF — 3
   Ferguson invoice #88214, USD 1,847 → ap-processor — staged with your other
      bills; say "process my bills" to review
   Sid Harvey statement, USD 612 → ap-processor — same payment run as above
   Web inquiry, Alamo Heights homeowner, 11:40pm → speed-to-lead — first
      reply drafted there, waiting on your approval

COVERED BY SOMEONE ELSE — 2
   Nguyen warranty question — Teresa answered it 9:15am
   Corley reschedule — Teresa confirmed Friday

HANDLED — 48
   26 receipts · 11 newsletters · 7 shipping · 4 platform notices
   Filed and archived — nothing needs you; ask to see any category.

Send all 11 drafts, or review them one at a time?

--- DRAFTS ---
1. To Dana Whitfield — re: Thursday walkthrough
   Hi Dana,
   Thursday at 9 works. I'll bring the plan for all six buildings.
   Thanks, Ray

(…the other ten, same shape…)
```
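
The headline is only trustworthy if its total matches the buckets beneath it. A minimal sketch that derives the total from the needs-you, drafted and handled counts, as in the example above (4 + 11 + 48 = 63). The function, its keys, and the sample counts are hypothetical.

```python
def headline(counts: dict[str, int]) -> str:
    """Build the one-line headline from section counts (hypothetical helper)."""
    # The three buckets (needs you, drafted, handled) add up to the inbox total.
    total = sum(counts.get(key, 0) for key in ("needs_you", "drafted", "handled"))
    needs_you = counts.get("needs_you", 0)
    noun = "email" if total == 1 else "emails"
    verb = "needs" if needs_you == 1 else "need"
    return f"{total} {noun} since yesterday. {needs_you} {verb} you."


# Made-up counts for illustration.
sample = {"needs_you": 2, "drafted": 5, "handed_off": 1, "covered": 0, "handled": 12}
print(headline(sample))  # 19 emails since yesterday. 2 need you.
```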

---

## The approval prompt

One question, two ways to answer. Not three.

```
Send all 11 drafts, or review them one at a time?
```

**Never send before the answer.** Drafting is automatic because it saves the hour of writing. Sending is not, because every reply carries the owner's name and becomes a commitment they will be held to.

If the owner says "send all," send all and report what went out. If they say "review," show the drafts one at a time, each with the original email above it, so they can see what is being answered.
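
The gate might look like this. `Draft`, `send`, and `approve` are hypothetical stand-ins for the mail connector and the owner's reply. Exact-phrase matching and sending a reviewed draft on a per-draft yes are also assumptions.

```python
from dataclasses import dataclass
from typing import Callable


@dataclass(frozen=True)
class Draft:
    """One drafted reply (hypothetical shape)."""

    to: str
    original: str
    body: str


def handle_answer(answer: str, drafts: list[Draft],
                  send: Callable[[Draft], None],
                  approve: Callable[[str], bool]) -> list[str]:
    """Return the recipients of what went out, for the report back."""
    choice = answer.strip().lower()  # assumption: exact phrases, for brevity
    sent = []
    for draft in drafts:
        if choice == "send all":
            go = True
        elif choice == "review":
            # Original above the draft; assumed to send only on a yes.
            go = approve(f"{draft.original}\n\n{draft.body}")
        else:
            go = False  # no clear answer, nothing leaves the outbox
        if go:
            send(draft)
            sent.append(draft.to)
    return sent
```

The default branch sends nothing, so an unclear answer costs a follow-up question and never an unapproved email.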

---

## When there is no connector

Same digest, different last line. Without a mail connector nothing can be sent from here, so the drafts are the deliverable:

```
Here are the 11 drafts, ready to copy into your mail client. Want them as
one file or one at a time?
```

That is a complete outcome, not a degraded one. The owner still skipped the hour of triage and the hour of writing.
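
Since only the closing line changes, the branch can stay in one place. A minimal sketch, where `closing_prompt` and the `has_connector` flag are hypothetical names:

```python
def closing_prompt(draft_count: int, has_connector: bool) -> str:
    """Pick the digest's last line (hypothetical helper and flag)."""
    if has_connector:
        return f"Send all {draft_count} drafts, or review them one at a time?"
    # No way to send, so ask how to deliver the drafts.
    return (
        f"Here are the {draft_count} drafts, ready to copy into your mail client. "
        "Want them as one file or one at a time?"
    )
```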

---

## What to leave out

- **Subject lines in bulk.** A list of 63 subjects is the problem restated.
- **Explanations of how the sorting worked.** The owner cares that it is right, not how.
- **Anything in the handled bucket, itemized.** A count and categories. They can ask.
- **Confidence hedging on every item.** If you were unsure about one, say so on that one.
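
Collapsing the handled bucket to a count and categories could be as small as this sketch. It assumes each handled email already carries a category label, and `handled_summary` is a hypothetical name. Subjects are never passed in, so they cannot leak into the digest.

```python
from collections import Counter

DASH = "\u2014"  # the separator the digest uses in the HANDLED header and its suffix
SUFFIX = f"Filed and archived {DASH} nothing needs you. Ask to see any category."


def handled_summary(categories: list[str]) -> str:
    """One category label per handled email in, three lines out (hypothetical helper)."""
    counts = Counter(categories)
    # most_common() lists the largest category first.
    breakdown = " · ".join(f"{n} {name}" for name, n in counts.most_common())
    return f"HANDLED {DASH} {len(categories)}\n   {breakdown}\n   {SUFFIX}"
```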
