# Handoffs

The inbox is where most business events first appear. A bill, a new lead, a scheduling request, and a customer complaint all arrive as email before they exist anywhere else. That makes this skill the trigger surface for the rest of the plugin.

**Every handoff gets a line in the digest.** An item that disappears into another skill without being mentioned reads to the owner as a lost email, and a single lost email undoes a week of trust.

---

## What goes where

| What arrived | Goes to | What that skill does with it |
|---|---|---|
| Vendor bill, invoice, statement, receipt over the owner's threshold | `ap-processor` | Extracts line items, codes them, stages the entry, and proposes a payment run for separate approval |
| Web form notification, inbound inquiry, "do you handle…" from a stranger | `speed-to-lead` | Qualifies the lead, drafts the instant reply with real meeting times, and flags hot leads for a human |
| Meeting request, calendar back-and-forth, agenda for something already booked | stays in this skill (no handoff) | The scheduling reply is drafted here, per `reply_drafting.md`, with any calendar conflict named |
| Customer replying about an overdue invoice | `invoice-chase` | Owns the collection thread and the payment arrangement |
| Contract, NDA, MSA, or agreement attached | `contract-review` | Flags non-standard terms and produces a redline |

Anything that does not match stays here and gets triaged normally.
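
The routing table can be read as a lookup with one conditional row (receipts) and a default of "stay here." A minimal sketch, assuming the email has already been labeled with a kind; the kind labels, the `route` function, and its parameters are hypothetical, while the skill names come from the table.

```python
from typing import Optional

# Hypothetical kind labels mapped to the skills named in the table.
ROUTES = {
    "bill": "ap-processor",            # vendor bill, invoice, or statement
    "inquiry": "speed-to-lead",
    "overdue_reply": "invoice-chase",
    "contract": "contract-review",
}


def route(kind: str, amount: float, receipt_threshold: float) -> Optional[str]:
    """Return the receiving skill, or None when the item stays in this skill."""
    if kind == "receipt":
        # Only receipts over the owner's threshold are handed off.
        return "ap-processor" if amount > receipt_threshold else None
    # Scheduling and anything unmatched fall through to None.
    return ROUTES.get(kind)
```

Scheduling has no entry on purpose: it takes the same path as any unmatched email and never leaves this skill.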

**A handed-off inquiry is still draft-only.** `speed-to-lead` never sends on its own either; a reply that starts life in this inbox waits for the owner's yes like every other draft here. The handoff moves the qualifying work, not the send permission.

**Nor does a scheduling thread ever leave the owner's hands.** This skill drafts the reply; it never books, accepts, or declines anything. Say the reply is drafted and waiting.
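
Both rules amount to a small permission check. One way to sketch it from this skill's side, with hypothetical action names and a hypothetical `may_do` helper:

```python
# Hypothetical action names. This skill never books, accepts, or declines anything.
CALENDAR_ACTIONS = {"book", "accept", "decline"}


def may_do(action: str, owner_said_yes: bool = False,
           payment_details_changed: bool = False) -> bool:
    """Return True if the action is allowed on a thread from this inbox."""
    if action in CALENDAR_ACTIONS:
        return False
    if action == "send":
        # A draft goes out only after the owner approves it.
        return owner_said_yes
    # Drafting needs no approval, but a thread with changed payment details
    # is never drafted; unknown actions are refused by default.
    return action == "draft" and not payment_details_changed
```

There is deliberately no "was it handed off" parameter, because a handoff does not change who may send.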

---

## How to spot each one

**A bill, not a receipt.** A bill asks for money that has not moved yet: an invoice number, a due date, an amount owed, payment instructions. A receipt confirms money that already moved. Bills go to `ap-processor`; receipts are handled and filed unless they are over the owner's threshold, in which case they go to `ap-processor` too. Mistaking a bill for a receipt leaves it in the archive until it goes past due.
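
A rough keyword sketch of that distinction, assuming the phrase lists below (they are illustrative, not exhaustive) and a hypothetical `bill_or_receipt` helper. Reading the email still beats matching phrases; the point is the order of the checks.

```python
# Assumed cue phrases; a real inbox would need a longer list.
BILL_CUES = ("amount due", "balance due", "due date", "remit to", "please pay")
RECEIPT_CUES = ("payment received", "thank you for your payment", "paid in full")


def bill_or_receipt(text: str) -> str:
    """Return 'bill', 'receipt', or 'unclear' for an email body."""
    lowered = text.lower()
    # Bill cues are checked first, so a message with both kinds counts as a bill.
    if any(cue in lowered for cue in BILL_CUES):
        return "bill"
    if any(cue in lowered for cue in RECEIPT_CUES):
        return "receipt"
    return "unclear"
```

A receipt misread as a bill costs one extra look; a bill misread as a receipt goes past due, so ties go to "bill."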

**A real inquiry, not a sales pitch.** An inquiry describes the sender's own problem and asks whether the owner can help. A pitch describes the sender's product. Pitches are handled and never surfaced. When an email is genuinely ambiguous, treat it as an inquiry: one wasted qualification costs far less than one missed customer.
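
That tie-break can be read as an expected-cost comparison. A sketch, assuming an estimated chance `p` that the email is a real inquiry and two relative costs; the function and the 1-to-50 ratio are made up for illustration.

```python
def treat_as_inquiry(p: float, cost_wasted: float = 1.0, cost_missed: float = 50.0) -> bool:
    """Hand off when ignoring the email is the costlier mistake on average.

    The default costs are assumed relative values, not measured figures.
    """
    expected_loss_if_ignored = p * cost_missed            # it was a customer
    expected_loss_if_handed_off = (1 - p) * cost_wasted   # it was a pitch
    return expected_loss_if_ignored >= expected_loss_if_handed_off
```

Under the assumed ratio the break-even point is 1/51, about 2%, so a coin-flip email is handed off with room to spare.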

**A scheduling thread, not a mention of a date.** "Can we do Thursday at 2" is scheduling. "We finished Thursday" is not.
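
The difference is a day plus a request, not a day alone. A minimal regex sketch, assuming weekday names only and a short, hypothetical list of request phrases:

```python
import re

WEEKDAY = re.compile(r"\b(mon|tues|wednes|thurs|fri|satur|sun)day\b", re.IGNORECASE)
# Assumed request phrases; extend to match how customers actually write.
REQUEST = re.compile(r"\b(can we|could we|are you free|how about)\b", re.IGNORECASE)


def is_scheduling(text: str) -> bool:
    """True only when a weekday appears alongside a request to meet."""
    return bool(WEEKDAY.search(text) and REQUEST.search(text))
```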

---

## What to pass along

Hand over the whole thread, not a summary. The receiving skill needs the attachment, the sender's address, the full history, and the timestamps. A summary loses the invoice PDF, which is the only part `ap-processor` actually needs.

**In pasted mode, hand over the full pasted text exactly as the owner gave it**, and say plainly that the attachment is not there:

```
Ferguson bill → ap-processor. I only have the pasted text, not the PDF, so
the line items will have to come from what's below or from the file itself.
```

Also pass what you already know, so the work is not repeated:

- Which triage bucket you put it in
- Any deadline or amount you extracted
- Whether anyone at the business already replied
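
Taken together, a handoff carries the thread plus what triage already learned. One possible shape for it; the `Handoff` class, its field names, and `attachment_note` are hypothetical, not a format the receiving skills define.

```python
from dataclasses import dataclass, field
from typing import Optional


@dataclass
class Handoff:  # hypothetical structure
    target: str                      # receiving skill
    thread_text: str                 # full thread, or pasted text verbatim
    bucket: str                      # where triage put it
    already_replied: bool            # has anyone at the business answered?
    pasted: bool = False
    sender: Optional[str] = None
    timestamps: list[str] = field(default_factory=list)
    attachments: list[str] = field(default_factory=list)
    deadline: Optional[str] = None   # only if extracted
    amount: Optional[str] = None     # only if extracted


def attachment_note(handoff: Handoff) -> Optional[str]:
    """Return the plain warning that pasted mode requires, else None."""
    if handoff.pasted and not handoff.attachments:
        return "I only have the pasted text, not the attachment."
    return None
```

There is no summary field, so the thread text cannot be swapped out for a shorter version.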

---

## When the receiving skill is not installed

Say so by name and keep the item. Do not drop it and do not pretend it was handled.

```
2 vendor bills came in (Ferguson USD 1,847, Sid Harvey USD 612). ap-processor isn't
installed, so I've left them in "needs you" with the due dates pulled out.
```

The owner can then decide whether to install the skill or handle the bills by hand. Either way nothing is lost, which is the promise this skill makes.
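
The fallback can be sketched as a function with no path that drops the item. The section names "handed off" and "needs you" come from this document; the `place` helper and its parameters are this sketch's own.

```python
from typing import Optional


def place(item: str, target: str, installed: set[str], next_step: str,
          due: Optional[str] = None) -> tuple[str, str]:
    """Return (digest section, digest line). Every branch yields a line."""
    if target in installed:
        # Say where the item now sits and what the owner says to pick it up.
        return "handed off", f"{item} → {target} — {next_step}"
    # Name the missing skill and keep the item in front of the owner.
    line = f"{item}: {target} isn't installed, so it stays here"
    if due:
        line += f" (due {due})"
    return "needs you", line
```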

---

## Worked example: Okonkwo Mechanical

Ray's Tuesday triage produced three handoffs:

- **Ferguson Enterprises invoice #88214, USD 1,847, net 30, due Aug 12** → `ap-processor`. Full PDF attached, nothing coded yet.
- **Sid Harvey statement, USD 612** → `ap-processor`. Statement, not an invoice, so flagged for Ray to confirm it matches the two bills already paid.
- **Web form: Alamo Heights homeowner, "AC not cooling upstairs"** → `speed-to-lead`. Arrived 11:40 pm and is still unanswered, so it has waited longest for a response.

All three appeared in the digest under "handed off," with one line each. Ray knows where they went.
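
The rule that every handoff gets a digest line is easy to check before the digest goes out. A sketch using Ray's three items; the `unmentioned` helper is hypothetical, and it assumes each item has a short label that its digest line repeats.

```python
def unmentioned(handoffs: list[str], digest_lines: list[str]) -> list[str]:
    """Return the handoff labels that appear in no digest line."""
    return [h for h in handoffs if not any(h in line for line in digest_lines)]


handoffs = ["Ferguson", "Sid Harvey", "Alamo Heights"]
# The "handed off" section, as in digest_format.md.
digest = [
    'Ferguson invoice #88214, USD 1,847 → ap-processor — staged with your other bills; say "process my bills" to review',
    "Sid Harvey statement, USD 612 → ap-processor — same payment run as above",
    "Web inquiry, Alamo Heights homeowner, 11:40pm → speed-to-lead — first reply drafted there, waiting on your approval",
]
missing = unmentioned(handoffs, digest)  # empty when every handoff is reported
```

Anything left in `missing` would read to Ray as a lost email, so it needs its line before the digest is done.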
