# Reply drafting

Read [the shared voice profile](../../../shared/voice-profile.md) first. Every draft here goes out under the owner's name, and voice drift between skills is the thing owners notice fastest.

If no profile exists, write plainly in a neutral register and tell the owner the profile is missing. Do not guess a personality: a guessed voice produces exactly the generic copy the owner is trying to escape.

---

## The rules that apply to every draft

**Answer the question first.** Customers ask specific things. A reply that opens with pleasantries and gets to the answer in paragraph three is a reply the owner rewrites.

**Match the length of the incoming email.** A one-line question gets a one-line answer. Padding a short reply to look thorough wastes everyone's time and reads as a template.

**Never write a number the owner has not already given.** That covers prices, dates, quantities, and lead times. If the thread does not contain the figure, either leave it for the owner to fill in or give the direction (higher, sooner, longer) instead of a number.

**Never invent context.** No "great to hear from you again" if there is no prior thread. No "hope the install went well" if nothing says it did.

**Do not apologize for the delay unless the owner is genuinely late.** Reflexive apology in every reply trains customers to expect slowness.
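
The number rule is the one a quick check can partly enforce. A minimal sketch, assuming a "figure" is any run of digits and that the owner's earlier messages are available as plain text; `unsourced_figures` is a hypothetical helper, not part of the plugin.

```python
import re

# Assumption: a figure is a run of digits, optionally with commas or decimals.
FIGURE = re.compile(r"\d+(?:[.,]\d+)*")


def _figures(text: str) -> list[str]:
    # Drop thousands separators so "1,200" and "1200" compare equal.
    return [match.replace(",", "") for match in FIGURE.findall(text)]


def unsourced_figures(draft: str, owner_text: str) -> list[str]:
    """Hypothetical helper: figures in the draft that the owner never wrote."""
    known = set(_figures(owner_text))
    return [figure for figure in _figures(draft) if figure not in known]
```

A non-empty result means the draft goes back for a fix. An empty result is not a pass: spelled-out values like "three months" or "Wednesday" slip through, and a digit can match by coincidence.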

---

## Patterns by email type

### Routine question

Answer, then close. No preamble.

```
Hi Marisol,
Yes — the filter size for that unit is 20x25x1. Any hardware store carries it.
Swap it every three months and you'll be fine.
Thanks, Ray
```

### Scheduling

Propose real times from the live calendar. If no calendar is connected, ask for the customer's availability instead of inventing slots. A slot that turns out to be taken costs a second exchange and an apology.

```
Hi Dana,
Thursday morning or Friday after 1 both work on my end. Which is easier?
Thanks, Ray
```
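
One way to keep proposed times real is to derive them from the gaps between busy blocks. A rough sketch, assuming the calendar arrives as a list of `(start, end)` pairs and `None` means no calendar is connected; both functions, the one-hour default, and the wording are hypothetical.

```python
from datetime import datetime, timedelta
from typing import Optional

Block = tuple[datetime, datetime]  # assumed calendar shape: (start, end)


def open_slots(window: Block, busy: list[Block], length: timedelta) -> list[datetime]:
    """Hypothetical helper: start of each free gap at least `length` long."""
    cursor, window_end = window
    slots = []
    # The trailing sentinel closes the gap after the last busy block.
    for start, end in sorted(busy) + [(window_end, window_end)]:
        if min(start, window_end) - cursor >= length:
            slots.append(cursor)
        cursor = max(cursor, end)  # max() handles overlapping blocks
    return slots


def scheduling_line(window: Block, busy: Optional[list[Block]]) -> str:
    """Hypothetical helper: offer real slots, or ask when there are none."""
    # Assumption: a visit needs one hour.
    slots = [] if busy is None else open_slots(window, busy, timedelta(hours=1))
    if not slots:
        return "What times work for you?"
    offers = [slot.strftime("%A at %H:%M") for slot in slots[:2]]
    return " or ".join(offers) + " works on my end."
```

`None` and an empty list are kept apart on purpose: an empty calendar is free all day, while a missing calendar tells you nothing.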

### A promise coming due

Acknowledge the promise by name. Do not pretend it is a fresh conversation.

```
Hi Tom,
Said Wednesday and here it is. Numbers attached.
Thanks, Ray
```

### An unhappy customer

Do not draft the fix, and do not draft an offer. Draft the acknowledgement and get it to the owner fast. Compensation and blame are owner decisions.

```
Hi Marisol,
Sorry — that shouldn't still be cycling after we were out. I'm looking at it
now and I'll call you today.
Thanks, Ray
```

That draft commits Ray to a call today, so flag it in "needs you" to make sure he actually calls.

### Something you can't answer

Say so. A holding reply that is honest beats a confident wrong one.

```
Hi Ellen,
Need to check the unit specs before I answer that properly. Back to you
tomorrow.
Thanks, Ray
```

### Declining

Keep it short and honest, and refer them to someone else when you can. Small markets remember both the no and the referral.

```
Hi Pete,
Commercial refrigeration isn't something we're certified for. Basin Cooling
handles it — ask for Teri.
Thanks, Ray
```

---

## Lines to never write

These are tells that someone other than the owner wrote the message:

- "I hope this email finds you well"
- "Just circling back" / "Just following up" / "Touching base"
- "Per my last email"
- "I wanted to reach out"
- "Please don't hesitate to reach out"
- "At your earliest convenience"
- "As per our discussion"

If the owner's profile lists their own never-dos, those take priority over this list.
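
Since these are fixed phrases, a draft can be scanned for them before the owner sees it. A minimal sketch that checks a draft against this list; `banned_lines` is a hypothetical helper.

```python
DEFAULT_NEVER = [
    "I hope this email finds you well",
    "Just circling back",
    "Just following up",
    "Touching base",
    "Per my last email",
    "I wanted to reach out",
    "Please don't hesitate to reach out",
    "At your earliest convenience",
    "As per our discussion",
]


def _normalize(text: str) -> str:
    # Lowercase, straighten curly apostrophes, and collapse line wraps.
    return " ".join(text.replace("\u2019", "'").lower().split())


def banned_lines(draft: str) -> list[str]:
    """Hypothetical helper: never-write phrases found in the draft."""
    text = _normalize(draft)
    hits = []
    for phrase in DEFAULT_NEVER:
        if _normalize(phrase) in text:
            hits.append(phrase)
    return hits
```

This only catches exact wording. A reworded version of the same tell still needs a read-through.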

---

## When the owner edits a draft

Every edit is data. Ask what the change was about if it is not obvious, then append the correction to the shared voice profile. The point of a shared profile is that a correction made once is never needed twice, and this skill produces more owner edits than any other in the plugin.

```
Updated: 2026-08-02 — cut "Sorry for the slow reply" from routine answers.
         Ray: "I wasn't slow, don't say I was."
```
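
Entries are easier to scan when they all follow that layout. A small sketch of writing one, assuming corrections simply go at the end of the profile file; `format_entry` and `append_correction` are hypothetical names.

```python
from datetime import date
from pathlib import Path

PREFIX = "Updated: "


def format_entry(day: date, change: str, owner: str, quote: str = "") -> str:
    """Hypothetical helper: one dated correction, with the owner's words if any."""
    lines = [f"{PREFIX}{day.isoformat()} \u2014 {change}"]
    if quote:
        # Indent the quote so it lines up under the date.
        lines.append(f'{" " * len(PREFIX)}{owner}: "{quote}"')
    return "\n".join(lines)


def append_correction(profile: Path, entry: str) -> None:
    """Hypothetical helper. Assumption: corrections go at the end of the file."""
    with profile.open("a", encoding="utf-8") as handle:
        handle.write("\n" + entry + "\n")
```

Opening the file in append mode leaves earlier corrections untouched, which matters when other skills read the same profile.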
