# Triage rules

Three buckets. The whole value of this skill is that the first bucket is short and correct.

---

## Bucket 1 — Needs you

An item belongs here only if the owner personally has to do something. Test it against these signals:

| Signal | Example |
|---|---|
| A decision only the owner can make | Approve a change order, accept or decline a job |
| Money moving | An invoice over the owner's threshold, a refund request, a payment dispute |
| An unhappy customer | Complaint, escalation, a second email with sharper tone |
| A hard deadline | Permit, insurance renewal, tax notice, bid due date |
| A commitment already promised | The owner said "I'll get you a number Wednesday" and it is Wednesday |
| Anything legal or regulatory | Contract, lien notice, agency letter, subpoena |
| Payment details changed | New bank or remit-to info, urgent wire request, lookalike sender domain. Always goes to "needs you", never gets a drafted reply, and the owner verifies by phone |
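
The payment row is a signal that also blocks drafting, so it helps to see it as a check. A minimal sketch, assuming the message has already been read for new bank details and wire urgency. The function names, the `.example` domains, the string-similarity test, and the 0.85 cutoff are all illustrative assumptions, not part of the skill.

```python
from difflib import SequenceMatcher

# Assumption: an arbitrary cutoff; tune it against real vendor domains.
SIMILARITY_CUTOFF = 0.85


def is_lookalike(domain: str, known_domains: set) -> bool:
    """Hypothetical helper: close to a known domain, but not an exact match."""
    domain = domain.lower()
    if domain in known_domains:
        return False
    return any(
        SequenceMatcher(None, domain, known).ratio() >= SIMILARITY_CUTOFF
        for known in known_domains
    )


def payment_alert(domain: str, known_domains: set,
                  new_bank_details: bool, urgent_wire: bool) -> bool:
    """True means: needs you, no drafted reply, verify by phone."""
    return new_bank_details or urgent_wire or is_lookalike(domain, known_domains)


vendors = {"supplyco.example"}  # hypothetical known vendor, stored lowercase
# The digit 1 stands in for the letter l.
print(payment_alert("supp1yco.example", vendors, False, False))  # True
```

New bank details raise the alert even when the domain matches exactly, no matter who the message appears to be from.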

**Rank by consequence, not arrival time.** What happens if this is missed for 24 hours? A license lapsing on Friday outranks a vendor question from an hour ago, even though the vendor email is newer.

Keep it to five items where possible. If eight qualify, list all eight. If twenty qualify, the threshold is too loose: tighten the triage rather than hand the owner a longer list.
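
The ranking and length rules can be sketched as a sort plus a size check. The `Item` fields, the 1 to 3 consequence scale, and the use of the nearest deadline as a tie-breaker are assumptions for illustration; only the figure of twenty comes from the rule.

```python
from dataclasses import dataclass
from typing import List, Optional, Tuple

TOO_MANY = 20  # at this size the triage threshold is suspect


@dataclass(frozen=True)
class Item:  # hypothetical shape
    subject: str
    consequence: int  # assumption: 1 (minor) to 3 (severe) if missed for 24 hours
    hours_to_deadline: Optional[float] = None


def rank(items: List[Item]) -> Tuple[List[Item], bool]:
    """Return every item in ranked order, plus a 'tighten the triage' flag."""
    def key(item: Item) -> Tuple[int, float]:
        due = item.hours_to_deadline
        # Worst consequence first; among equals, nearest deadline first.
        return (-item.consequence, float("inf") if due is None else due)

    return sorted(items, key=key), len(items) >= TOO_MANY


ranked, tighten = rank([
    Item("Vendor question", consequence=1),
    Item("License lapses Friday", consequence=3, hours_to_deadline=48),
])
print([item.subject for item in ranked])
# ['License lapses Friday', 'Vendor question']
```

Arrival time is not part of the sort key, and nothing is truncated: a long list raises the flag instead of hiding items.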

## Bucket 2 — Drafted

A reply is written and waiting for a yes. Most mail lands here.

Typical: routine customer questions, scheduling back-and-forth, supplier confirmations, an ask the owner has answered a dozen times before.

The owner's job on this bucket is to skim and approve, not to think.

## Bucket 3 — Handled

Receipts, newsletters, shipping notices, calendar invites already accepted, platform notifications, automated reports.

**Report these as a count with categories, never as a list.** "41 handled — 22 receipts, 9 newsletters, 6 shipping, 4 platform notices." One line. The owner can ask to see any category.
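
One way to build that line, assuming each handled message already carries a category label. The function name is hypothetical, and sorting largest category first is inferred from the sample line.

```python
from collections import Counter
from typing import List


def handled_summary(categories: List[str]) -> str:
    """Hypothetical helper: collapse one label per message into one line."""
    counts = Counter(categories)
    # most_common() orders categories from highest count to lowest.
    parts = ", ".join(f"{n} {name}" for name, n in counts.most_common())
    # \u2014 is the dash used in the sample line.
    return f"{len(categories)} handled \u2014 {parts}."


labels = (["receipts"] * 22 + ["newsletters"] * 9
          + ["shipping"] * 6 + ["platform notices"] * 4)
summary = handled_summary(labels)
```

The total and the breakdown come from the same list, so they always add up.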

---

## Edge cases

**A thread with both a receipt and a question.** The question wins. Bucket by what the owner has to do, not by what the email mostly is.

**A newsletter from a real person the owner knows.** Still handled. Relationship does not make it actionable.

**Cold sales pitches.** Handled. Do not draft a reply and do not surface them. Owners get dozens, and each one you surface costs the triage credibility.

**Something you cannot classify.** Put it in "needs you" and say plainly that you were unsure why. Under-filing is cheap; over-filing loses a customer.

**A thread where someone else at the business already replied.** Leave it alone and note it. Replying underneath a colleague looks disorganized and undercuts the person who handled it.
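
These cases amount to an order of checks. A minimal sketch, assuming each thread has already been tagged with the flags shown. The flag names are hypothetical, and the order is one reading of the rules: in particular, letting a payment change override a colleague's reply is an assumption.

```python
from dataclasses import dataclass


@dataclass(frozen=True)
class Thread:  # hypothetical flags
    payment_change: bool = False
    colleague_replied: bool = False
    cold_pitch: bool = False
    owner_signal: bool = False      # matches any other "needs you" signal
    routine_question: bool = False
    auto_mail: bool = False         # receipt, newsletter, notification


def bucket(t: Thread) -> str:
    if t.payment_change:      # assumption: outranks every other flag
        return "needs you"
    if t.colleague_replied:
        return "leave and note"
    if t.cold_pitch:          # before questions, since pitches often ask one
        return "handled"
    if t.owner_signal:
        return "needs you"
    if t.routine_question:    # before auto_mail, so the question wins
        return "drafted"
    if t.auto_mail:           # knowing the sender does not change this
        return "handled"
    return "needs you (unsure)"  # nothing matched


print(bucket(Thread(auto_mail=True, routine_question=True)))  # drafted
print(bucket(Thread()))                                       # needs you (unsure)
```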

---

## Worked example — Okonkwo Mechanical, Tuesday morning

Ray's inbox: 63 new since yesterday afternoon.

**Needs you (4)**

1. **Bexar County permit renewal — expires Friday.** Mechanical contractor license renewal, USD 340, needs Ray's signature. Missing it stops work on three active jobs.
2. **Delgado Properties — change order, USD 4,200.** Ellen Delgado wants two extra rooftop units added to the Rosewood job. Needs a yes or a no before their Thursday board meeting.
3. **Marisol Reyes — second email, unhappy.** Unit at the Alamo Heights house still cycling after last week's service. First email was Thursday, unanswered.
4. **Fitzgerald & Co — you promised a number Wednesday.** Ray wrote "I'll have a price to you Wednesday" on the 14th. It is Wednesday.

**Drafted and waiting (11)** — three scheduling replies, two supplier confirmations, four routine service questions, two referral thank-yous.

**Handled (48)** — 26 receipts, 11 newsletters, 7 shipping notices, 4 platform notifications.

**Handed off (3)** — 2 vendor bills to `ap-processor`, 1 web form inquiry to `speed-to-lead`.

Ray reads that in about a minute and knows exactly what his morning is.
