---
name: inventory-planner
description: >
  Works out what to reorder and when, from what is actually selling: pulls
  sales history and stock on hand from Shopify, Square, NetSuite, or an
  uploaded CSV, computes 7-day and 28-day sales velocity per item, projects a
  conservative stockout date for each, sizes a 60-day reorder quantity, and
  drafts the purchase orders and vendor emails to cover it. Flags the money
  sitting still too — overstock, dead stock, and zero-velocity items, reported
  as slow movers to clear rather than things to buy more of. Seasonality is
  applied where the history supports it and named where it does not. Nothing
  is ordered and no vendor is emailed without approval. Reach for this
  whenever stock comes up — "what do I need to reorder," "am I going to run
  out," "what should I order this month," "we keep running out of filters,"
  "how much cash is sitting in the warehouse," "what is not moving," or "draft
  a PO for my supplier."
---

# Inventory Planner

Buy what sells, before it runs out, and stop buying what doesn't.

Stock is cash the owner already spent. Two things go wrong: running out of the item customers came for, and sitting on a pallet of something nobody wants. Both are visible in the sales history well before they become a problem, which is what this skill reads for.

## Step 1 — Get sales and stock

**Preferred:** Shopify for sales and inventory levels. Square and NetSuite work the same way.

**Fallback, fully supported:** a CSV of sales history plus a stock-on-hand count. Two files, or one with both. This path works with zero connectors and gives the same output. Many businesses count on a clipboard, and that is a legitimate input.

You need, per item: SKU, name, units sold by date, current stock on hand, unit cost, unit price, vendor, and lead time if known. If lead time is missing, ask for it once and remember the answer; see `reference/data_sources.md`.

**State the date the stock was counted.** A two-week-old count treated as today's puts the stockout date two weeks off.
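
A minimal sketch of the stock-on-hand half of the CSV path, showing how a blank lead time and the age of the count both stay visible. The column names, `StockRow`, `load_stock`, and the sample rows are hypothetical; `reference/data_sources.md` has the actual required fields.

```python
import csv
import io
from dataclasses import dataclass
from datetime import date
from decimal import Decimal
from typing import Optional


@dataclass
class StockRow:  # hypothetical record shape
    sku: str
    name: str
    on_hand: int
    unit_cost: Decimal
    unit_price: Decimal
    vendor: str
    lead_time_days: Optional[int]  # None means "ask the owner", never a guess
    counted_on: date


def load_stock(text: str) -> list[StockRow]:
    """Parse a stock CSV. The column names are an assumption."""
    rows = []
    for r in csv.DictReader(io.StringIO(text)):
        lead = r["lead_time_days"].strip()
        rows.append(StockRow(
            sku=r["sku"],
            name=r["name"],
            on_hand=int(r["on_hand"]),
            unit_cost=Decimal(r["unit_cost"]),
            unit_price=Decimal(r["unit_price"]),
            vendor=r["vendor"],
            lead_time_days=int(lead) if lead else None,
            counted_on=date.fromisoformat(r["counted_on"]),
        ))
    return rows


# Made-up sample data, for illustration only.
SAMPLE = """sku,name,on_hand,unit_cost,unit_price,vendor,lead_time_days,counted_on
F-100,Filter,40,6.50,14.00,Example Supply,10,2025-03-01
G-200,Gasket,12,1.25,4.00,Example Supply,,2025-03-10
"""

stock = load_stock(SAMPLE)
today = date(2025, 3, 15)
needs_lead_time = [s.sku for s in stock if s.lead_time_days is None]  # ['G-200']
count_age = {s.sku: (today - s.counted_on).days for s in stock}  # F-100: 14, G-200: 5
```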

## Step 2 — Compute velocity, both windows

For every item, compute:

- **7-day velocity** — units per day over the last week. Catches what is happening now.
- **28-day velocity** — units per day over four weeks. The stable baseline.

Both matter, and disagreement between them is information. An item selling at three times its 28-day rate this week is either trending or showing one bulk order, and those need different responses. `reference/velocity_and_reorder.md` covers how to tell them apart.
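
A minimal sketch of the two windows, using made-up sales in which a trend and a bulk order produce identical velocities. The function names are hypothetical, and the share of the week sold on its biggest day is one assumed way to separate the cases, not necessarily the test the reference file uses.

```python
from datetime import date, timedelta


def velocity(units_by_day: dict[date, int], today: date, window: int) -> float:
    """Units per day over the `window` full days before `today`."""
    days = (today - timedelta(days=n) for n in range(1, window + 1))
    return sum(units_by_day.get(d, 0) for d in days) / window


def top_day_share(units_by_day: dict[date, int], today: date) -> float:
    """Fraction of last week's units sold on one day (assumed heuristic)."""
    week = [units_by_day.get(today - timedelta(days=n), 0) for n in range(1, 8)]
    total = sum(week)
    return max(week) / total if total else 0.0


today = date(2025, 3, 29)

# Trend: 1 per day for three weeks, then 9 per day all of last week.
trend = {today - timedelta(days=n): (9 if n <= 7 else 1) for n in range(1, 29)}

# Bulk order: 1 per day throughout, except a single 57-unit day last week.
bulk = {today - timedelta(days=n): 1 for n in range(1, 29)}
bulk[today - timedelta(days=3)] = 57

trend_rates = (velocity(trend, today, 7), velocity(trend, today, 28))  # (9.0, 3.0)
bulk_rates = (velocity(bulk, today, 7), velocity(bulk, today, 28))  # (9.0, 3.0)
```

The velocities match, but the biggest day is one seventh of the week for the trend and about 90% of it for the bulk order.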

Exclude one-off distortions from the baseline where you can identify them: a single wholesale order, a returned batch, a stockout period where the item could not sell. **A period of zero sales because there was no stock is not zero demand**, and treating it as such is how an item gets under-ordered forever.
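
One way to keep those distortions out of the baseline, sketched with made-up numbers: divide by the days the item could actually sell, and subtract any one-off units first. `Day` and `clean_velocity` are names for illustration. An item with under 28 days of history has no reliable 28-day velocity.

```python
from dataclasses import dataclass
from typing import Optional


@dataclass
class Day:  # hypothetical per-day record
    units: int
    in_stock: bool = True
    one_off: int = 0  # units from an identified one-off, e.g. a wholesale order


def clean_velocity(days: list[Day], min_days: int = 28) -> Optional[float]:
    """Units per sellable day, or None with under 28 days of history."""
    sellable = [d.units - d.one_off for d in days if d.in_stock]
    if len(days) < min_days or not sellable:
        return None  # report as "not enough history"
    return sum(sellable) / len(sellable)


# Three weeks at 4 per day, then a week with an empty shelf.
window = [Day(4)] * 21 + [Day(0, in_stock=False)] * 7

naive = sum(d.units for d in window) / len(window)  # 3.0, understates demand
corrected = clean_velocity(window)  # 4.0
```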

## Step 3 — Project stockout dates, conservatively

Stockout date is stock on hand divided by the daily velocity you trust least — the higher of the two windows. Being early is cheap; being late loses the sale.
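
A minimal sketch of the projection with made-up numbers. `project_stockout` is a hypothetical name; counting forward from the day of the stock count and rounding partial days down are assumptions chosen to stay on the early side.

```python
import math
from datetime import date, timedelta
from typing import Optional


def project_stockout(
    on_hand: int, v7: float, v28: float, counted_on: date, on_order: int = 0
) -> Optional[tuple[float, date]]:
    """Return (days of cover, stockout date), or None if nothing is selling."""
    rate = max(v7, v28)  # the faster rate gives the earlier, safer date
    if rate <= 0:
        return None  # no velocity, so no cover figure and no date
    cover = (on_hand + on_order) / rate  # inbound stock counts
    # Assumption: round down so a partial day never pushes the date later.
    return cover, counted_on + timedelta(days=math.floor(cover))


result = project_stockout(90, v7=5.0, v28=3.0, counted_on=date(2025, 3, 1))
# (18.0, date(2025, 3, 19)); the 28-day rate alone would have given 30 days
```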

Then compare days of cover against lead time. What matters is not when the item runs out but whether there is still time to order:

- **Past the point of no return** — lead time exceeds days of cover. Already going to stock out. Say so plainly.
- **Order now** — cover is within lead time plus a safety buffer.
- **Order soon** — comfortable, but on the next cycle.
- **Fine** — no action.

**Never state a stockout date for an item with no reliable velocity.** New items with two weeks of history and items whose sales were interrupted get flagged as "not enough history," by name.
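
The four statuses and the no-history flag can be sketched as one ordered check. The `urgency` name is for illustration. The safety buffer is 7 days or half the lead time, whichever is larger, capped at 30 days; under 45 days of cover is order soon, and over 120 days is overstock.

```python
from typing import Optional


def urgency(
    cover_days: Optional[float],  # days left from today; None if unreliable
    lead_time: int,
) -> str:
    buffer = min(30, max(7, lead_time / 2))  # safety buffer
    if cover_days is None:
        return "not enough history"
    if lead_time > cover_days:
        return "past the point of no return"
    if cover_days <= lead_time + buffer:
        return "order now"
    if cover_days < 45:
        return "order soon"
    if cover_days > 120:
        return "overstock"  # not a reorder; goes on the slow-mover list
    return "fine"


# Made-up cover figures against a 10-day lead time.
statuses = [urgency(c, lead_time=10) for c in (8, 15, 40, 60, None)]
```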

## Step 4 — Size the reorder

Default target is **60 days of cover plus the lead time**, sized on the **28-day rate** — not on the faster of the two. The stock has to last from the day it lands until the next order lands, so leaving the lead time out runs the item short by exactly that many days every cycle. Then adjust for pack size, minimum order quantity, and what is already on order.

The two rates do different jobs, and both get named on the line: the higher one says when the item runs out, the 28-day one says how much to buy. Sizing a 60-day order off a one-week spike is how cash ends up in a pallet.

Never size a reorder without subtracting inbound stock. Double-ordering a slow item is how a business ends up with three years of it.

Round to the vendor's pack size and say which direction you rounded. Show the dollar cost of every recommendation — the owner is deciding about cash, not units.
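
A minimal sketch of the sizing with made-up numbers. It assumes the target is a stock level that on-hand and inbound units both count toward, and that rounding goes up to the next full pack; `size_reorder` and its parameters are hypothetical.

```python
import math
from decimal import Decimal


def size_reorder(
    v28: float,
    lead_time: int,
    on_hand: int,
    inbound: int,
    pack: int,
    min_order: int,
    unit_cost: Decimal,
    target_days: int = 60,
) -> tuple[int, Decimal, str]:
    """Return (units, dollar cost, rounding note)."""
    target = v28 * (target_days + lead_time)
    # round() keeps float noise from adding a phantom unit before ceil().
    need = math.ceil(round(target - on_hand - inbound, 6))
    if v28 <= 0 or need <= 0:
        return 0, Decimal("0.00"), "no order"
    wanted = max(need, min_order)
    units = -(-wanted // pack) * pack  # assumption: round up to a whole pack
    note = f"rounded up by {units - need}" if units > need else "exact"
    return units, units * unit_cost, note


order = size_reorder(
    v28=3.0, lead_time=10, on_hand=40, inbound=24,
    pack=24, min_order=48, unit_cost=Decimal("6.50"),
)
# (168, Decimal('1092.00'), 'rounded up by 22')
```

Here the target is 210 units and the gap is 146. Forgetting the 24 inbound units would have bought 192, a full extra pack.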

## Step 5 — Handle the items that are not moving

Zero-velocity and very slow items are a separate list with a separate purpose. **They are never reorder candidates.**

- **Zero velocity** — no units in 28 days. Report as a slow mover with the cash tied up in it. **Never compute days of cover for these** — nothing is selling, so nothing is running out, and the number is either an error or nonsense. The one exception is an item inside a season the owner has named, which goes on a dated watch list instead of the clear-out list.
- **Overstock** — more than 120 days of cover. Report the excess units and the dollars.
- **Dead stock** — no movement in 90 days. Suggest clearing, bundling, or discounting.

Total the cash sitting in these. That figure is usually the most surprising number in the whole report and often the most useful one.
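
A sketch of the three buckets and the cash total, on made-up items. The assumptions: dead stock outranks zero velocity so nothing is counted twice, "no movement" means no sales, overstock is measured on the 28-day rate, and watch-list items stay out of the total. `Item` and `classify_slow` are hypothetical.

```python
from dataclasses import dataclass
from decimal import Decimal
from typing import Optional


@dataclass
class Item:  # hypothetical record shape
    sku: str
    on_hand: int
    unit_cost: Decimal
    units_28d: int
    days_since_sale: int
    owner_named_season: bool = False


def classify_slow(item: Item) -> Optional[tuple[str, Decimal]]:
    """Return (bucket, cash tied up), or None if the item is moving normally."""
    if item.units_28d == 0:
        # No division on this branch: days of cover is never computed.
        if item.owner_named_season:
            return "watch list", Decimal("0.00")  # assumed: not in the total
        bucket = "dead stock" if item.days_since_sale >= 90 else "zero velocity"
        return bucket, item.on_hand * item.unit_cost
    keep = item.units_28d * 120 // 28  # whole units that 120 days would sell
    excess = item.on_hand - keep
    if excess > 0:
        return "overstock", excess * item.unit_cost  # excess units only
    return None


items = [
    Item("A", 50, Decimal("2.00"), 0, 40),
    Item("B", 200, Decimal("5.00"), 28, 1),
    Item("C", 10, Decimal("30.00"), 0, 95),
    Item("D", 25, Decimal("8.00"), 0, 60, owner_named_season=True),
    Item("E", 30, Decimal("4.00"), 56, 0),
]
slow = {i.sku: r for i in items if (r := classify_slow(i)) is not None}
idle_cash = sum((cash for _, cash in slow.values()), Decimal("0"))  # 800.00
```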

## Step 6 — Apply seasonality only where history supports it

With at least a year of history, look at how the coming period sold last year and adjust the expected sales rate accordingly.

**With less than a year, say so and do not adjust.** A seasonal multiplier invented from nine months of data is a guess wearing a suit. Ask the owner instead — they know their season better than a short history does. `reference/seasonality.md` covers both paths.
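
One form of the adjustment, following `reference/seasonality.md`: how the coming period sold last year against the 28 days just before it, applied to today's 28-day rate. That version needs a year plus 28 days of history. A factor above 3x or below 0.3x gets shown to the owner rather than applied silently. The `seasonal_rate` name and the numbers are illustrative.

```python
def seasonal_rate(daily_units: list[int], horizon: int) -> tuple[float, str]:
    """daily_units runs oldest first and ends yesterday.

    Scale the 28-day rate by last year's ratio of the coming period's
    daily rate to that of the 28 days that preceded it.
    """
    v28 = sum(daily_units[-28:]) / 28
    if len(daily_units) < 365 + 28:
        return v28, "not adjusted: ask the owner"
    start = len(daily_units) - 365  # index of 365 days before today
    before = sum(daily_units[start - 28:start]) / 28
    if before == 0:
        return v28, "not adjusted: no baseline last year"
    coming = daily_units[start:start + horizon]
    factor = (sum(coming) / len(coming)) / before
    if factor > 3 or factor < 0.3:
        return v28, f"not adjusted: show x{factor:.2f} to the owner"
    return v28 * factor, f"adjusted x{factor:.2f}"


# Made-up history: last year went from 2 to 3 per day entering this period.
long_history = [2] * 28 + [3] * 60 + [4] * 305
adjusted = seasonal_rate(long_history, horizon=60)  # (6.0, 'adjusted x1.50')

# About nine months of data: the rate is left alone and the note says why.
unadjusted = seasonal_rate([4] * 270, horizon=60)
```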

## Step 7 — Present the buy list

Lead with the total dollar amount and the count of items about to stock out. Then: order now, order soon, slow movers, and anything with too little history to judge.

Every line carries the numbers behind it — velocity, days of cover, lead time, quantity, cost. An owner who can see the reasoning approves in a minute; one who cannot rebuilds the whole thing by hand.
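
A sketch of that ordering and line format, on made-up rows. It assumes "about to stock out" covers both past-the-point-of-no-return and order-now items, and that the former are listed first; `Line`, `present`, and the wording are hypothetical.

```python
from dataclasses import dataclass
from decimal import Decimal
from typing import Optional

SECTIONS = ["past the point of no return", "order now", "order soon",
            "slow mover", "not enough history"]
URGENT = set(SECTIONS[:2])  # assumed meaning of "about to stock out"


@dataclass
class Line:  # hypothetical record shape
    sku: str
    status: str
    v7: Optional[float]
    v28: Optional[float]
    cover: Optional[float]
    lead_time: int
    qty: int
    cost: Decimal


def show(value: Optional[float]) -> str:
    """Print a missing figure as n/a instead of inventing one."""
    return "n/a" if value is None else f"{value:.1f}"


def present(lines: list[Line]) -> list[str]:
    total = sum((ln.cost for ln in lines), Decimal("0"))
    urgent = sum(ln.status in URGENT for ln in lines)
    out = [f"Total buy ${total:,.2f}; about to stock out: {urgent}"]
    for ln in sorted(lines, key=lambda x: SECTIONS.index(x.status)):
        out.append(
            f"{ln.sku} [{ln.status}] 7d {show(ln.v7)}, 28d {show(ln.v28)}, "
            f"cover {show(ln.cover)}, lead {ln.lead_time}, "
            f"qty {ln.qty}, ${ln.cost:,.2f}"
        )
    return out


report = present([
    Line("N-300", "not enough history", None, None, None, 14, 0, Decimal("0")),
    Line("G-200", "order soon", 1.0, 1.2, 35.0, 10, 48, Decimal("60.00")),
    Line("F-100", "order now", 3.0, 3.0, 13.3, 10, 168, Decimal("1092.00")),
])
# report[0] == 'Total buy $1,152.00; about to stock out: 1'
```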

Render the buy list as an HTML artifact using the house artifact style (`../../shared/artifact-style.md`): a stockout table sorted by stockout date with mono tabular-nums numerals, urgency status pills (order now / order soon / fine / past the point of no return), a reorder panel with quantities and dollar totals, and a slow-movers section with the cash tied up in it. The chat summary stays — the artifact is the full picture, not the only one.
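
A minimal sketch of the stockout table alone, to show the date sort, the tabular numerals, and the status pills. The class names, inline style, and `stockout_table` are placeholders; the house style file decides the real markup.

```python
from datetime import date
from html import escape

# Placeholder styling; the house artifact style takes precedence.
NUMERIC = "font-family: monospace; font-variant-numeric: tabular-nums"


def stockout_table(rows: list[tuple[str, date, float, str]]) -> str:
    """Render (name, stockout date, days of cover, status), earliest first."""
    body = []
    for name, when, cover, status in sorted(rows, key=lambda r: r[1]):
        pill = escape(status.replace(" ", "-"))  # hypothetical CSS class
        body.append(
            f'<tr><td>{escape(name)}</td>'
            f'<td style="{NUMERIC}">{when.isoformat()}</td>'
            f'<td style="{NUMERIC}">{cover:.1f}</td>'
            f'<td><span class="pill {pill}">{escape(status)}</span></td></tr>'
        )
    head = "<tr><th>Item</th><th>Stockout</th><th>Cover</th><th>Status</th></tr>"
    return f"<table>{head}{''.join(body)}</table>"


page = stockout_table([
    ("Nuts & bolts", date(2025, 4, 20), 36.0, "order soon"),
    ("Filter", date(2025, 3, 28), 13.0, "order now"),
])
```

Item names come from the owner's data, so they are escaped before they reach the page.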

## Step 8 — Draft POs and vendor emails, with approval

Purchase orders commit money and vendor emails go out under the owner's name, so both wait for an explicit yes.

State the vendor, the line items, and the total before asking. Draft the vendor email in the owner's voice per [the shared voice profile](../../shared/voice-profile.md). **If no profile exists yet, follow that file's "When there is no sample" instruction** — ask for three emails they have already sent a supplier. If they would rather not, write the email plain and neutral and say it is not in their voice. Never invent a personality for someone's vendor relationship.

With Google Calendar connected, offer a recurring block for the restock decision; it works far better as a rhythm than as a fire drill.

Keep the approved PO document here, since this skill owns it. With QuickBooks or NetSuite connected, hand `ap-processor` the coded memo for each PO (vendor, PO number, total, expected date, and the account, class, and job), so the bill can be three-way matched against a real record when it arrives. `ap-processor` reads POs; it does not create them.
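
A sketch of the approval gate and the memo handoff. The memo fields are the ones listed for `ap-processor`, but the key names, `PurchaseOrder`, `coded_memo`, and the sample values are assumptions rather than a format `ap-processor` is known to require.

```python
from dataclasses import dataclass, replace
from datetime import date
from decimal import Decimal
from typing import Optional


@dataclass(frozen=True)
class PurchaseOrder:  # hypothetical record shape
    vendor: str
    po_number: str
    lines: tuple[tuple[str, int, Decimal], ...]  # (sku, qty, unit cost)
    expected: date
    account: str
    class_name: str
    job: str
    approved: bool = False  # set only after an explicit yes from the owner

    @property
    def total(self) -> Decimal:
        return sum((qty * cost for _, qty, cost in self.lines), Decimal("0"))


def coded_memo(po: PurchaseOrder) -> Optional[dict[str, str]]:
    """Build the handoff memo, or None while the PO is still a draft."""
    if not po.approved:
        return None
    return {  # key names are an assumption
        "vendor": po.vendor,
        "po_number": po.po_number,
        "total": f"{po.total:.2f}",
        "expected_date": po.expected.isoformat(),
        "account": po.account,
        "class": po.class_name,
        "job": po.job,
    }


draft = PurchaseOrder(
    vendor="Example Supply",
    po_number="PO-EXAMPLE",
    lines=(("F-100", 168, Decimal("6.50")), ("G-200", 48, Decimal("1.25"))),
    expected=date(2025, 3, 25),
    account="Inventory",
    class_name="Retail",
    job="Restock",
)
before_yes = coded_memo(draft)  # None
after_yes = coded_memo(replace(draft, approved=True))  # total is '1152.00'
```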

## Closing offer

Close with one line on what was decided: the total buy and the items about to run out. Then offer the most relevant next step with its exact trigger phrase: "reorder" (`/restock`) when the owner wants the POs drafted and sent end to end. Add up to two more from the router's table, such as "cash forecast" (`cash-flow-snapshot`) or "pay the bills" (`/pay-the-bills`). Make three offers at most, and never repeat one the owner already declined this session.

## What not to do

- **Do not invent a velocity, a lead time, or a stockout date.** Too little history is reported by SKU, not smoothed over.
- **Do not treat an out-of-stock period as zero demand.** It is suppressed demand and it biases everything downstream.
- **Do not recommend reordering a zero-velocity item.** No sales means stop buying, not buy more.
- **Do not size a reorder without subtracting what is already inbound.**
- **Do not apply seasonality without a year of history.** Ask the owner instead.
- **Do not send a PO or a vendor email without approval.** One spends the owner's money, the other their goodwill.
- **Do not report units without dollars.** The owner thinks in cash.

## Reference files

- `reference/data_sources.md` — Shopify, Square, NetSuite, and the CSV path, with required fields
- `reference/velocity_and_reorder.md` — the 7/28-day math, distortion handling, and reorder sizing
- `reference/seasonality.md` — when to adjust, when to ask, and how to say which you did
- `reference/po_drafting.md` — purchase order structure and vendor email drafting
- `reference/gotchas.md` — the mistakes that stock out a bestseller or bury cash in a pallet

## Using a tool that isn't listed

The connectors named in this skill are the tested paths, not a wall. If the owner wants this flow to use a tool that isn't connected or listed, offer `build-connector` — it checks the connector directory first and connects through Zapier otherwise, never hand-building against a raw API. Once the connection exists, the tool joins this skill like any other optional connector, under the same approval gates.
