# Data Sources

Where sales and stock come from, and what has to be in the data before any of the math is trustworthy.

---

## Required fields

Everything downstream depends on these. When a field is missing, follow the last column. Anything the owner has to supply is asked for once and remembered.

| Field | Needed for | If missing |
|---|---|---|
| SKU or item ID | Everything | Cannot proceed for that item |
| Item name | The report being readable | Use the SKU and say the name is missing |
| Units sold, by date | Velocity | No velocity, no stockout date. Flag the item |
| Stock on hand | Days of cover | Flag; velocity alone cannot tell you when it runs out |
| As-of date for the count | Accuracy of everything | Ask. A stale count is the most common silent error here |
| Unit cost | Dollar figures on the buy list | Report units only for that item and say why |
| Unit price | Overstock cash and margin context | Optional but useful. Proceed without it |
| Vendor | PO drafting | Group as "vendor unknown" and ask |
| Lead time | Whether there is still time to order | Ask once per vendor and remember |
| Units on order | Not double-ordering | Ask. This one is worth chasing, because leaving it out causes real over-buying |
| Pack size / minimum order quantity (MOQ) | Realistic quantities | Round to whole units and note that pack size / MOQ was not applied |
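
The "If missing" column can be read as a lookup. A minimal sketch, assuming each item arrives as a dict; the `triage` helper and the field keys `as_of_date` and `pack_size` are hypothetical, and the action strings paraphrase the table. Unit price is left out because it is optional.

```python
# Actions paraphrase the "If missing" column.
# The keys as_of_date and pack_size are hypothetical names.
IF_MISSING = {
    "name": "use the SKU and say the name is missing",
    "units_sold": "flag: no velocity, no stockout date",
    "on_hand": "flag: no days of cover",
    "as_of_date": "ask",
    "unit_cost": "report units only and say why",
    "vendor": 'group as "vendor unknown" and ask',
    "lead_time_days": "ask once per vendor and remember",
    "on_order": "ask",
    "pack_size": "round to whole units and note it",
}


def triage(item):
    """Hypothetical helper: return {field: action} for each missing field."""

    def missing(field):
        # None and "" count as missing; 0 is a real value.
        return item.get(field) in (None, "")

    if missing("sku"):
        return {"sku": "cannot proceed for this item"}
    return {f: action for f, action in IF_MISSING.items() if missing(f)}
```

The test for "missing" is explicit rather than a truthiness check, so zero on hand or zero on order is kept as data instead of triggering a question.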

---

## Shopify

The preferred source. Pull:

- Orders with line items over the lookback window: at least 90 days, or 400 days if seasonality is in scope
- Inventory levels per variant per location (`get-inventory-levels` takes one `productId` per call, so loop over the products the run needs; see `../../../shared/connector-call-shapes.md`)
- Product and variant records for cost, price, and vendor

Watch for:

- **Multi-location inventory.** Total across locations only if the owner sells from one pool. Otherwise stockouts are per location and a total hides them.
- **Variants.** Velocity belongs at the variant level. A shirt that sells fine in medium and never in XL looks healthy at the product level.
- **Cancelled and refunded orders.** Exclude them from units sold.
- **Bundles and kits.** A bundle sale consumes component stock. If the store uses bundles, ask how components are tracked before trusting the numbers.
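
The location, variant, and cancellation rules come down to which rows are dropped and which key the totals are grouped by. A minimal sketch, assuming orders and inventory levels have already been flattened into plain dicts; the keys (`status`, `lines`, `variant_id`, `location_id`, `quantity`, `available`), the status values, and both function names are hypothetical, not Shopify's schema.

```python
from collections import defaultdict

# Hypothetical status values, not Shopify's field names.
EXCLUDED_STATUSES = {"cancelled", "refunded"}


def units_sold_by_variant(orders):
    """Sum units per variant, skipping cancelled and refunded orders."""
    totals = defaultdict(int)
    for order in orders:
        if order["status"] in EXCLUDED_STATUSES:
            continue
        for line in order["lines"]:
            totals[line["variant_id"]] += line["quantity"]
    return dict(totals)


def stock_on_hand(levels, one_pool):
    """Total across locations only when the owner sells from one pool."""
    totals = defaultdict(int)
    for level in levels:
        if one_pool:
            key = level["variant_id"]
        else:
            key = (level["variant_id"], level["location_id"])
        totals[key] += level["available"]
    return dict(totals)


levels = [
    {"variant_id": "shirt-M", "location_id": "shop", "available": 0},
    {"variant_id": "shirt-M", "location_id": "warehouse", "available": 12},
]
print(stock_on_hand(levels, one_pool=True))   # the pooled total hides the empty shop
print(stock_on_hand(levels, one_pool=False))  # the shop's zero stays visible
```

The sketch drops whole orders only. Partial refunds and bundle components are not modeled.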

## Square

Same shape as Shopify, different names. Sales come from transactions, stock from the item catalog's inventory counts. Square inventory tracking is often enabled for only some items, so check which items actually have counts before treating a zero as out of stock.
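
One way to keep "not tracked" apart from "sold out" is to carry the former as `None`. A minimal sketch, assuming each item has been reduced to a dict with hypothetical `tracked` and `quantity` keys (not Square's field names); `usable_count` is a hypothetical helper.

```python
def usable_count(item):
    """Return the count only if tracking is on; None means no usable count."""
    # "tracked" and "quantity" are hypothetical keys.
    if not item.get("tracked"):
        return None
    return item.get("quantity")


items = {
    "mug": {"tracked": True, "quantity": 0},     # a real zero
    "candle": {"tracked": False, "quantity": 0},  # a zero that means nothing
}
counts = {sku: usable_count(item) for sku, item in items.items()}
out_of_stock = [sku for sku, n in counts.items() if n == 0]
no_count = [sku for sku, n in counts.items() if n is None]
```

Items in `no_count` get the same treatment as any item missing stock on hand: flagged, with no days of cover.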

## NetSuite

The ERP path, for owners at the top end. Item records carry cost, preferred vendor, lead time, and reorder points that someone has already set. **Use the existing reorder points as context, not as truth.** They are frequently years stale, so point out where the computed number diverges from the stored one.
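
That comparison can be sketched as a filter and a sort. This assumes the stored and computed reorder points are both available as `{sku: units}` dicts; the `divergences` name and the 25% tolerance are assumptions for illustration.

```python
def divergences(stored, computed, tolerance=0.25):
    """List (sku, stored, computed, gap) where the two reorder points disagree.

    The function name and the 25% default tolerance are assumptions.
    """
    rows = []
    for sku, new in computed.items():
        old = stored.get(sku)
        if old is None:
            continue  # nothing stored to compare against
        gap = new - old
        # max(old, 1) keeps the threshold nonzero when the stored value is 0.
        if abs(gap) > tolerance * max(old, 1):
            rows.append((sku, old, new, gap))
    # Largest disagreement in units first.
    return sorted(rows, key=lambda row: abs(row[3]), reverse=True)
```

Both numbers stay in the output so the owner sees the stored value next to the computed one.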

---

## The CSV path

A fully supported mode. The data can arrive as two files or as one combined file.

**Sales history file**, one row per sale or per item-day:

```
sku, date, units_sold
```

**Stock file:**

```
sku, name, on_hand, unit_cost, vendor, lead_time_days, on_order
```

Accept whatever column names came out of the owner's system and map them to these fields. Report the mapping back so the owner can catch a wrong guess before it becomes a purchase order.
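
A minimal sketch of that mapping for the sales history file, using an alias table. The aliases, the `map_columns` helper, and the sample export are hypothetical; a real export will need its own aliases.

```python
import csv
import io

# Hypothetical aliases; only the three target names come from the format above.
ALIASES = {
    "sku": {"sku", "item_id", "part_number"},
    "date": {"date", "sale_date"},
    "units_sold": {"units_sold", "qty_sold"},
}


def map_columns(headers):
    """Return (mapping, unmapped headers, fields with no column)."""
    mapping, unmapped = {}, []
    for header in headers:
        key = header.strip().lower().replace(" ", "_")
        field = next((f for f, names in ALIASES.items() if key in names), None)
        # A second column matching an already mapped field is reported, not used.
        if field is None or field in mapping.values():
            unmapped.append(header)
        else:
            mapping[header] = field
    missing = [f for f in ALIASES if f not in mapping.values()]
    return mapping, unmapped, missing


# Hypothetical export with the owner's own column names.
export = "Part Number, Sale Date, Qty Sold, Branch\nA-100, 2024-03-01, 4, Main\n"
headers = next(csv.reader(io.StringIO(export), skipinitialspace=True))
mapping, unmapped, missing = map_columns(headers)

for header, field in mapping.items():
    print(f"{header} -> {field}")
print("not used:", unmapped)
print("still needed:", missing)
```

All three results go back to the owner: a column listed as unused may be the one the mapping should have picked.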

**Ask for the as-of date of the stock count.** It is almost never in the file, and it is the difference between a stockout date that is right and one that is two weeks late.
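
A short sketch of where that error comes from, assuming days of cover is stock on hand divided by daily velocity, velocity is steady and positive, and nothing was received after the count. The `stockout_date` helper and all numbers and dates are hypothetical.

```python
from datetime import date, timedelta


def stockout_date(on_hand, units_per_day, counted_on):
    """Hypothetical helper: project forward from the day of the count."""
    # Assumption: days of cover = on_hand / units_per_day, rounded down.
    return counted_on + timedelta(days=int(on_hand / units_per_day))


counted_on = date(2024, 3, 1)  # hypothetical as-of date
today = date(2024, 3, 15)      # hypothetical run date

right = stockout_date(60, 2, counted_on)  # 2024-03-31
wrong = stockout_date(60, 2, today)       # 2024-04-14, treats the count as fresh
days_late = (wrong - right).days          # 14
```

Under these assumptions the projection is late by exactly the age of the count.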

---

## Data quality checks before any math

Run these and report what they find:

1. **Negative stock.** It shows up in most systems, and it means the count is wrong. Flag it.
2. **Items with sales and no stock record**, or stock and no sales record.
3. **Duplicate SKUs** with different names.
4. **A history window shorter than 28 days.** Say so; the 28-day velocity will not be reliable.
5. **Zero-sales stretches** that coincide with zero stock. These are stockouts, not demand. See `velocity_and_reorder.md`.
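
The five checks can be sketched as one pass that reports findings and changes nothing. This assumes rows use the CSV column names with dates and numbers already parsed. The `quality_report` name, its result keys, and `stock_by_day` are hypothetical; check 5 needs a daily stock history, which a single stock file does not contain.

```python
from collections import defaultdict


def quality_report(sales, stock, stock_by_day):
    """Run the five checks.

    sales: rows with sku, date (datetime.date), units_sold
    stock: rows with sku, name, on_hand
    stock_by_day: hypothetical {(sku, date): on_hand} history, {} if unavailable
    """
    names = defaultdict(set)
    for row in stock:
        names[row["sku"]].add(row["name"])

    sold = defaultdict(int)
    for row in sales:
        sold[(row["sku"], row["date"])] += row["units_sold"]

    sales_skus = {row["sku"] for row in sales}
    stock_skus = set(names)
    dates = [row["date"] for row in sales]
    # Inclusive span from the first sales row to the last.
    window_days = (max(dates) - min(dates)).days + 1 if dates else 0

    return {
        "negative_stock": sorted({r["sku"] for r in stock if r["on_hand"] < 0}),
        "sales_no_stock": sorted(sales_skus - stock_skus),
        "stock_no_sales": sorted(stock_skus - sales_skus),
        "duplicate_skus": sorted(s for s, n in names.items() if len(n) > 1),
        "short_history": window_days < 28,
        # Days with nothing on the shelf and nothing sold.
        "stockout_days": sorted(
            key
            for key, on_hand in stock_by_day.items()
            if on_hand == 0 and sold.get(key, 0) == 0
        ),
    }
```

An empty `stockout_days` means little when no stock history was supplied, so report that case as "not checked" rather than "clean".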

---

## Worked example

Okonkwo Mechanical stocks common parts on the trucks and in the shop. There is no Shopify store, so Ray exported two CSVs from his supply-house portal and counted the shop shelf on a Saturday.

- 84 SKUs, 120 days of usage history
- Stock count as of 3/15, confirmed with Ray
- Lead times missing for every SKU; Ray gave them by vendor for two vendors: Ferguson 3 days, Watsco 10 days
- 6 SKUs had usage but no stock line (parts pulled straight to jobs, never shelved). Excluded and reported
- 2 negative counts flagged, both compressors, both recounted
