# Gotchas

The mistakes that stock out a bestseller or bury cash in a pallet. Inventory errors are slow and expensive: they show up weeks later as a missed sale, or as a shelf nobody touches for two years.

---

## Gotcha: counting a stockout as zero demand

**Why it matters:** This is the most damaging error in the whole skill, and it is self-reinforcing. The item ran out because it sells. The zero-sales days drag the velocity down. The next order is smaller. It runs out sooner. Repeat.

### Bad

```
MERV 11 filter: 12 units sold in 28 days = 0.43/day. Slow mover, no reorder.
```
(the shelf was empty for 20 of those 28 days)

### Good

```
MERV 11 filter: 12 units in the 8 days it was actually in stock = 1.5/day.
Out of stock 20 of the last 28 days. That is suppressed demand, not slow sales.
Planning on 1.5/day.
```
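
A minimal sketch of the in-stock calculation, assuming a daily history with an in-stock flag is available. The name `in_stock_velocity` and the day-by-day split of the 12 units are hypothetical; only the totals come from the example above.

```python
def in_stock_velocity(days):
    """Units per day over in-stock days only, or None if never in stock."""
    # Assumption: days is a list of (units_sold, was_in_stock), one per day.
    stocked = [units for units, in_stock in days if in_stock]
    if not stocked:
        return None  # no evidence either way; do not report 0
    return sum(stocked) / len(stocked)


# Hypothetical split: 12 units over 8 stocked days, then 20 empty days.
history = [(2, True)] * 4 + [(1, True)] * 4 + [(0, False)] * 20

naive = sum(units for units, _ in history) / len(history)
print(round(naive, 2))             # 0.43
print(in_stock_velocity(history))  # 1.5
```

Returning `None` rather than `0` keeps a fully stocked-out item from being mistaken for a dead one.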

---

## Gotcha: ordering into a one-week spike

**Why it matters:** A single bulk order makes an ordinary item look like a runaway for exactly seven days. Sixty days of cover sized off that number is a pallet the owner paid for and will look at for a year.

### Bad

7-day velocity 5.8/day vs 28-day 0.4/day. Size 60 days at 5.8/day.

### Good

```
7-day rate is 14x the 28-day rate. Looking at the orders: one sale of 40 units
on the 9th. That is a job, not a trend. Sizing on the 28-day rate and noting
it in case that customer comes back.
```
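
One way to sketch this check, assuming order-level quantities for the last seven days. The 1.5x ratio follows the skill's rule to look at the underlying orders when the 7-day and 28-day rates disagree by more than 50%. The function name and the extra 1-unit order are illustrative.

```python
def is_one_off_spike(week_orders, baseline_rate, ratio=1.5):
    """True if the week is far above baseline and one order explains it."""
    units = sum(week_orders)
    if units == 0:
        return False
    spiking = units / 7 > ratio * baseline_rate
    one_order_dominates = (units - max(week_orders)) / 7 <= ratio * baseline_rate
    return spiking and one_order_dominates


week = [40, 1]  # the 40-unit job plus one hypothetical ordinary sale
print(is_one_off_spike(week, baseline_rate=0.4))  # True

# 60 days of cover at the spike rate vs the baseline rate
print(round(60 * 5.8), round(60 * 0.4))  # 348 24
```

The baseline has to exclude the one-off order. A 28-day window that contains the 40-unit order cannot average below 40 / 28, about 1.4/day, so it would still oversize the buy.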

---

## Gotcha: recommending a reorder for a zero-velocity item

**Why it matters:** Zero sales in 28 days with stock on the shelf means stop buying. A reorder point set years ago in the ERP will happily say otherwise, and following it converts working capital into shelf decoration.

### Bad

NetSuite reorder point says 24, on hand is 6, so order 18.

### Good

```
Zero units sold in 28 days. The stored reorder point of 24 is stale.
Not a reorder. Six units, USD 340 tied up. Worth clearing.
```
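
A rough sketch of a gate that runs before any stored reorder point is read. The name `reorder_gate`, its return labels, and the 14-day minimum are assumptions; the point is to separate "nobody bought it" from "there was nothing to buy".

```python
def reorder_gate(units_sold, days_in_stock, min_days=14):
    """Decide whether a 28-day window supports sizing a reorder at all."""
    if units_sold > 0:
        return "size on velocity"
    # Assumption: under min_days on the shelf is too little evidence to call it dead.
    if days_in_stock < min_days:
        return "check stockouts"
    return "no reorder"


stale_suggestion = 24 - 6  # stored reorder point minus on hand
print(stale_suggestion)                              # 18
print(reorder_gate(units_sold=0, days_in_stock=28))  # no reorder
print(reorder_gate(units_sold=0, days_in_stock=3))   # check stockouts
```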

---

## Gotcha: forgetting what is already on order

**Why it matters:** Ordering the same item twice, three weeks apart, is the classic double-buy, and it usually happens right after a stockout scare, when the owner is paying attention.

### Bad

On hand 38, target 258, so 220 short: order 240 (6 cases of 40).

### Good

```
On hand 38, 160 already inbound from the 3/2 order, target 258 total.
That leaves 60, which rounds up to 2 cases of 40, so 80 units. If that
inbound number is wrong, tell me, because it changes the order.
```
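
The arithmetic can be sketched as below, assuming the vendor sells whole cases only and the inbound order arrives within the cover period. The name `order_units` is hypothetical; the numbers are the ones above.

```python
import math


def order_units(target, on_hand, inbound, case_size):
    """Units to order after netting stock and open orders, in whole cases."""
    gap = max(0, target - on_hand - inbound)  # never a negative order
    # Assumption: partial cases are not sold, so round up.
    return math.ceil(gap / case_size) * case_size


print(order_units(258, 38, inbound=0, case_size=40))    # 240, inbound forgotten
print(order_units(258, 38, inbound=160, case_size=40))  # 80
```

Giving `inbound` no default value forces the caller to state it, even when it is zero.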

---

## Gotcha: a stock count with no as-of date

**Why it matters:** Everything downstream is stock divided by velocity. A two-week-old count on a fast mover produces a stockout date that has already passed.

### Bad

Take the uploaded count at face value and project from today.

### Good

Ask when it was counted. If the count is from the 1st and today is the 15th, either net out two weeks of sales or ask for a fresh count on the fast movers, and say which you did.
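
A small sketch of how far the date moves, assuming steady velocity and no receipts since the count. Average velocity stands in here for actual sales; net out the real sales when they are available. The function name, the dates, the 50 units, and the 4/day rate are all hypothetical.

```python
from datetime import date, timedelta


def stockout_date(count, as_of, velocity):
    """Date by which the count is projected to run down, anchored on as_of."""
    if as_of is None:
        raise ValueError("ask when the stock was counted")
    # Assumption: constant positive velocity and nothing received since the count.
    return as_of + timedelta(days=int(count / velocity))


counted_on, today = date(2025, 3, 1), date(2025, 3, 15)  # hypothetical dates

print(stockout_date(50, today, 4))       # 2025-03-27, count treated as today's
print(stockout_date(50, counted_on, 4))  # 2025-03-13, two days ago
```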

---

## Gotcha: seasonality invented from partial history

**Why it matters:** A multiplier computed from nine months looks exactly like one computed from three years. It gets used to buy real stock, and nobody can tell later which kind it was.

### Bad

```
June factor: 1.6x (computed)
```
(from 120 days of data that do not include a June)

### Good

```
120 days of history with no June in it, so I cannot compute a seasonal factor.
You know this better than the data does. Roughly how much heavier is June?
```
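
A minimal sketch of a guard that refuses to compute instead of guessing. It requires at least 400 days of history and defines the factor as units sold in the same window last year over units sold in the trailing 28 days last year. The function name and the sample data are illustrative.

```python
def seasonal_factor(history_days, same_window_last_year, trailing_28d_last_year):
    """Seasonal factor for the planning window, or None if history is partial."""
    if history_days < 400:
        return None  # ask the owner instead of inventing a season
    return same_window_last_year / trailing_28d_last_year


# Hypothetical data: 120 days with no June, then 400 days.
print(seasonal_factor(120, 0, 0))      # None
print(seasonal_factor(400, 160, 100))  # 1.6
```

A factor above 3x or below 0.3x gets shown to the owner rather than applied silently.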

---

## Gotcha: velocity at the product level instead of the variant

**Why it matters:** A product that sells well in one size and never in another looks healthy in aggregate. The good size stocks out while the bad size accumulates, and the product-level number shows neither.

### Bad

Filter, 20x25: 4.1/day, 38 on hand, healthy.

### Good

Split by variant. The 1-inch is running out in four days; the 4-inch has nine months of cover. Two different problems, one product line.
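
A short sketch of how the aggregate hides both problems. The per-variant split is hypothetical, chosen only so it adds up to the 38 units and 4.1/day above; `days_of_cover` is an assumed helper name.

```python
def days_of_cover(on_hand, velocity):
    """On-hand units divided by units per day; None when nothing is selling."""
    return None if velocity == 0 else on_hand / velocity


# Hypothetical split: variant -> (on hand, units per day)
variants = {"1-inch": (16, 4.02), "4-inch": (22, 0.08)}

total_units = sum(units for units, _ in variants.values())
total_rate = sum(rate for _, rate in variants.values())
product_cover = round(days_of_cover(total_units, total_rate))
variant_cover = {name: round(days_of_cover(*row)) for name, row in variants.items()}

print(product_cover)  # 9
print(variant_cover)  # {'1-inch': 4, '4-inch': 275}
```

The product-level nine days describes neither variant: one has four days, the other about nine months.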

---

## Gotcha: reporting units without dollars

**Why it matters:** Owners decide about cash. "Order 240 filters" is not a decision they can make; "USD 888" is.

### Bad

A buy list of quantities with no cost column.

### Good

Every line costed, every vendor subtotaled, and the total stated before the approval question.
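
A minimal sketch of a costed buy list. The USD 3.70 unit cost is implied by 240 filters for USD 888; the vendor names, the other two lines, and `cost_buy_list` are hypothetical.

```python
from decimal import Decimal


def cost_buy_list(lines):
    """Return (subtotal per vendor, grand total) for (vendor, item, qty, cost) rows."""
    subtotals = {}
    for vendor, item, qty, unit_cost in lines:
        if unit_cost is None:
            raise ValueError(f"no cost for {item}; ask before presenting a total")
        line_total = qty * Decimal(unit_cost)  # costs as strings, exact in cents
        subtotals[vendor] = subtotals.get(vendor, Decimal("0")) + line_total
    return subtotals, sum(subtotals.values(), Decimal("0"))


buy_list = [
    ("Vendor A", "filter", 240, "3.70"),    # USD 888.00
    ("Vendor A", "belt", 10, "6.50"),       # hypothetical line
    ("Vendor B", "capacitor", 12, "11.25"), # hypothetical line
]
subtotals, total = cost_buy_list(buy_list)
for vendor, amount in subtotals.items():
    print(f"{vendor}: USD {amount}")  # 953.00, then 135.00
print(f"Total: USD {total}")          # Total: USD 1088.00
```

Failing on a missing cost avoids a total that silently leaves a line out.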

---

## Gotcha: quietly accepting a vendor substitution

**Why it matters:** A different part number goes onto a customer's equipment. That is the owner's call and sometimes a warranty question, never a shipping detail.

### Bad

Vendor swaps a compatible capacitor, order updated, nothing said.

### Good

Report the substitution, the part numbers both ways, and the effect on cover if the owner rejects it. Then let them decide.
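
A possible shape for that report, assuming a rejected substitution means nothing arrives on this order. The function name, part numbers, and quantities are placeholders, not real parts.

```python
def substitution_report(ordered, offered, on_hand, qty, velocity):
    """Facts the owner needs to decide; the order itself is left unchanged."""
    return {
        "ordered_part": ordered,
        "offered_part": offered,
        "cover_days_if_accepted": round((on_hand + qty) / velocity),
        # Assumption: rejecting means no units arrive on this order.
        "cover_days_if_rejected": round(on_hand / velocity),
        "status": "waiting on owner",
    }


# Hypothetical part numbers and quantities
report = substitution_report("PART-ORDERED", "PART-OFFERED", 6, 24, 0.5)
print(report["cover_days_if_accepted"], report["cover_days_if_rejected"])  # 60 12
```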
