# PO Drafting and Vendor Emails

How an approved buy list becomes purchase orders and vendor emails, and the approval gate in front of both.

---

## The gate

A purchase order commits the owner's money and a vendor email goes out under their name. Neither happens without an explicit yes.

State the per-vendor amounts and the total before asking:

> Ferguson: 8 items, 640 units, USD 4,180. Watsco: 3 items, USD 2,290.
> Total USD 6,470 across two POs. Draft them?

**The dollar total goes before the question.** The owner is deciding about cash, and units alone do not tell them what they need to know.

Approve per vendor, not per buy list. An owner may want the Ferguson order today and the Watsco one next week, and forcing an all-or-nothing yes gets a no.
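
A minimal sketch of the gate, using the Ferguson and Watsco figures from the example. The `orders` and `answers` shapes and both function names are hypothetical; the point is that dollars are stated first and only an explicit yes clears a vendor.

```python
from decimal import Decimal

# Hypothetical shape: vendor -> (item count, USD total).
orders = {
    "Ferguson": (8, Decimal("4180")),
    "Watsco": (3, Decimal("2290")),
}


def approval_summary(orders):
    """Build the dollar statement that goes before the question."""
    lines = [f"{v}: {n} items, USD {usd:,}." for v, (n, usd) in orders.items()]
    total = sum(usd for _, usd in orders.values())
    lines.append(f"Total USD {total:,}.")
    return "\n".join(lines)


def cleared_to_draft(orders, answers):
    """Return only the vendors the owner explicitly said yes to."""
    # A missing answer, or anything other than "yes", is not approval.
    return [v for v in orders if answers.get(v) == "yes"]


print(approval_summary(orders))
print(cleared_to_draft(orders, {"Ferguson": "yes", "Watsco": "next week"}))
```

Because the check runs per vendor, a "next week" on Watsco holds that PO without blocking Ferguson.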

---

## Purchase order structure

One PO per vendor. Standard contents:

- PO number, following the owner's existing numbering if they have one (ask rather than starting a new series)
- PO date, and the requested delivery date based on lead time
- Ship-to and bill-to
- Line items: SKU, description, quantity, pack or unit of measure, unit price, extended price
- Subtotal, expected freight, total
- The owner's terms, payment method, and contact

**Use the last known price per item and say when it is from.** A price from four months ago is fine to work with; an old price presented as current sets up a variance argument later. When there is no known price, leave it blank rather than guessing. The vendor will price it.
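
One way the pricing rule could look on a line item. `POLine`, its field names, the SKUs, and the price date are hypothetical placeholders.

```python
from dataclasses import dataclass
from datetime import date
from decimal import Decimal
from typing import Optional


@dataclass
class POLine:  # hypothetical structure
    sku: str
    description: str
    qty: int
    uom: str
    unit_price: Optional[Decimal] = None  # None means no known price
    price_date: Optional[date] = None     # when the price was last seen

    def render(self):
        head = f"{self.sku}, {self.description}, {self.qty} {self.uom}"
        if self.unit_price is None:
            return head  # price left blank for the vendor to fill in
        extended = self.qty * self.unit_price
        return (f"{head}, USD {self.unit_price:,.2f} (as of {self.price_date}), "
                f"USD {extended:,.2f}")


def subtotal(lines):
    """Return the sum of priced lines."""
    priced = [l for l in lines if l.unit_price is not None]
    return sum((l.qty * l.unit_price for l in priced), Decimal("0"))


# Placeholder SKUs and price date.
lines = [
    POLine("SKU-A", "filter 20x25x1", 240, "ea", Decimal("3.70"), date(2025, 2, 10)),
    POLine("SKU-B", "new item", 10, "ea"),
]
for line in lines:
    print(line.render())
print(subtotal(lines))
```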

---

## Vendor email

Read the shared voice profile at `../../../shared/voice-profile.md` before writing. These go out under the owner's name to people they have real relationships with, and a message that sounds like software damages that.

Keep it short. The useful content is:

- What is being ordered, or a reference to the attached PO
- When they need it by, and why if the timing is tight
- Any question: availability, a substitution, a price check
- How the owner wants confirmation

What to avoid: apologizing for ordering, over-explaining, and any pleasantry the owner would not actually write.

**A price question is worth including when the last known price is stale.** Asking "is this still USD 14.80 a case?" costs one line and prevents the variance that `ap-processor` would otherwise flag when the bill arrives.

---

## Substitutions and backorders

When a vendor comes back with a substitution or a partial shipment:

- Recompute days of cover on what is actually coming, not what was ordered
- Report the gap between ordered and confirmed quantity, and whether it changes the stockout date
- Never accept a substitution on the owner's behalf; a different part number is a decision about what goes on a customer's job
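
The recompute can be sketched as follows, assuming days of cover means units available divided by a steady daily usage rate. The function name, quantities, and dates are hypothetical, and treating substituted units as zero until the owner accepts them is an assumption that follows from the last rule.

```python
from datetime import date, timedelta


def stockout_date(today, on_hand, incoming, arrival, daily_use):
    """Estimate the stockout date, assuming steady daily usage."""
    shelf_empty = today + timedelta(days=on_hand // daily_use)
    if shelf_empty < arrival:
        return shelf_empty  # stock runs out before the delivery lands
    return today + timedelta(days=(on_hand + incoming) // daily_use)


# Placeholder figures. "confirmed" excludes any substituted units
# the owner has not yet accepted (assumption).
today, arrival = date(2025, 6, 9), date(2025, 6, 12)
on_hand, daily_use = 40, 8
ordered, confirmed = 240, 160

planned = stockout_date(today, on_hand, ordered, arrival, daily_use)
actual = stockout_date(today, on_hand, confirmed, arrival, daily_use)
print(f"Short {ordered - confirmed} units; stockout moves from {planned} to {actual}.")
```

The early return matters for backorders: if the delivery slips past the day the shelf empties, the incoming quantity does not prevent that stockout.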

---

## Handoff to AP

When QuickBooks or NetSuite is connected, approved POs go into the ledger so `ap-processor` can run the three-way match when the bill arrives. That closes the loop: what was ordered, what showed up, what was billed.

When neither is connected, keep the POs as files and tell the owner those files are the matching record. A PO nobody can find later cannot catch an overbilling.
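
A minimal sketch of a three-way match on one line item, to show why the PO has to be findable. This is not how `ap-processor` is implemented; the function, its parameters, and the billed figures are placeholders for illustration. The tolerances are the `ap-processor` defaults for an owner with no policy of their own.

```python
from decimal import Decimal


def three_way_match(po_qty, po_price, received_qty, billed_qty, billed_price):
    """Compare ordered, received, and billed values; return any mismatches."""
    # Default tolerances: flag any quantity overage; flag a price variance
    # above 2% or USD 25 per line, whichever is larger.
    flags = []
    if received_qty > po_qty:
        flags.append(f"received {received_qty}, ordered {po_qty}")
    if billed_qty > received_qty:
        flags.append(f"billed {billed_qty}, received {received_qty}")
    variance = (billed_price - po_price) * billed_qty
    tolerance = max(Decimal("0.02") * po_price * billed_qty, Decimal("25"))
    if variance > tolerance:
        flags.append(f"price variance USD {variance:.2f}")
    return flags


# Hypothetical bill: right quantity, higher unit price than the PO.
print(three_way_match(24, Decimal("11.40"), 24, 24, Decimal("12.60")))
```

Without the PO price, the last comparison has nothing to check against and the overbilling passes.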

---

## Calendar rhythm

With Google Calendar connected, offer a recurring block for the restock review: weekly or every two weeks, depending on lead times.

Restocking works far better as a rhythm than as an emergency. An owner who looks at the buy list every Tuesday for twenty minutes rarely stocks out. One who looks only when a customer asks for something is already out of it.

Offer once. If they decline, do not ask again.
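
A small sketch of the offer, expressing the rhythm as an iCalendar (RFC 5545) recurrence rule. The function names and the `already_offered` flag are hypothetical, and Tuesday is only the example day used in this section.

```python
def review_rrule(every_n_weeks, weekday="TU"):
    """Build a recurrence rule for a weekly (1) or every-two-weeks (2) review."""
    if every_n_weeks not in (1, 2):
        raise ValueError("review runs every 1 or 2 weeks")
    return f"RRULE:FREQ=WEEKLY;INTERVAL={every_n_weeks};BYDAY={weekday}"


def should_offer(calendar_connected, already_offered):
    """Offer only with a calendar connected, and only once."""
    # Assumption: already_offered is remembered between sessions.
    return calendar_connected and not already_offered


if should_offer(calendar_connected=True, already_offered=False):
    print(review_rrule(2))
```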

---

## Worked example

Ray's June order, after approval.

**PO 2041: Ferguson Supply**, delivery requested 6/12

- 240 ea, MERV 11 filter 20x25x1, USD 3.70 ea, USD 888.00
- 24 ea, 45/5 capacitor, USD 11.40 ea, USD 273.60
- 6 ea, contactor 2-pole 30A, USD 18.90 ea, USD 113.40
- Subtotal USD 1,275.00, freight per usual terms

Email drafted to Ray's rep, three sentences, asking whether the filter price still holds and confirming the Thursday delivery. Held for Ray's approval before sending.
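
A quick check of the PO 2041 arithmetic. Quantities and prices come from the order above; the variable names and the use of `Decimal` (to avoid floating-point cents drift) are choices made for this sketch.

```python
from decimal import Decimal

# (description, quantity, unit price in USD) from PO 2041.
po_2041 = [
    ("filter 20x25x1", 240, Decimal("3.70")),
    ("45/5 capacitor", 24, Decimal("11.40")),
    ("contactor 2-pole 30A", 6, Decimal("18.90")),
]

# Extended price is quantity times unit price; freight is not included.
extended = [qty * price for _, qty, price in po_2041]
po_subtotal = sum(extended)

print(f"Subtotal USD {po_subtotal:,.2f}")  # Subtotal USD 1,275.00
```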
