# Seasonality

When to adjust for the season, when to ask instead, and how to say which you did.

---

## The threshold

**Adjust only with at least 400 days of history.** That covers a full year plus the 28 days leading up to today's date last year (365 + 28 = 393 days), so the same weeks can be compared year over year.

With less than that, do not compute a multiplier. Ask the owner.

The reason is simple: a seasonal factor derived from nine months of data is arithmetic performed on an assumption. It comes out looking like a real number ("1.6x for June"), and it will be used to buy real stock. The owner already knows their season better than that number does, and asking takes one line.
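
A minimal sketch of the gate, assuming history is measured from the earliest recorded sale. The function name and the two return strings are hypothetical; only the 400-day threshold comes from this section.

```python
from datetime import date

MIN_HISTORY_DAYS = 400  # threshold from this section


def seasonality_mode(first_sale: date, today: date) -> str:
    """Hypothetical helper: decide whether to compute a factor or ask the owner."""
    # Assumption: history runs from the earliest recorded sale to today.
    history_days = (today - first_sale).days
    return "compute" if history_days >= MIN_HISTORY_DAYS else "ask_owner"
```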

---

## With a year or more

Compare the upcoming planning window against the same calendar window last year, per item or per category.

```
seasonal_factor = units_sold(same window, last year) ÷ units_sold(trailing 28d, last year)
```

Apply the factor to the sizing velocity (the 28-day rate), and to the stockout velocity when projecting into the season. Bound it: show any factor above 3x or below 0.3x to the owner rather than applying it silently, because factors that extreme usually mean a promotion, a stockout, or a one-time event in last year's data rather than a real season.
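
A minimal sketch of the factor and its bounds. Both function names are hypothetical, and routing an empty baseline to the owner is an assumption.

```python
LOW, HIGH = 0.3, 3.0  # bounds from this section


def seasonal_factor(window_units, trailing_units):
    """Hypothetical helper: ratio of last year's units sold, or None."""
    if trailing_units == 0:
        return None  # assumption: no baseline sales means no usable factor
    return window_units / trailing_units


def apply_factor(velocity, factor):
    """Hypothetical helper: return (sizing_velocity, needs_owner_review)."""
    if factor is None or not LOW <= factor <= HIGH:
        return velocity, True  # leave the rate unadjusted and show the owner
    return velocity * factor, False
```

With illustrative figures of 120 units over last year's same window against 28 units over the trailing 28 days, the factor is about 4.3. That is above 3x, so it gets shown to the owner rather than applied.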

Prefer **category-level factors** for items with thin individual history. A single SKU's year-ago numbers are noisy; pooled across the category, they are much less so.
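
One way to sketch the fallback, with the caller saying whether the item's history is thin. The function name and the input shape are hypothetical.

```python
def choose_factor(sku, category_history, thin_history):
    """Hypothetical helper: return (factor, level) for one SKU.

    category_history maps SKU -> (window_units, trailing_units), last year.
    """
    window_units, trailing_units = category_history[sku]
    level = "item"
    if thin_history:
        # Pool units across the whole category, then take a single ratio.
        window_units = sum(w for w, _ in category_history.values())
        trailing_units = sum(t for _, t in category_history.values())
        level = "category"
    if trailing_units == 0:
        return None, level  # nothing to compare against
    factor = window_units / trailing_units
    return factor, level
```

Pooling units before dividing weights each SKU by its volume, whereas averaging per-SKU factors would let one slow seller swing the result.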

**Check for a stockout in last year's comparison window.** If the item was out of stock last June, last June's units understate demand, and the factor built from them will under-order this June. Say so instead of applying it.
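
A minimal sketch of the check, assuming daily on-hand counts exist for last year's window and that any day at zero disqualifies the factor. The function name and warning text are hypothetical.

```python
def usable_factor(factor, daily_on_hand):
    """Hypothetical helper: return (factor, None), or (None, warning)."""
    # A day with zero on-hand counts as out of stock.
    days_out = sum(1 for qty in daily_on_hand if qty == 0)
    if days_out:
        total = len(daily_on_hand)
        return None, f"Out of stock {days_out} of {total} days last year; factor not applied."
    return factor, None
```

As an illustration, an item selling 2/day that was out for 10 of 30 days records 40 units instead of 60, so its factor comes out a third too low.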

---

## Without a year

Say what you have and ask one question:

> I have 120 days of history, so I cannot see your season in the data. You are heading into summer — do filters and capacitors move differently for you then? Give me a rough multiple and I will size the order to it. Otherwise I will plan on the current rate and we adjust as it moves.

Then use whatever they say and **label the buy list with where the number came from**:

> Sized at 1.8x current velocity per your estimate, not from history.

That label is what lets the owner recalibrate next quarter. Six weeks later, an unlabeled estimate is indistinguishable from a computed factor.
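
One way to keep the label from getting lost is to store the source next to the factor. This is a sketch: the class, its fields, and the wording for history-based factors are hypothetical.

```python
from dataclasses import dataclass


@dataclass(frozen=True)
class SeasonalSizing:
    """Hypothetical record: a factor always travels with its source."""

    velocity: float  # current 28-day rate, units per day
    factor: float
    from_owner: bool

    @property
    def sizing_velocity(self) -> float:
        return self.velocity * self.factor

    @property
    def label(self) -> str:
        if self.from_owner:
            source = "per your estimate, not from history"
        else:
            source = "from last year's sales"  # assumed wording
        return f"Sized at {self.factor:.1f}x current velocity {source}."
```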

---

## When the owner names an end to the season

A season has two dates and the second one does the damage. Sizing 60 days of stock at the busy rate, six weeks before the busy period ends, buys a month of stock for a month that will not happen — and it stays on the shelf until next year at the old cost.

**When the owner names an end date, cap the order at the days left in the season.** Do not cap silently:

```
days_left       = season_end_date − expected_arrival_date
target_uncapped = (60 + lead_time_days) × sizing_velocity
target_capped   = days_left × sizing_velocity
order_qty       = min(target_uncapped, target_capped) − stock_on_hand − units_on_order
```

Show both numbers and say which one is being ordered:

> Ray says the AC season winds down at the end of August, 47 days after this
> order lands, not 60. At 7.0/day with 20 on hand, that's 329 − 20 = 309 units,
> so 8 cases: USD 1,184. The uncapped number would have been 11 cases at
> USD 1,628, and the extra three cases would sit until next May.
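
A minimal sketch that produces both numbers. The case size of 40, the 3-day lead time, nothing on order, and the calendar dates are assumptions chosen to be consistent with Ray's message; the function names are hypothetical. The case price of USD 148 follows from USD 1,184 for 8 cases.

```python
import math
from datetime import date


def cases_needed(target_units, on_hand, on_order, case_size):
    """Hypothetical helper: round the shortfall up to whole cases."""
    return math.ceil(max(0.0, target_units - on_hand - on_order) / case_size)


def size_order(season_end, arrival, lead_time_days, velocity, on_hand, on_order, case_size):
    """Hypothetical helper: return (capped_cases, uncapped_cases)."""
    days_left = max(0, (season_end - arrival).days)
    uncapped = (60 + lead_time_days) * velocity
    # The cap can only lower the target, never raise it.
    capped = min(uncapped, days_left * velocity)
    return (
        cases_needed(capped, on_hand, on_order, case_size),
        cases_needed(uncapped, on_hand, on_order, case_size),
    )


# Assumed: arrival July 15, 3-day lead time, nothing on order, 40 units per case.
capped, uncapped = size_order(date(2025, 8, 31), date(2025, 7, 15), 3, 7.0, 20, 0, 40)
print(capped, capped * 148, uncapped, uncapped * 148)  # 8 1184 11 1628
```

The sketch subtracts on-hand stock and units on order as given. It does not model units sold between ordering and arrival, which matters more as the lead time grows.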

The owner can override the cap whenever they want. Some items are worth carrying over: a filter keeps fine and the price only goes up. Others are not, and a slow tail into the off-season is exactly where the cash gets stuck. **Their call, made with both numbers in front of them.**

Carrying a few days of tail past the end date is fine when the owner asks for it. State it explicitly; do not add it silently.

If the season ends before the stock could even land, do not order at all. Say so plainly and put the item on the watch list for next season with the decide-by date already on it.
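
A sketch of that branch, where the decide-by date is next season's start minus the lead time. The function name and the return strings are hypothetical.

```python
from datetime import date, timedelta


def order_or_watch(order_date, lead_time_days, season_end, next_season_start):
    """Hypothetical helper: return ("order", None) or ("watch", decide_by)."""
    lead = timedelta(days=lead_time_days)
    if order_date + lead >= season_end:
        # No season days remain once the stock lands, so do not order.
        # Decide-by date: the season start minus the lead time.
        return "watch", next_season_start - lead
    return "order", None
```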

---

## Known-event adjustments

Seasonality is not only the calendar. Ask about, and record:

- A big job, contract, or event coming up that will draw down stock
- A planned promotion or sale
- An announced vendor price increase, which sometimes justifies buying early
- A vendor shutdown, since many suppliers close for a stretch and lead times double around it

These are one-time adjustments, applied to specific items, and always labeled as owner-supplied rather than computed.
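
A minimal sketch of applying such events to one item, assuming each event either adds units or stretches the lead time. The class, field names, and label format are hypothetical; the target uses the same `(60 + lead_time_days) × sizing_velocity` formula as the uncapped target.

```python
from dataclasses import dataclass


@dataclass(frozen=True)
class OwnerEvent:
    """Hypothetical record of a one-time, owner-supplied adjustment."""

    sku: str
    note: str
    extra_units: int = 0  # e.g. a big job or a promotion
    lead_time_multiplier: float = 1.0  # e.g. 2.0 around a vendor shutdown


def target_with_events(sku, velocity, lead_time_days, events):
    """Hypothetical helper: return (target_units, labels) for one SKU."""
    extra, labels = 0, []
    for event in events:
        if event.sku != sku:
            continue  # events apply to specific items only
        extra += event.extra_units
        lead_time_days *= event.lead_time_multiplier
        labels.append(f"{event.note} (owner-supplied)")
    return (60 + lead_time_days) * velocity + extra, labels
```

The velocity itself is left untouched, so the adjustment drops out of the next planning run once the event is removed.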

---

## Reporting the adjustment

Every seasonally adjusted line shows both numbers:

```
Compressor, 3-ton                SKU CMP-3T
  Current velocity   0.4/day (28d)
  Seasonal           1.9x — June ran 1.9x the spring rate last year
  Sizing at          0.76/day
  On hand            11 units, 14 days of cover at the seasonal rate
  Status             ORDER NOW
```

Showing the unadjusted rate next to the adjusted one is what makes the adjustment reviewable. An owner who thinks 1.9x is too hot can say so before the PO goes out.
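
A sketch of the arithmetic behind such a line, assuming a positive sizing rate and days of cover rounded down. The function name and exact layout are hypothetical, and the status is passed in rather than derived here.

```python
def report_line(name, sku, velocity, factor, basis, on_hand, status):
    """Hypothetical helper: show unadjusted and adjusted rates side by side."""
    sizing = velocity * factor  # assumed to be greater than zero
    cover_days = int(on_hand // sizing)  # assumption: round cover down
    return "\n".join([
        f"{name:<33}SKU {sku}",
        f"  Current velocity   {velocity:g}/day (28d)",
        f"  Seasonal           {factor:g}x ({basis})",
        f"  Sizing at          {sizing:.2f}/day",
        f"  On hand            {on_hand} units, {cover_days} days of cover at the seasonal rate",
        f"  Status             {status}",
    ])
```

For the compressor, 0.4 × 1.9 gives 0.76/day, and 11 ÷ 0.76 is about 14.5, reported as 14 days of cover.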

---

## Worked example

Ray's shop, planning into June.

- 120 days of history only. No computed factors.
- Asked Ray directly. His answer: "Filters and capacitors go crazy the first hot week. Compressors maybe double. Everything else is the same."
- Applied 2.0x to filters, capacitors, and compressors on Ray's estimate. Everything else planned at the current 28-day rate.
- Buy list labeled: three categories sized on Ray's seasonal estimate, the rest on trailing velocity.
- Noted for next year: with a full year of history by next spring, these factors can be computed and checked against what he guessed.
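
The steps above can be sketched as a lookup with a labeled default. The 2.0x factors and the two labels come from the example; the function name and category keys are hypothetical.

```python
# Categories sized at 2.0x in the example; the keys are hypothetical.
OWNER_FACTORS = {"filters": 2.0, "capacitors": 2.0, "compressors": 2.0}


def size_category(category, velocity_28d):
    """Hypothetical helper: return (sizing_velocity, label) for the buy list."""
    factor = OWNER_FACTORS.get(category)
    if factor is None:
        return velocity_28d, "trailing velocity"  # no seasonal adjustment
    return velocity_28d * factor, "Ray's seasonal estimate"
```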
