# Velocity and Reorder Sizing

The math, and the judgment around the math.

---

## The two windows

- **7-day velocity** = units sold in the last 7 days ÷ 7
- **28-day velocity** = units sold in the last 28 days ÷ 28

Both, always, for every item. The point is not to pick one. The gap between them is the signal.

| Pattern | Reading | Action |
|---|---|---|
| 7-day ≈ 28-day | Steady | Plan on the 28-day rate. Easy |
| 7-day much higher | Trending up, or one bulk order | Check the order detail before believing it |
| 7-day much lower | Cooling, or a stockout mid-week | Check whether stock was available all week |
| 7-day zero, 28-day positive | Stopped selling, or stocked out | Check stock history before calling it dead |

**When the two disagree by more than 50%, look at the underlying orders before recommending anything.** One wholesale order of 40 units makes a slow item look like a bestseller for exactly one week, and ordering into that spike is how a pallet gets bought.
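
A minimal sketch of the two windows and the 50% check, assuming one units-sold figure per day, oldest first. The function names and the sample history are hypothetical, and measuring the gap against the 28-day rate is an assumption.

```python
def window_velocity(daily_units: list[float], days: int) -> float:
    """Units sold in the last `days` days, divided by `days`."""
    return sum(daily_units[-days:]) / days


def needs_order_review(v7: float, v28: float, threshold: float = 0.5) -> bool:
    """True when the two windows disagree by more than the threshold."""
    if v28 == 0:
        return False  # the 7 days sit inside the 28, so both rates are zero
    # Assumption: the gap is measured relative to the 28-day rate.
    return abs(v7 - v28) / v28 > threshold


# Hypothetical slow item: 1 unit a day, plus a 40-unit wholesale order on the last day.
history = [1] * 27 + [41]
v7 = window_velocity(history, 7)
v28 = window_velocity(history, 28)
print(round(v7, 1), round(v28, 1), needs_order_review(v7, v28))  # 6.7 2.4 True
```

The flag only says "go look at the orders". It does not decide whether the spike is real.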

---

## Which velocity to plan on

Two different numbers, and they must not be mixed up:

- **`stockout_velocity`** = the **higher** of the 7-day and 28-day rates. Used for days of cover and the stockout date.
- **`sizing_velocity`** = the **28-day** rate. Used for the reorder quantity.

That asymmetry is deliberate:

- Stockout dates should be pessimistic. Being early adds a little carrying cost. Being late costs the sale and sometimes the customer.
- Reorder quantities should be sober. Sizing 60 days of stock off a one-week spike is how cash gets buried.

Say which rate went into each number. An owner who can see "running out on the 5.8 rate, ordered on the 4.1 rate" can override either one in seconds. Never use a single term such as "planning velocity" for both, because the two numbers differ on exactly the items that matter most.
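
One way to keep the two rates from being mixed up is to carry them as separately named fields. A small sketch; `Rates` and `split_rates` are hypothetical names.

```python
from dataclasses import dataclass


@dataclass(frozen=True)
class Rates:  # hypothetical container
    stockout_velocity: float  # feeds days of cover and the stockout date
    sizing_velocity: float    # feeds the reorder quantity


def split_rates(v7: float, v28: float) -> Rates:
    """Pessimistic rate for dates, 28-day rate for quantities."""
    return Rates(stockout_velocity=max(v7, v28), sizing_velocity=v28)


rates = split_rates(v7=5.8, v28=4.1)
print(f"running out on the {rates.stockout_velocity} rate, "
      f"ordered on the {rates.sizing_velocity} rate")
# running out on the 5.8 rate, ordered on the 4.1 rate
```

On a cooling item, where the 7-day rate is the lower one, both fields hold the 28-day rate.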

---

## Distortions to strip out

**Stockout periods.** Days with zero stock are not days of zero demand. Exclude them from the denominator: velocity is units sold ÷ days the item was actually available. Skip this and the items that keep running out are under-ordered on every cycle.
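
A minimal sketch of that adjustment, assuming an in-stock flag is available for each day. The function name and the sample week are hypothetical.

```python
from typing import Optional


def available_velocity(units_sold: list[int], in_stock: list[bool]) -> Optional[float]:
    """Units sold divided by the days the item could actually be bought."""
    days_available = sum(in_stock)  # True counts as 1
    if days_available == 0:
        return None  # never in stock, so the window says nothing about demand
    return sum(units_sold) / days_available


# Hypothetical week: 6 a day for four days, then three days with an empty shelf.
sold = [6, 6, 6, 6, 0, 0, 0]
stocked = [True, True, True, True, False, False, False]
print(round(sum(sold) / 7, 1))            # 3.4, the naive rate
print(available_velocity(sold, stocked))  # 6.0, the rate while stocked
```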

**Bulk or wholesale orders.** A single order well outside the normal order size distorts the window it lands in. Identify it, report it, and offer both velocities: with the order and without it.
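
A sketch of one way to produce both numbers. Treating "well outside the normal order size" as more than 5× the median order is an assumption for illustration, not a fixed rule, and the function name and orders are hypothetical.

```python
from statistics import median


def velocity_with_and_without_bulk(
    order_sizes: list[int], days: int, multiple: float = 5.0
) -> tuple[float, float, list[int]]:
    """Return (rate with bulk orders, rate without them, the bulk orders found)."""
    if not order_sizes:
        return 0.0, 0.0, []
    # Assumption: "bulk" means more than `multiple` times the median order size.
    cutoff = multiple * median(order_sizes)
    bulk = [size for size in order_sizes if size > cutoff]
    total = sum(order_sizes)
    return total / days, (total - sum(bulk)) / days, bulk


# Hypothetical week of orders containing one 40-unit wholesale order.
with_bulk, without_bulk, bulk = velocity_with_and_without_bulk(
    [2, 1, 3, 2, 40, 1, 3, 2], days=7
)
print(round(with_bulk, 1), without_bulk, bulk)  # 7.7 2.0 [40]
```

The median is used here because one large order drags a mean upward and can hide itself.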

**Returns.** Net them out of the period of the original sale, not the period the goods came back in.
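
A minimal sketch, assuming each return record can be matched to its original sale date. The record shapes, function name, and dates are hypothetical.

```python
from collections import defaultdict
from datetime import date


def net_units_by_day(
    sales: list[tuple[date, int]], returns: list[tuple[date, date, int]]
) -> dict[date, int]:
    """Units per sale date, with each return charged to the day it was sold."""
    net: defaultdict[date, int] = defaultdict(int)
    for sold_on, units in sales:
        net[sold_on] += units
    # Assumption: each return is (original sale date, return date, units).
    for sold_on, _returned_on, units in returns:
        net[sold_on] -= units
    return dict(net)


# Hypothetical: 3 of the 10 units sold on March 3 come back on March 20.
net = net_units_by_day(
    sales=[(date(2025, 3, 3), 10), (date(2025, 3, 20), 4)],
    returns=[(date(2025, 3, 3), date(2025, 3, 20), 3)],
)
print(net[date(2025, 3, 3)], net[date(2025, 3, 20)])  # 7 4
```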

**Promotions.** A period with a discount running is not a baseline. If promotion data is available, mark those periods. If it is not, and the owner mentions a sale, ask.

**New items.** An item with under 28 days of history has no reliable 28-day velocity. Say "not enough history" by SKU rather than extrapolating from a week.
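
A sketch of that guard, assuming one units-sold entry per day since the item was first stocked. The function name and both SKUs are hypothetical.

```python
def describe_28d_velocity(sku: str, daily_units: list[int]) -> str:
    """Report the 28-day rate, or say plainly that it cannot be computed yet."""
    # Assumption: len(daily_units) is the number of days the item has been listed.
    if len(daily_units) < 28:
        return f"{sku}: not enough history ({len(daily_units)} days)"
    return f"{sku}: {sum(daily_units[-28:]) / 28:.1f}/day (28d)"


# Hypothetical SKUs.
print(describe_28d_velocity("NEW-001", [5] * 7))   # NEW-001: not enough history (7 days)
print(describe_28d_velocity("OLD-001", [2] * 40))  # OLD-001: 2.0/day (28d)
```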

---

## Days of cover and the order decision

```
days_of_cover = (stock_on_hand + units_on_order) ÷ stockout_velocity
```

Inbound stock counts. An item with 4 days of stock on the shelf and a pallet landing Thursday is not about to stock out, and flagging it as urgent teaches the owner to ignore the urgent list.

**Zero velocity has no days of cover.** Dividing by zero produces either an error or an absurd number, and either way the item does not belong in the status table below: nothing is selling, so nothing is running out. Skip the cover calculation entirely and send the item straight to the slow-mover list with the cash tied up in it. The one exception is a season the owner has named; see below.
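
A minimal sketch of the cover formula with the zero-velocity guard. Returning `None` to mean "no days of cover" is an assumption made for this example.

```python
from typing import Optional


def days_of_cover(
    stock_on_hand: float, units_on_order: float, stockout_velocity: float
) -> Optional[float]:
    """Days until stock runs out, counting inbound units."""
    if stockout_velocity <= 0:
        return None  # assumption: None routes the item away from the status table
    return (stock_on_hand + units_on_order) / stockout_velocity


print(round(days_of_cover(38, 0, 5.8), 1))  # 6.6
print(days_of_cover(4, 0, 0))               # None
```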

Compare days of cover against lead time plus a safety buffer. The default buffer is 7 days or half the lead time, whichever is larger, because long lead times need proportionally more room. **Cap the buffer at 30 days.**

```
buffer = min(30, max(7, lead_time_days ÷ 2))
```

The cap matters on slow imports. A 120-day lead time would otherwise produce a 60-day buffer, which quietly turns a 60-day order into a 150-day one and buries a quarter of the year's cash in a container. Past 30 days the right answer is ordering more often, not ordering more.
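
A sketch of the buffer rule across its three ranges: the 7-day floor, half the lead time, and the 30-day cap. The function name is hypothetical, and leaving half-days unrounded is an assumption.

```python
def safety_buffer(lead_time_days: float) -> float:
    """Half the lead time, never under 7 days and never over 30."""
    # Assumption: fractional days are kept rather than rounded.
    return min(30, max(7, lead_time_days / 2))


# Columns: lead time, buffer, lead time + buffer.
for lead in (3, 35, 120):
    print(lead, safety_buffer(lead), lead + safety_buffer(lead))
# 3 7 10
# 35 17.5 52.5
# 120 30 150
```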

| Condition | Status | Wording |
|---|---|---|
| cover < lead time | Too late | "Will stock out before an order can land. Ordering now shortens the gap, it does not close it" |
| cover < lead time + buffer | Order now | "X days of cover, Y-day lead time. This is the week" |
| cover < 45 days | Order soon | "Fine for now, put it on the next cycle" |
| cover 45–120 days | Fine | No action |
| cover > 120 days | Overstock | Not a reorder. See the slow-mover list |
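
The table can be sketched as a chain of checks. The function name is hypothetical.

```python
def cover_status(cover: float, lead_time_days: float) -> str:
    """Map days of cover to a status label."""
    buffer = min(30, max(7, lead_time_days / 2))
    if cover < lead_time_days:
        return "Too late"
    if cover < lead_time_days + buffer:
        return "Order now"
    if cover < 45:
        return "Order soon"
    if cover <= 120:
        return "Fine"
    return "Overstock"


print(cover_status(6.6, 3))    # Order now
print(cover_status(130, 3))    # Overstock
```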

### The one carve-out for zero velocity

A pool heater sells nothing in February and that is not dead stock — it is February. When the owner has named a season for an item or a category, a zero-velocity item inside that season does not go on the slow-mover list as something to clear.

It goes on a **dated watch list** instead: the item, the date the owner says its season starts, and the date the decision has to be made, which is the season start minus the lead time.

```
Pool heater, 400k BTU        SKU PHT-400
  Velocity      0/day (28d) — Ray says the season starts around May 15
  On hand       4 units
  Decide by     April 10 (season start minus the 35-day lead time)
  Status        WATCH, not a slow mover
```

Two rules keep this honest. **The owner names the season; it is never inferred** from a quiet month or from what the item sounds like. And **the watch entry carries a date**, because an undated "seasonal, check later" is how a business misses the first hot week entirely. When the decide-by date arrives and there is still no sales history, ask. Do not size an order from a season that has not started.
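
A minimal sketch of that routing for an item already known to have zero velocity. The function name, the status strings, and the year 2025 are assumptions for illustration.

```python
from datetime import date, timedelta
from typing import Optional


def route_zero_velocity(
    season_start: Optional[date], lead_time_days: int, today: date
) -> str:
    """Decide where a zero-velocity item goes. `season_start` comes from the owner."""
    if season_start is None:
        return "SLOW MOVER"  # no season named, and none is inferred
    decide_by = season_start - timedelta(days=lead_time_days)
    if today >= decide_by:
        return "ASK OWNER"  # no order is sized from a season with no sales yet
    return f"WATCH, decide by {decide_by.isoformat()}"


# Assumption: the year is a placeholder; the May 15 start and 35-day lead are the heater's.
print(route_zero_velocity(date(2025, 5, 15), 35, today=date(2025, 2, 12)))
# WATCH, decide by 2025-04-10
```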

---

## Reorder quantity

Sized on the 28-day rate, never on the hot one.

```
target    = (60 + lead_time_days) × sizing_velocity
order_qty = target − stock_on_hand − units_on_order
```

The target covers 60 days of selling **plus** the lead time, because the stock has to last from the day it lands until the next order lands. Sizing 60 days flat means running short by the length of the lead time on every single cycle.

Then adjust:

- Round **up** to pack size, unless that overshoots 90 days of cover at the sizing velocity, in which case round down and say so
- Respect minimum order quantity (see below)
- Never return a negative quantity. Below zero means there is already enough; that item goes on the no-action list
- **Always subtract units on order.** When inbound quantity is unknown, say the number assumes nothing is inbound
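
The formula and the pack-size adjustments can be sketched as follows, leaving out the vendor minimum. The function name and note strings are hypothetical; rounding the target to a whole unit and counting inbound units in the 90-day check are assumptions.

```python
import math


def order_quantity(
    lead_time_days: int,
    sizing_velocity: float,
    stock_on_hand: int,
    units_on_order: int,
    pack_size: int,
) -> tuple[int, str]:
    """Return (units to order, a note explaining the rounding)."""
    # Assumption: the target is rounded to a whole unit before subtracting stock.
    target = round((60 + lead_time_days) * sizing_velocity)
    position = stock_on_hand + units_on_order
    needed = target - position
    if needed <= 0:
        return 0, "no action"  # never a negative quantity
    rounded_up = math.ceil(needed / pack_size) * pack_size
    # Assumption: the 90-day ceiling counts units already on order.
    if (position + rounded_up) / sizing_velocity <= 90:
        return rounded_up, "rounded up to pack size"
    return needed // pack_size * pack_size, "rounded down: over 90 days of cover"


print(order_quantity(3, 4.1, 38, 0, 40))  # (240, 'rounded up to pack size')
```

Rounding down can reach zero when the need is smaller than one pack, so the note has to travel with the number.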

### Minimum order quantity

**An MOQ is almost always a floor on the whole vendor order, not on each line.** Vendors set a minimum dollar or unit amount per shipment. Check the total against it first — three items that each fall short may clear it together, and splitting one line to hit a shipment minimum orders stock nobody needs.

When the order still falls short and the vendor will not ship, the owner has a real decision, so give them the real numbers rather than quietly padding the order:

```
Ferguson's minimum is USD 1,000. The order as sized comes to USD 888.
Clearing the minimum means one more case — 40 filters, USD 148, about 10 extra
days of stock at the 4.1/day rate.
Order the extra case, hold the order until the next item comes due, or
split it across two vendors?
```

Excess units, excess dollars, and excess days — all three, every time. Then the owner decides. **Never silently round an order up to a vendor minimum.**
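
A sketch of how those three numbers could be computed, assuming a dollar minimum and that the gap is closed with whole cases of a single item. The function and key names are hypothetical.

```python
import math
from typing import Optional


def moq_gap(
    line_totals: list[float],
    vendor_minimum: float,
    case_units: int,
    unit_cost: float,
    sizing_velocity: float,
) -> Optional[dict[str, float]]:
    """Describe the cost of clearing the minimum. Reports only; never changes the order."""
    shortfall = vendor_minimum - sum(line_totals)  # whole order, not one line
    if shortfall <= 0:
        return None  # the lines clear the minimum together
    # Assumption: the gap is closed with whole cases of one item.
    case_cost = case_units * unit_cost
    cases = math.ceil(shortfall / case_cost)
    return {
        "excess_units": cases * case_units,
        "excess_usd": round(cases * case_cost, 2),
        "excess_days": round(cases * case_units / sizing_velocity),
    }


print(moq_gap([888], 1000, 40, 3.70, 4.1))
# {'excess_units': 40, 'excess_usd': 148.0, 'excess_days': 10}
```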

---

## Every line shows its work

```
Merv 11 filter, 20x25x1        SKU FLT-2025
  Velocity      4.1/day (28d), 5.8/day (7d) — running hot
  On hand       38 units, none inbound
  Runs out      6.6 days of cover on the 5.8 rate (38 ÷ 5.8)
  Lead time     3 days (Ferguson) + 7-day buffer
  Status        ORDER NOW
  Sized on      4.1/day, the 28-day rate — the 7-day spike is one week old
  Target        258 units — 63 days (60 + 3 lead) × 4.1
  Order         240 units (258 − 38 on hand = 220, rounded up to 6 cases of 40)
  Cost          USD 888 at USD 3.70/unit
```

Two different rates in one block, each labeled. The item runs out on the fast rate because being late loses the sale; it is ordered on the slow rate because a one-week spike is not a reason to buy a pallet. An owner who thinks the spike is real says so and the order gets resized in one step.

The rounding check: 38 on hand plus 240 ordered is 278 units, about 68 days at 4.1/day. That is under the 90-day ceiling, so rounding up to a full case is fine. Had it landed over 90 days, the order would drop to 5 cases and the line would say why.

The owner approves this in ten seconds because the reasoning is visible. A bare "order 240" gets rebuilt by hand every time.
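
The arithmetic behind the filter line can be checked end to end with a short sketch. The inputs are the FLT-2025 figures; the variable names are hypothetical, and rounding the target to a whole unit is an assumption.

```python
import math

# Inputs from the FLT-2025 line; variable names are hypothetical.
v7, v28 = 5.8, 4.1
on_hand, on_order = 38, 0
lead, case_size, unit_cost = 3, 40, 3.70

cover = (on_hand + on_order) / max(v7, v28)  # runs out on the higher rate
buffer = min(30, max(7, lead / 2))
order_now = lead <= cover < lead + buffer

target = round((60 + lead) * v28)  # sized on the 28-day rate; rounding is an assumption
needed = target - on_hand - on_order
cases = math.ceil(needed / case_size)
cover_if_rounded_up = (on_hand + on_order + cases * case_size) / v28
if cover_if_rounded_up > 90:
    cases = needed // case_size  # over the ceiling, so round down instead
order = cases * case_size

print(f"{cover:.1f} days, order now: {order_now}")    # 6.6 days, order now: True
print(target, needed, cases, order)                   # 258 220 6 240
print(f"USD {order * unit_cost:.0f}")                 # USD 888
print(f"{cover_if_rounded_up:.0f} days after order")  # 68 days after order
```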
