# Firm Reminder — Repeat Late Payer Example

**Scenario:** Smith LLC, USD 450 invoice, 47 days past due. Paid late on 3 of the last 4 invoices.

**Score:** `repeat-late` · **Tone:** Firm

---

**Subject:** Past due notice: Invoice #1038 — USD 450 (47 days overdue)

Hi Tom,

Invoice #1038 for USD 450 is now 47 days past due. The original due date was March 11.

Please remit payment by May 2. You can pay online here: [Pay Invoice #1038 — USD 450]

If there's a question about this invoice, reply to this email and I'll sort it out quickly.

[Owner name]

---

**Why this works:**
- States the facts directly: amount, invoice number, days overdue, original due date
- Sets one clear deadline (May 2) in the body
- Leaves a professional out ("if there's a question") without being apologetic
- Makes a single call to action: one payment link
- Stays firm but professional: no threats, no all-caps text
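
**Checking the dates:** A firm reminder depends on its numbers agreeing with each other. The minimal sketch below shows one way to derive the days-overdue count and the deadline instead of typing them by hand. A March 11 due date plus 47 days implies an April 27 send date, and May 2 falls 5 days after that. The function name `reminder_dates`, the `grace_days` parameter, its 5-day default, and the year are assumptions for illustration only.

```python
from datetime import date, timedelta


# Hypothetical helper; the 5-day default is inferred from this one example.
def reminder_dates(due: date, sent: date, grace_days: int = 5) -> tuple[int, date]:
    """Return (days overdue, payment deadline) for a reminder sent on `sent`."""
    days_overdue = (sent - due).days              # calendar days since the due date
    deadline = sent + timedelta(days=grace_days)  # date to quote in the email body
    return days_overdue, deadline


# The year is assumed; the April 27 send date is March 11 plus 47 days.
overdue, deadline = reminder_dates(date(2025, 3, 11), date(2025, 4, 27))
print(overdue)               # 47
print(deadline.isoformat())  # 2025-05-02
```

Computing the overdue count once and reusing it keeps the subject line and the body from quoting different numbers.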
