# Gentle Reminder — Good Customer Example

**Scenario:** Acme Corp, USD 1,200 invoice, 18 days past due. Paid 5 of 5 prior invoices on time.

**Score:** `good-payer` · **Tone:** Gentle

---

**Subject:** Quick reminder: Invoice #1042 for USD 1,200

Hi Sarah,

Just a quick note: Invoice #1042 for USD 1,200 was due on April 9, and I haven't seen payment come through yet.

I know things get busy — if it's already on its way, please disregard! If not, here's the link to pay online: [Pay Invoice #1042 — USD 1,200]

Thanks so much, and let me know if anything looks off on the invoice.

[Owner name]

---

**Why this works:**
- Assumes an oversight ("I know things get busy") rather than making an accusation
- Gives an easy out ("if it's already on its way")
- Makes a single call to action: one payment link
- Stays short, with no lecture and no policy statement
