# Gotchas

Known failure modes for invoice-chase.

---

**Customer paid via check or bank transfer — not visible in PayPal.**

The PayPal cross-reference only catches PayPal payments. A customer who paid by check or ACH may still appear as overdue in AR. Note this in the summary: "PayPal history only — check/ACH payments not verified." Let the owner confirm before sending.
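
A minimal sketch of a cross-reference that always carries the caveat with its result. The function name and the `customer` key are placeholders for illustration.

```python
# Caveat wording is taken from this gotcha (the escape is its dash character).
PAYPAL_ONLY_CAVEAT = "PayPal history only \u2014 check/ACH payments not verified."


def cross_reference(overdue, paypal_paid_customers):
    """Hypothetical helper: flag AR rows whose customer has a settled PayPal payment, keep the rest."""
    paid = set(paypal_paid_customers)
    # Placeholder shape: rows are dicts with a "customer" key.
    possibly_paid = [row for row in overdue if row["customer"] in paid]
    remaining = [row for row in overdue if row["customer"] not in paid]
    # A remaining row may still have been paid by check or ACH, so the caveat
    # is returned on every call for the summary to display.
    return remaining, possibly_paid, PAYPAL_ONLY_CAVEAT
```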

---

**QuickBooks AR includes internal or test accounts.**

Some setups include internal billing accounts or test records in AR. Before drafting, filter out customers whose email domain matches the owner's domain, and flag any customer name containing "Test," "Internal," or "Demo."
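
One way to apply both rules, as a sketch. The helper names, the `name` and `email` fields, case-insensitive matching, and holding flagged customers apart for review are assumptions.

```python
FLAG_WORDS = ("test", "internal", "demo")


def email_domain(address):
    """Return the lowercased text after the last '@'."""
    return address.rsplit("@", 1)[-1].strip().lower()


def screen_customers(customers, owner_email):
    """Hypothetical helper: split customers into (keep, flagged, excluded)."""
    owner_domain = email_domain(owner_email)
    keep, flagged, excluded = [], [], []
    for customer in customers:  # assumption: dicts with "name" and "email"
        if email_domain(customer["email"]) == owner_domain:
            excluded.append(customer)  # same domain as the owner: filter out
        elif any(word in customer["name"].lower() for word in FLAG_WORDS):
            flagged.append(customer)  # substring match: needs the owner's review
        else:
            keep.append(customer)
    return keep, flagged, excluded
```

Returning `excluded` keeps the filter visible: if the owner's address is on a shared mail provider, the domain rule also catches real customers on that provider.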

---

**Multiple overdue invoices from the same customer — send one email only.**

Never draft two separate reminders to the same customer in one batch. Consolidate all of the customer's overdue invoices into one email with a total amount and a list of invoice numbers. Sending two emails to the same person in one batch looks disorganized and may trigger a spam filter.
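
A minimal sketch of the consolidation step, assuming customers are identified by email address and all amounts share one currency. The function and field names are hypothetical.

```python
from decimal import Decimal


def consolidate(invoices):
    """Hypothetical helper: build one reminder entry per customer email."""
    reminders = {}
    for inv in invoices:  # assumption: keys "customer_email", "number", "amount"
        # Normalize case and whitespace so one person maps to one key.
        key = inv["customer_email"].strip().lower()
        entry = reminders.setdefault(key, {"numbers": [], "total": Decimal("0")})
        entry["numbers"].append(inv["number"])
        # Decimal avoids float rounding; assumes a single currency.
        entry["total"] += Decimal(str(inv["amount"]))
    return reminders
```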

---

**PayPal reminder send fails for customers without a PayPal account.**

PayPal reminders only work if the customer has an active PayPal account. If PayPal returns a send error, fall back to queuing a mail draft and report the fallback: "PayPal send failed for [customer] — queued as [mail app] draft instead." Do not silently drop the reminder.
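
A sketch of the fallback path. `PayPalSendError`, `send_paypal`, `queue_draft`, and the success message are hypothetical stand-ins for the connectors' real errors, tools, and wording.

```python
class PayPalSendError(Exception):
    """Hypothetical stand-in for a PayPal send error."""


def send_reminder(customer, send_paypal, queue_draft, mail_app):
    """Try PayPal first; on a send error, queue a mail draft and say so."""
    try:
        send_paypal(customer)  # hypothetical callable wrapping the PayPal tool
    except PayPalSendError:
        # If queuing also fails, its exception propagates, so the reminder
        # is never dropped silently.
        queue_draft(customer)  # hypothetical callable wrapping the mail tool
        return f"PayPal send failed for {customer} \u2014 queued as {mail_app} draft instead."
    return f"PayPal reminder sent to {customer}."  # assumed wording
```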

---

**Stripe and QuickBooks may both carry the same invoice.**

If Stripe is enabled and a customer appears in both QuickBooks AR and Stripe's overdue list, the two entries may be the same invoice. Match on invoice number first; if no number matches, match on amount + due date. When uncertain, flag the pair to the owner and send only one reminder.
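
The matching order can be sketched as follows, assuming both systems' rows were already normalized to the same hypothetical fields and limited to one customer. Treating "more than one candidate" as the uncertain case is also an assumption.

```python
def match_stripe_invoice(stripe_inv, qb_invoices):
    """Hypothetical helper: return (verdict, candidate QuickBooks rows)."""
    # Assumption: rows have "number", "amount", and "due_date" in shared formats.
    number = stripe_inv.get("number")
    # Skip the number pass when Stripe has none, so None never matches None.
    candidates = [q for q in qb_invoices if number and q["number"] == number]
    if not candidates:
        key = (stripe_inv["amount"], stripe_inv["due_date"])
        candidates = [q for q in qb_invoices if (q["amount"], q["due_date"]) == key]
    if len(candidates) == 1:
        return "duplicate", candidates  # count the invoice once
    if candidates:
        return "uncertain", candidates  # flag to the owner, one reminder only
    return "distinct", []
```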

---

**PayPal API returns 429 rate limit errors.**

PayPal's MCP connector rate-limits aggressively when the requested date window is wide. The most common trigger for a 429 is querying 14–30 days of transactions in a single call.

*Fix:* Always query with `transaction_status: S` (settled only) and a **7-day window** ending today. This is the default in the workflow.

*Retry pattern:* If a 7-day query returns 429, retry immediately with a **3-day window**. A narrower window reduces the response payload and usually succeeds.

*Fallback:* If the 3-day retry also returns 429, skip the PayPal cross-reference for this run entirely. Flag every customer in the batch as "PayPal unavailable — verify manually" in the summary table. Proceed with QuickBooks-only scoring. Do not silently drop the caveat — the owner needs to know the cross-reference was skipped before approving any sends.
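
The fix, retry, and fallback can be sketched as one ladder. `RateLimited`, the `query` callable, its `start`/`end` arguments, and counting today as part of the window are assumptions; only `transaction_status: S`, the window sizes, and the flag text come from this gotcha.

```python
from datetime import timedelta

UNAVAILABLE_FLAG = "PayPal unavailable \u2014 verify manually"


class RateLimited(Exception):
    """Hypothetical stand-in for a 429 from the PayPal connector."""


def fetch_settled(query, today):
    """Return settled transactions, or None if both windows hit a 429."""
    for days in (7, 3):
        # Assumption: the window includes today, so it starts days - 1 back.
        start = today - timedelta(days=days - 1)
        try:
            return query(start=start, end=today, transaction_status="S")
        except RateLimited:
            continue  # retry immediately with the narrower window
    return None


def paypal_flags(customers, transactions):
    """Flag every customer when the cross-reference was skipped."""
    if transactions is None:
        return {customer: UNAVAILABLE_FLAG for customer in customers}
    return {}
```

`None` and an empty list are kept distinct on purpose: an empty list means PayPal answered with no settled payments, while `None` means it never answered.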

---

**Airwallex invoice numbers match nothing in the ledger.**

Airwallex assigns its own invoice numbers (`INV-XXXX-0002` style), and these do not match any ledger invoice; the ledger invoice number stored in an invoice's `metadata` does. Match on `metadata` first. When an invoice has no `metadata` (subscription-generated invoices often have none), resolve `billing_customer_id` with `retrieve_billing_customer` and match on customer plus amount plus due date. Never put Airwallex's own number in a reminder as the invoice number; the customer's copy carries the ledger number.
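
A minimal sketch of resolving the ledger number. The ledger row fields are this example's own; `retrieve_customer` stands in for a call to `retrieve_billing_customer`, and the caller passes in the invoice's amount and due date.

```python
def ledger_number(invoice, amount, due_date, ledger, retrieve_customer):
    """Return the ledger invoice number, or None if there is no unique match."""
    metadata = invoice.get("metadata") or {}
    if metadata:
        matches = [row for row in ledger if row["number"] in metadata.values()]
    else:
        # Stand-in for retrieve_billing_customer.
        customer = retrieve_customer(invoice["billing_customer_id"])
        key = (customer, amount, due_date)
        matches = [
            row for row in ledger
            if (row["customer"], row["amount"], row["due_date"]) == key
        ]
    # The result always comes from the ledger, never from Airwallex's numbering.
    return matches[0]["number"] if len(matches) == 1 else None
```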

---

**Airwallex voided invoices still report `payment_status: UNPAID`.**

A voided invoice keeps `payment_status: UNPAID`, so a list filtered on payment status alone includes invoices nobody owes. Always pass `status: FINALIZED` too (or drop any row whose `status` is `VOIDED`).
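
A small sketch of the client-side variant, assuming each listed invoice is a dict exposing `status` and `payment_status`; the function name is hypothetical.

```python
def collectible(invoices):
    """Hypothetical helper: keep unpaid invoices that were not voided."""
    return [
        inv for inv in invoices
        # payment_status alone is not enough: voided rows also say UNPAID.
        if inv["payment_status"] == "UNPAID" and inv["status"] != "VOIDED"
    ]
```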

---

**Airwallex account name may not match the business name.**

`get_account_details` can return a legal name that does not match the owner's business even when the account nickname does. Check the nickname or account identifiers before treating it as the wrong account; do not stop the run on a legal-name mismatch alone.

---

**Airwallex cannot send a reminder.**

There is no send-reminder or notify tool on an invoice; Airwallex's own billing skill says the same ("no API to email invoices directly"). Every Airwallex-sourced reminder either goes out through the owner's mail connector or is returned to the owner as copy to send, with the invoice's `hosted_url` as the pay link.

`hosted_url` exists only when `collection_method` is `CHARGE_ON_CHECKOUT`. An `OUT_OF_BAND` invoice may have only `pdf_url`; link that instead and tell the owner the customer will pay by bank transfer.

`create_payment_link` does take a `shopper_email` that emails the link from Airwallex. Do not use it here: the reminder is the owner's message, in the owner's voice, from the owner's mailbox.
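
A minimal sketch of choosing the link for a reminder, assuming the invoice is a dict with the fields named in this gotcha. The function name, the note wording, and the no-link branch are assumptions.

```python
def pay_link(invoice):
    """Hypothetical helper: return (url for the reminder, note for the owner)."""
    # hosted_url is present only for CHARGE_ON_CHECKOUT invoices.
    if invoice.get("hosted_url"):
        return invoice["hosted_url"], None
    if invoice.get("collection_method") == "OUT_OF_BAND" and invoice.get("pdf_url"):
        return invoice["pdf_url"], "Customer will pay by bank transfer."
    # Assumption: with no usable link, tell the owner instead of creating one.
    return None, "No pay link found; review before sending."
```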

---

**Two Airwallex connectors exist; the owner wants the production one.**

The connectors are **airwallex** (production account, `mcp.airwallex.com/mcp`) and **airwallex-developer** (sandbox plus docs). The plugin declares the production one. Airwallex's own guidance is to take tool names from the connected server's tool list rather than assume them. On first use, confirm that `list_billing_invoices`, `retrieve_billing_customer`, and `create_payment_link` exist by name, and adapt if the production server names them differently. If the owner connected the developer connector by mistake, every figure is sandbox data: say so and stop.
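
A sketch of that first-use check, assuming the connector name and its tool list have already been read from the connected server. `preflight` and `SandboxConnector` are hypothetical names.

```python
EXPECTED_TOOLS = (
    "list_billing_invoices",
    "retrieve_billing_customer",
    "create_payment_link",
)


class SandboxConnector(Exception):
    """Hypothetical error: the developer (sandbox) connector is attached."""


def preflight(connector_name, tool_names):
    """Stop on the sandbox connector; otherwise return missing tool names."""
    if connector_name == "airwallex-developer":
        raise SandboxConnector("Connected to sandbox data; stopping the run.")
    available = set(tool_names)
    # A non-empty result means: look for renamed equivalents in tool_names.
    return [name for name in EXPECTED_TOOLS if name not in available]
```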
