# Tone Matching

Scoring logic and email tone guidelines for invoice-chase.

## Scoring

Score each customer using their QuickBooks payment history for the last 12 months. Scoring requires at least 3 invoices; a customer with fewer than 3 defaults to `occasionally-late`.

| Score | Criteria |
|---|---|
| `good-payer` | Paid on time or early in ≥ 75% of invoices |
| `occasionally-late` | Paid late in 25–50% of invoices, or fewer than 3 invoices on record |
| `repeat-late` | Paid late in > 50% of invoices |
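
A minimal sketch of these thresholds, assuming the invoices are already limited to the last 12 months. The `Invoice` record and `score_customer` are hypothetical, not QuickBooks API objects. A customer at exactly 75% on time scores `good-payer`, following the ≥ 75% threshold in the first row.

```python
from datetime import date
from typing import NamedTuple


class Invoice(NamedTuple):
    """Hypothetical record, not a QuickBooks API object."""
    due_date: date
    paid_date: date


def score_customer(invoices: list[Invoice]) -> str:
    """Score a customer; assumes `invoices` already covers the last 12 months."""
    total = len(invoices)
    if total < 3:
        return "occasionally-late"

    late = sum(1 for i in invoices if i.paid_date > i.due_date)

    # Integer comparisons keep the 75% and 50% boundaries exact.
    if 4 * (total - late) >= 3 * total:  # on time in >= 75% of invoices
        return "good-payer"
    if 2 * late > total:  # late in > 50% of invoices
        return "repeat-late"
    return "occasionally-late"


# Illustrative data: 3 of 4 invoices paid on or before the due date.
history = [
    Invoice(date(2024, 1, 15), date(2024, 1, 15)),
    Invoice(date(2024, 2, 15), date(2024, 2, 10)),
    Invoice(date(2024, 3, 15), date(2024, 3, 22)),
    Invoice(date(2024, 4, 15), date(2024, 4, 14)),
]
print(score_customer(history))  # good-payer
```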

"On time" means payment received on or before the invoice due date.

## Tone by score

| Score | Tone | Character |
|---|---|---|
| `good-payer` | Gentle | Friendly, assumes oversight. Opens with grace. |
| `occasionally-late` | Neutral | Professional, no judgment. Factual follow-up. |
| `repeat-late` | Firm | Direct, states a deadline. No warmth, no accusation. |

## Subject lines

- Gentle: `Quick reminder: Invoice #[N] for $[amount]`
- Neutral: `Following up: Invoice #[N] — $[amount] past due`
- Firm: `Past due notice: Invoice #[N] — $[amount] ([X] days overdue)`
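
One way to go from score to subject line, combining the tone table with these templates. The names `TONE_BY_SCORE`, `SUBJECTS`, and `subject_line` are hypothetical, and formatting amounts with two decimals and a thousands separator is an assumption.

```python
from decimal import Decimal

# Hypothetical lookup mirroring the "Tone by score" table.
TONE_BY_SCORE = {
    "good-payer": "gentle",
    "occasionally-late": "neutral",
    "repeat-late": "firm",
}

# Hypothetical templates; \u2014 is the dash in the neutral and firm subjects.
# Assumption: amounts use two decimals and a thousands separator.
SUBJECTS = {
    "gentle": "Quick reminder: Invoice #{number} for ${amount:,.2f}",
    "neutral": "Following up: Invoice #{number} \u2014 ${amount:,.2f} past due",
    "firm": "Past due notice: Invoice #{number} \u2014 ${amount:,.2f} ({days} days overdue)",
}


def subject_line(score: str, number: str, amount: Decimal, days_overdue: int) -> str:
    """Return the subject for a score; only the firm template uses `days_overdue`."""
    template = SUBJECTS[TONE_BY_SCORE[score]]
    return template.format(number=number, amount=amount, days=days_overdue)


# Illustrative values.
print(subject_line("good-payer", "1042", Decimal("1250"), 5))
# Quick reminder: Invoice #1042 for $1,250.00
```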

## Body structure (all tones)

Every reminder includes the invoice number(s), total amount due, original due date, days overdue, and a payment link or payment instructions.

Tone-specific additions:
- **Gentle**: one acknowledgment sentence ("I know things get busy")
- **Neutral**: no addition; state the facts only
- **Firm**: one deadline sentence ("Please remit by [date]")

One call to action per email. Never two.
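
A sketch of how these rules might assemble a single-invoice body. `build_body`, its parameters, the ISO date format, the example URL, and all wording other than the two quoted sentences above are assumptions for illustration.

```python
from datetime import date
from decimal import Decimal
from typing import Optional


def build_body(
    tone: str,
    number: str,
    amount: Decimal,
    due_date: date,
    today: date,
    payment_link: str,
    deadline: Optional[date] = None,
) -> str:
    """Hypothetical helper: required facts, tone addition, one call to action."""
    days_overdue = (today - due_date).days
    # Assumed wording; ISO dates are an illustrative choice.
    facts = (
        f"Invoice #{number} for ${amount:,.2f} was due on "
        f"{due_date.isoformat()} and is {days_overdue} days overdue."
    )

    if tone == "gentle":
        parts = ["I know things get busy.", facts, f"You can pay here: {payment_link}"]
    elif tone == "neutral":
        parts = [facts, f"You can pay here: {payment_link}"]
    elif tone == "firm":
        if deadline is None:
            raise ValueError("a firm reminder needs a deadline")
        parts = [facts, f"Please remit by {deadline.isoformat()}. You can pay here: {payment_link}"]
    else:
        raise ValueError(f"unknown tone: {tone}")
    return "\n\n".join(parts)


# Illustrative values; the URL is a placeholder.
print(build_body("firm", "1042", Decimal("1250"), date(2024, 3, 1),
                 date(2024, 3, 20), "https://example.com/pay/1042",
                 deadline=date(2024, 3, 27)))
```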

## Consolidation rule

If a customer has multiple overdue invoices, combine them into one email. List each invoice (number, amount, due date), then state the combined total. Choose the tone from the customer's score, not from how overdue any single invoice is.
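
A minimal sketch of the grouping step, assuming the overdue invoices and per-customer scores are already available. `OverdueInvoice`, `consolidate`, the line format, and the oldest-first ordering are hypothetical choices.

```python
from collections import defaultdict
from datetime import date
from decimal import Decimal
from typing import NamedTuple


class OverdueInvoice(NamedTuple):
    """Hypothetical record, not a QuickBooks API object."""
    customer: str
    number: str
    amount: Decimal
    due_date: date


def consolidate(
    invoices: list[OverdueInvoice], scores: dict[str, str]
) -> dict[str, dict[str, str]]:
    """Return one reminder per customer: the customer's score and an invoice summary."""
    grouped = defaultdict(list)
    for invoice in invoices:
        grouped[invoice.customer].append(invoice)

    reminders = {}
    for customer, items in grouped.items():
        items.sort(key=lambda i: i.due_date)  # assumption: list oldest first
        lines = [
            f"Invoice #{i.number}: ${i.amount:,.2f}, due {i.due_date.isoformat()}"
            for i in items
        ]
        total = sum((i.amount for i in items), Decimal("0"))
        lines.append(f"Total due: ${total:,.2f}")
        # The score is looked up per customer; invoice age never changes it.
        reminders[customer] = {"score": scores[customer], "summary": "\n".join(lines)}
    return reminders


# Illustrative data: two overdue invoices for one customer.
overdue = [
    OverdueInvoice("Customer A", "1051", Decimal("400"), date(2024, 4, 1)),
    OverdueInvoice("Customer A", "1042", Decimal("1250"), date(2024, 3, 1)),
]
print(consolidate(overdue, {"Customer A": "good-payer"})["Customer A"]["summary"])
# Invoice #1042: $1,250.00, due 2024-03-01
# Invoice #1051: $400.00, due 2024-04-01
# Total due: $1,650.00
```

Amounts are `Decimal` rather than `float` so the combined total matches the listed invoices to the cent.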
