# More sources

More AR sources put more invoices in scope. Tone-matching and approval gates stay the same.

---

## AR sources

Ledgers are peers (`../../../shared/connector-neutrality.md`): whichever is connected is the AR source. If two are connected, ask which holds the invoices and name it.

| Source | Notes |
|---|---|
| MYOB | Per-customer outstanding balances with at-risk flags, plus standard payment terms. Read-only, three financial years of history |
| NetSuite | AR aging via reports and SuiteQL |
| QuickBooks | AR aging report with invoice dates, due dates, and days outstanding |
| Xero | Aged receivables by contact (`get_aged_receivables`) with invoice detail |
| Zoho Books | `list_invoices` with `status=overdue` (sort by `due_date`): each row carries `due_days`, `balance`, `customer_name`, `email`, `reminders_sent`, `last_reminder_sent_date`, and the hosted `invoice_url` to put in the reminder. `list_contacts` with `filter_by=Invoice.OverDue` gives the per-customer total. No send-reminder tool: reminders route to the mail connector or come back as copy, as for MYOB |
| PayPal | Invoices and settlement timing |
| Stripe | Overdue invoices and failed subscription charges. Pull it whenever it's connected |
| Airwallex | `list_billing_invoices` with `status: FINALIZED` and `payment_status: UNPAID`. Each row carries `amount_due`, `currency`, `due_at`, `days_until_due`, `billing_customer_id`, and the `hosted_url` pay page to put in the reminder. Airwallex assigns its own `number` (`INV-XXXX-0002`) that matches nothing in the ledger. Match by the ledger invoice number in `metadata` when the invoice was created with one; otherwise match by customer (`retrieve_billing_customer` on `billing_customer_id` for the name and email) plus amount plus due date. `VOIDED` invoices still report `UNPAID`; the `status: FINALIZED` filter drops them. `hosted_url` is present only for `CHARGE_ON_CHECKOUT` invoices; an `OUT_OF_BAND` (bank transfer) invoice may carry only `pdf_url`. No send-reminder tool: reminders route to the mail connector with the pay link in the body |
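
The Airwallex row carries the only two-step match in the table. A minimal sketch of it, where the caller passes in the customer name (from `retrieve_billing_customer`) and the invoice's `due_at` converted to the ledger's date format, and ledger rows have `number`, `customer`, `balance`, and `due_date` fields. Those ledger field names and `match_airwallex` itself are hypothetical.

```python
from decimal import Decimal


def match_airwallex(invoice, customer_name, due, ledger):
    """Return the ledger row for one Airwallex invoice, or None (hypothetical helper)."""
    # Airwallex's own `number` is ignored: it matches nothing in the ledger.
    # Look for a ledger invoice number in `metadata` first.
    refs = {str(value) for value in (invoice.get("metadata") or {}).values()}
    match = next((row for row in ledger if row["number"] in refs), None)
    if match:
        return match

    # Fallback: customer plus amount plus due date.
    name = customer_name.strip().casefold()
    amount = Decimal(str(invoice["amount_due"]))
    hits = [
        row
        for row in ledger  # ledger field names are placeholders
        if row["customer"].strip().casefold() == name
        and Decimal(str(row["balance"])) == amount
        and row["due_date"] == due
    ]
    # Zero or several candidates: return nothing rather than guess.
    return hits[0] if len(hits) == 1 else None
```

Treating an ambiguous fallback as no match is a choice made for this sketch; it leaves the invoice for the owner to check.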

**Pull from every connected source, then deduplicate.** The same invoice can appear in both the ledger and a processor. Match on customer plus amount plus date, and keep the ledger's version, because it is what the owner's books say.
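
One way to sketch that rule, assuming every source has been normalized into the same record and that the date compared is the due date. The `Invoice` shape, the source labels, and the function names are hypothetical.

```python
from dataclasses import dataclass
from datetime import date
from decimal import Decimal

# Hypothetical labels for the ledger sources.
LEDGERS = {"myob", "netsuite", "quickbooks", "xero", "zoho_books"}


@dataclass(frozen=True)
class Invoice:  # hypothetical normalized record
    source: str
    customer: str
    amount: Decimal
    due_date: date  # assumption: "date" means the due date


def match_key(inv):
    """Customer plus amount plus date."""
    return (inv.customer.strip().casefold(), inv.amount, inv.due_date)


def dedupe(invoices):
    """Keep every ledger row; keep a processor row only if the ledger lacks it."""
    ledger_rows = [inv for inv in invoices if inv.source in LEDGERS]
    in_ledger = {match_key(inv) for inv in ledger_rows}
    processor_only = [
        inv
        for inv in invoices
        if inv.source not in LEDGERS and match_key(inv) not in in_ledger
    ]
    return ledger_rows + processor_only
```

Ledger rows are never collapsed into each other here, since two invoices for the same customer, amount, and date can both be real.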

**MYOB gives you the balance and not the person.** It returns customer names and what they owe, with no email address or phone number attached. Match each name to a contact in Gmail, Microsoft 365, or the CRM before drafting. When no match exists, say so and name the customers ("three customers on the list have no email on file", followed by their names) rather than quietly dropping them from the run.
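
A rough sketch of that lookup, assuming contacts from mail or the CRM have been flattened into a name-to-email mapping and that a case-insensitive exact name match is enough. The field and function names are hypothetical.

```python
def attach_emails(balances, contacts):
    """Split MYOB balances into rows with an email and names without one."""
    # Assumption: `contacts` maps display name to email address.
    index = {name.strip().casefold(): email for name, email in contacts.items()}
    matched, missing = [], []
    for row in balances:  # assumption: each row has a `customer` field
        email = index.get(row["customer"].strip().casefold())
        if email:
            matched.append({**row, "email": email})
        else:
            missing.append(row["customer"])
    return matched, missing


def missing_notice(missing):
    """Summary line that names every customer who could not be matched."""
    return f"No email on file: {', '.join(missing)}" if missing else ""
```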

MYOB is also the one AR source that cannot send. Every MYOB-sourced reminder routes to the mail connector or comes back as copy.

---

## The paid-in-the-last-14-days check

This check runs across every connected processor, not just PayPal.

Sending a QuickBooks-driven reminder on Monday to a customer who paid through Stripe on Friday is the single most damaging failure in this skill. It is embarrassing, it looks careless, and it lands on the customers who pay reliably.

Check PayPal, Stripe, Square, and Shopify settlements before drafting anything. If any of them shows a recent payment from the customer, flag the invoice as "possibly paid — verify" rather than drafting a reminder.
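
A minimal sketch of that gate, assuming settlements from all processors have been pooled into one list and that each record already carries a shared `customer_key`. That key, `settled_on`, and `triage` are hypothetical names.

```python
from datetime import date, timedelta


def triage(invoices, settlements, today, window_days=14):
    """Split invoices into (to_draft, possibly_paid). Hypothetical helper."""
    cutoff = today - timedelta(days=window_days)
    # Assumption: `customer_key` and `settled_on` exist on every pooled record.
    recent_payers = {
        s["customer_key"] for s in settlements if s["settled_on"] >= cutoff
    }
    to_draft, possibly_paid = [], []
    for inv in invoices:
        # Any recent payment from any processor blocks the draft.
        if inv["customer_key"] in recent_payers:
            possibly_paid.append(inv)
        else:
            to_draft.append(inv)
    return to_draft, possibly_paid
```

The amount is deliberately not compared: a false flag costs the owner a quick check, while a missed payment sends a wrong reminder.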

Window: 14 days for every settlement source except PayPal, which is queried over 7 days (3 days on a rate-limit retry) because wider windows trigger its HTTP 429 rate-limit errors. Say in the summary when PayPal ran on the short window.
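
The window rule can be sketched as a retry over shrinking ranges. `fetch` stands in for whatever call lists a processor's settlements, and `RateLimited` stands in for a 429 response; both are hypothetical, not real connector APIs.

```python
from datetime import date, timedelta


class RateLimited(Exception):
    """Hypothetical stand-in for an HTTP 429 response."""


def fetch_recent(source, fetch, today):
    """Return (settlements, window_days) so the summary can report the window used."""
    windows = (7, 3) if source == "paypal" else (14,)
    for days in windows:
        try:
            # Assumption: `fetch` takes a start date and an end date.
            return fetch(today - timedelta(days=days), today), days
        except RateLimited:
            if days == windows[-1]:
                raise  # no narrower window left to try
```

Re-raising on the last attempt keeps a failed check from looking like a check that found no payments.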

Matching key: email where both the ledger and the processor or storefront expose one; otherwise name, marked "name match only — verify" in the table. A processor's customer record and a ledger's customer record for the same person routinely differ in name form; the email is the stable key.
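
A small sketch of that precedence, assuming both records are dictionaries with optional `email` and `name` fields and that comparison ignores case. The function name and return values are hypothetical; `"name_only"` corresponds to the row that needs the verify mark.

```python
def normalize(value):
    """Trim and case-fold; a missing value becomes an empty string."""
    return (value or "").strip().casefold()


def match_customer(ledger_record, processor_record):
    """Return "email", "name_only", or None (hypothetical labels)."""
    email_a = normalize(ledger_record.get("email"))
    email_b = normalize(processor_record.get("email"))
    if email_a and email_b:
        # Both sides expose an email, so it decides the match alone.
        return "email" if email_a == email_b else None
    name_a = normalize(ledger_record.get("name"))
    name_b = normalize(processor_record.get("name"))
    return "name_only" if name_a and name_a == name_b else None
```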

Airwallex's check is the invoice's own `payment_status`: an Airwallex invoice that reads `PAID` while the ledger still carries the balance is "possibly paid — verify." One list call, no date window.
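
A sketch of that comparison, assuming each Airwallex invoice has already been paired with its ledger row. The list behind it would need to include paid invoices, since the `payment_status: UNPAID` filter used for the AR pull excludes them. The ledger's `number` and `balance` fields and the function name are hypothetical.

```python
from decimal import Decimal


def airwallex_possibly_paid(pairs):
    """Ledger invoice numbers to flag, from (airwallex_invoice, ledger_row) pairs."""
    return [
        row["number"]  # assumption: ledger rows expose `number` and `balance`
        for invoice, row in pairs
        # Paid in Airwallex, still open in the ledger. No date window applies.
        if invoice["payment_status"] == "PAID" and Decimal(str(row["balance"])) > 0
    ]
```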

---

## Sending

| Route | When |
|---|---|
| PayPal | The invoice originated in PayPal. Sends directly, with approval |
| Stripe | The invoice originated in Stripe. Sends Stripe's own reminder, with approval |
| Airwallex | No send tool (Airwallex Billing has no API to email an invoice). The reminder goes out through the mail connector (or as copy) with the invoice's `hosted_url` as the pay link, or `pdf_url` when there is no hosted page. For a ledger-only invoice the owner can ask for a link: call `create_payment_link` with `title`, `amount`, and `currency`, set `reference` and `metadata` to the ledger invoice number, and omit `shopper_email`. Mint the link inside the batch approval, never on its own |
| Gmail or Microsoft 365 | Everything else. Queues a real draft in the owner's mailbox |
| Draft only | No mail connector. Copy formatted to paste |
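
The Airwallex row's link handling can be sketched as two small helpers. The argument names for `create_payment_link` come from the table; the title format, the ledger field names, and both function names are assumptions.

```python
def pay_link(invoice):
    """Prefer the hosted pay page; fall back to the PDF."""
    return invoice.get("hosted_url") or invoice.get("pdf_url")


def payment_link_args(row, metadata_key, owner_requested, batch_approved):
    """Build `create_payment_link` arguments for a ledger-only invoice."""
    if not (owner_requested and batch_approved):
        raise PermissionError("link needs an owner request and batch approval")
    number = row["number"]  # assumption: ledger field names
    # `shopper_email` is left out on purpose.
    return {
        "title": f"Invoice {number}",  # assumption: title format
        "amount": row["balance"],
        "currency": row["currency"],
        "reference": number,
        "metadata": {metadata_key: number},
    }
```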

Queuing a draft in the owner's own mail client beats handing back text: the draft lands in the folder where they already work, and the thread history stays intact.
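
The routing table reduces to a short decision. A minimal sketch, assuming each invoice records the source it originated in and that the owner's mail connector, if any, is already known. The labels and `choose_route` are hypothetical.

```python
SENDS_DIRECTLY = {"paypal", "stripe"}  # hypothetical source labels


def choose_route(origin, mail_connector=None):
    """Pick a delivery route. Approval still gates any actual send."""
    if origin in SENDS_DIRECTLY:
        return f"{origin}_send"
    # Airwallex, MYOB, Zoho Books, and everything else go through mail.
    if mail_connector:
        return f"{mail_connector}_draft"
    return "copy"  # no mail connector: text formatted to paste
```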

---

## Voice

Reminders go out under the owner's name. Read [the shared voice profile](../../../shared/voice-profile.md) before drafting.

Two separate things are at work and both matter:

- `tone-matching.md` decides **how firm** the message is, from payment history
- The voice profile decides **how it sounds**

A correctly firm reminder that doesn't sound like the owner still gets rewritten by hand, which is the outcome the skill exists to prevent.

---

## What doesn't change

- Nothing sends without explicit approval, one batch at a time
- No reminder goes to anyone who is not in an AR report. Never work from memory
- Good payers get gentle, repeat-late payers get firm, and the scoring is unchanged
- The skill still works with no connector at all: an AR CSV in, drafted reminders out
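
The approval, AR-report, and CSV rules fit in one small gate. A sketch, assuming the AR CSV has a `customer` column and each drafted reminder records its customer; the column and function names are hypothetical.

```python
import csv
import io


def load_ar_csv(text):
    """Parse an AR CSV export into a list of row dictionaries."""
    return list(csv.DictReader(io.StringIO(text)))


def release_batch(batch, ar_rows, approved):
    """Return the reminders cleared to go out for this one batch."""
    known = {row["customer"] for row in ar_rows}  # assumption: column name
    strangers = [r["customer"] for r in batch if r["customer"] not in known]
    if strangers:
        # Anyone outside the AR report stops the batch.
        raise ValueError(f"not in an AR report: {', '.join(strangers)}")
    # Only an explicit True counts as approval.
    return list(batch) if approved is True else []
```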
