# Routing the Offer Letter to DocuSign

Applies to Phase 6 only, and only when the user chose DocuSign in Phase 1.

This phase uses Claude in Chrome to drive the DocuSign UI, so the owner does not have to
build the envelope by hand.

---

## The hard rule

**The envelope is saved as a draft and never sent without approval.** Phase 6 does not
advance past "Save as draft" until the user explicitly confirms they have reviewed the
envelope and want it sent. If an offer letter reaches a candidate before the owner has
read it, the mistake cannot be undone.
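
The rule has two separate conditions (reviewed, and wants it sent), and silence satisfies
neither. A minimal sketch of the gate, assuming a hypothetical `next_action` helper and
made-up action names; none of these are DocuSign calls.

```python
from typing import Optional


def next_action(
    draft_saved: bool,
    reviewed: Optional[bool],
    wants_sent: Optional[bool],
) -> str:
    """Hypothetical gate. None means the user has not answered, or answered ambiguously."""
    if not draft_saved:
        # Nothing can be approved until a draft exists.
        return "save_draft"
    # Both answers must be an explicit yes; None and False both block sending.
    if reviewed is True and wants_sent is True:
        return "send"
    return "wait_for_user"


print(next_action(True, None, None))  # wait_for_user
print(next_action(True, True, True))  # send
```

Waiting is the default branch, so a missing or unclear answer can only delay the envelope,
never release it.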

---

## Why the browser and not the API

The DocuSign API will only accept a document from a template already in the account or
from a URL it can fetch without credentials. It does not accept file uploads. An offer
letter names a person and states their pay, so standing it up at a publicly reachable
address to satisfy the connector is not an option at any convenience.

The browser flow sidesteps this: the file is uploaded from the user's own logged-in
session, and nothing is ever published. That is why this phase is written as a UI flow.

---

## Browser flow

1. Navigate to `https://app.docusign.com`. The user should already be logged in. If a
   login screen appears, pause and ask them to log in, then continue.
2. Click **Start**, then **Send an Envelope**. Depending on the UI version, the entry
   point may be labelled **New** or **Use a Template**.
3. **Upload the offer letter.** Click "Upload Documents" and upload the
   `[Role]-Offer-Letter.docx` file created in Phase 5.
4. **Add the signer.** In Recipients, add the candidate as a signer with role "Signer".
   Ask for the candidate's name and email if not already provided.
5. **Add the sender as a CC recipient** if the user wants a copy. Ask if unsure.
6. **Set the subject line:** `Offer of Employment — [Role Title] at [Company Name]`
7. **Add a message.** Write a warm two-liner that addresses the candidate by first name:
   pleased to extend the offer, review and sign when they can, questions welcome.
8. **Place signature fields.** On the document, place a Signature field and a Date Signed
   field on the candidate acceptance line at the bottom of the letter.
9. **Save as draft.** Do not send.

Then hand over the draft link and ask the user to review the signature placement and
confirm in this conversation when they are ready to send.
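
The values entered in steps 4 through 8 can be assembled before opening the browser, so
missing details surface early. A minimal sketch, assuming a hypothetical `envelope_fields`
helper; the dictionary keys, the message wording, and the sample names are illustrative
and do not reflect a DocuSign schema.

```python
from typing import Optional


def envelope_fields(
    role_title: str,
    company: str,
    candidate_name: str,
    candidate_email: str,
    cc_email: Optional[str] = None,
) -> dict:
    """Hypothetical helper: collect the values to type into the DocuSign UI."""
    if not candidate_name.strip() or not candidate_email.strip():
        # Step 4: stop and ask rather than guess.
        raise ValueError("Ask the user for the candidate's name and email.")

    recipients = [{"name": candidate_name, "email": candidate_email, "role": "Signer"}]
    if cc_email:
        # Step 5: the sender is copied only when the user wants a copy.
        recipients.append({"email": cc_email, "role": "CC"})

    # Assumption: the first word of the full name is the first name.
    first_name = candidate_name.split()[0]
    return {
        "recipients": recipients,
        # \u2014 is the dash used in the step 6 subject template.
        "subject": f"Offer of Employment \u2014 {role_title} at {company}",
        # Illustrative wording for the step 7 two-liner.
        "message": (
            f"Hi {first_name}, we are pleased to extend this offer.\n"
            "Please review and sign when you can; questions are welcome."
        ),
        # Step 8: both fields go on the candidate acceptance line.
        "fields": ["Signature", "Date Signed"],
    }


# Hypothetical sample values.
fields = envelope_fields("Barista", "Example Cafe", "Sam Lee", "sam@example.com")
print(fields["message"].splitlines()[0])  # Hi Sam, we are pleased to extend this offer.
```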

---

## Fallback

If DocuSign is unavailable or the browser flow fails at any step, draft an email via the
connected mail connector (Gmail or Microsoft 365) with the offer letter attached and a
note to upload it to DocuSign manually.

**Show the draft to the user before sending.** The fallback does not lower the approval
bar; it is the same gate reached a different way.
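
To show what the fallback draft contains, here is a minimal sketch using the Python
standard library instead of the Gmail or Microsoft 365 connector. The
`build_fallback_draft` helper and the subject and note wording are the example's own.

```python
from email.message import EmailMessage

# MIME subtype registered for .docx files.
DOCX_SUBTYPE = "vnd.openxmlformats-officedocument.wordprocessingml.document"


def build_fallback_draft(filename: str, data: bytes) -> EmailMessage:
    """Hypothetical helper: build the message in memory. It never sends anything."""
    msg = EmailMessage()
    msg["Subject"] = f"Upload to DocuSign: {filename}"
    msg.set_content(
        "DocuSign routing did not complete. "
        "Please upload the attached offer letter to DocuSign manually."
    )
    msg.add_attachment(
        data, maintype="application", subtype=DOCX_SUBTYPE, filename=filename
    )
    return msg


# Placeholder bytes stand in for the real .docx contents.
draft = build_fallback_draft("Barista-Offer-Letter.docx", b"demo")
print([part.get_filename() for part in draft.iter_attachments()])
# ['Barista-Offer-Letter.docx']
```

Keeping the send step out of the builder means the draft can be shown to the user first.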

If neither path works, the `.docx` on disk is a complete outcome. Say the routing did not
happen and hand over the file.
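
The three outcomes form an ordered chain. A minimal sketch, assuming hypothetical
callables that return `True` when their draft was created and `False` on any failure; the
function and outcome names are illustrative.

```python
from typing import Callable


def route_offer(
    docx_path: str,
    save_docusign_draft: Callable[[str], bool],  # hypothetical browser flow
    draft_email: Callable[[str], bool],  # hypothetical mail connector step
) -> str:
    """Return which outcome was reached. No branch sends anything."""
    if save_docusign_draft(docx_path):
        return "docusign_draft"
    # The mail fallback is tried only after the DocuSign path fails.
    if draft_email(docx_path):
        return "email_draft"
    # Both paths failed: report that routing did not happen and hand over the file.
    return "file_only"


print(route_offer("Barista-Offer-Letter.docx", lambda p: False, lambda p: True))
# email_draft
```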
