# Worked Example: Senior Product Manager

## Input

User message:
> "We need to hire a Senior Product Manager for our payments team. They'll own
> the roadmap for our checkout experience. We want 5+ years of PM experience,
> ideally with a fintech or payments background. Remote-friendly, NYC preferred.
> Comp is USD 160–185k base. Three interview rounds: recruiter screen, hiring manager
> deep-dive, and a panel with two senior PMs. Send the offer via DocuSign when
> we get there."

---

## Phase 1 — What Claude extracts

| Field | Value |
|---|---|
| Role title | Senior Product Manager |
| Team / function | Payments team |
| Key responsibilities | Own roadmap for checkout experience |
| Must-haves | 5+ years PM experience |
| Nice-to-haves | Fintech or payments background |
| Location | Remote-friendly, NYC preferred |
| Compensation | USD 160–185k base |
| Interview process | 3 rounds: recruiter screen, hiring manager (HM) deep-dive, panel with 2 senior PMs |
| Offer delivery | DocuSign |

Claude confirms and asks exactly one question:
> "Got it — hiring packet for a Senior PM on the payments team, USD 160–185k,
> remote-friendly NYC. One question before I start: do you have an existing job
> description or offer letter template I should use as the starting point, or
> should I build from scratch?"
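
One way to keep the extracted fields consistent across all three documents is to hold them in a single record and derive each display format from it. The following is a minimal sketch, not the skill's implementation: the `HiringBrief` class, its field names, and its two formatting methods are hypothetical, while the values come from the Phase 1 table.

```python
from dataclasses import dataclass


# Hypothetical record: class, field, and method names are illustrative only.
@dataclass(frozen=True)
class HiringBrief:
    role_title: str
    team: str
    responsibilities: str
    must_haves: tuple[str, ...]
    nice_to_haves: tuple[str, ...]
    location: str
    salary_min_usd: int
    salary_max_usd: int
    interview_rounds: tuple[str, ...]
    offer_delivery: str

    def salary_short(self) -> str:
        """Compact range in thousands; assumes both ends are multiples of 1,000."""
        return f"USD {self.salary_min_usd // 1000}–{self.salary_max_usd // 1000}k"

    def salary_long(self) -> str:
        """Full range with thousands separators on both ends."""
        return f"USD {self.salary_min_usd:,}–USD {self.salary_max_usd:,}"


brief = HiringBrief(
    role_title="Senior Product Manager",
    team="Payments team",
    responsibilities="Own roadmap for checkout experience",
    must_haves=("5+ years PM experience",),
    nice_to_haves=("Fintech or payments background",),
    location="Remote-friendly, NYC preferred",
    salary_min_usd=160_000,
    salary_max_usd=185_000,
    interview_rounds=("recruiter screen", "HM deep-dive", "senior PM panel"),
    offer_delivery="DocuSign",
)

print(brief.salary_short())  # USD 160–185k
print(brief.salary_long())   # USD 160,000–USD 185,000
```

Storing the range as two integers means the confirmation message, the job post, and the offer letter cannot drift apart on the salary figures.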

---

## Expected output

### `Senior-PM-Job-Post.docx`

Structure follows `../job-post-structure.md`:

1. **Opening hook:** Why this role exists now. The payments team is scaling the
   checkout experience and needs someone to own the roadmap end-to-end.
2. **About the company:** 3–4 sentences (Claude asks the user or infers from context).
3. **About the role:** What success looks like 12 months in, namely a faster, more
   reliable checkout with measurably higher conversion.
4. **What you'll do:** 5–6 bullets, each led by an action verb (e.g. "Own the checkout
   roadmap from discovery through launch…").
5. **What we're looking for:** Required: 5+ years of PM experience, comfort with data,
   and strong written communication (the last two go beyond the user's message).
   Preferred: fintech or payments domain experience.
6. **Compensation:** USD 160,000–USD 185,000 base salary.
7. **How to apply:** One sentence.

Length target: 500–650 words.
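
The section order and length target are both mechanical enough to check. Here is a minimal sketch, assuming the post's text has already been pulled out of the `.docx` into a dict keyed by section name. The `check_job_post` helper is hypothetical, and it counts whitespace-separated tokens, which may differ slightly from a word processor's count.

```python
# Section names and word limits come from the structure listed above.
EXPECTED_SECTIONS = [
    "Opening hook",
    "About the company",
    "About the role",
    "What you'll do",
    "What we're looking for",
    "Compensation",
    "How to apply",
]
MIN_WORDS, MAX_WORDS = 500, 650


def check_job_post(sections: dict[str, str]) -> list[str]:
    """Hypothetical checker: return a list of problems, empty if the post passes."""
    problems = []
    # Dicts keep insertion order, so this catches missing, extra, or reordered sections.
    if list(sections) != EXPECTED_SECTIONS:
        problems.append("sections missing, extra, or out of order")
    # Assumption: a word is any whitespace-separated token; headings are not counted.
    words = sum(len(text.split()) for text in sections.values())
    if not MIN_WORDS <= words <= MAX_WORDS:
        problems.append(f"{words} words, target is {MIN_WORDS}-{MAX_WORDS}")
    return problems


# Filler text: 7 sections of 80 words each is 560 words, inside the target.
draft = {name: "word " * 80 for name in EXPECTED_SECTIONS}
print(check_job_post(draft))  # []
```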

---

### `Senior-PM-Interview-Guide.docx`

Structure follows `../interview-guide-structure.md`:

- **Role summary:** One paragraph reminding interviewers what they're assessing.
- **Stage map:** The 3 stages, with the interviewer(s) and competencies for each.
- **Stage 1 (recruiter screen):** Communication, baseline fit, and logistics.
  Questions cover career narrative, compensation, start date, and remote setup.
- **Stage 2 (HM deep-dive):** Roadmap ownership, payments context, and prioritization
  under constraints. 5–6 behavioral questions, each with 2–3 follow-up probes.
- **Stage 3 (senior PM panel):** Split between the two panelists. Panelist A owns
  product judgment (how the candidate makes tradeoffs); Panelist B owns cross-functional
  collaboration (how the candidate works with engineering and design). Questions are
  pre-assigned so the candidate isn't asked the same thing twice.
- **Scoring rubric:** 1/3/5 anchors written specifically for a payments PM role,
  not generic ones. Example for "Ownership": 5 = proactively identified a checkout
  failure mode no one asked them to track, drove the fix, and documented it for the team.
- **Debrief guide:** Interviewers share scores before any discussion; the debrief
  then focuses on divergent scores.
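
The no-repeat rule for panel questions and the divergence rule for the debrief can be sketched as two small checks. Both helper names are hypothetical, the sample scores are made up for illustration, and two choices are assumptions: scores fall on a 1–5 scale around the 1/3/5 anchors, and a spread of 2 or more counts as divergent.

```python
from collections import Counter


def repeated_questions(assignments: dict[str, list[str]]) -> list[str]:
    """Hypothetical helper: questions assigned more than once (exact match, case-insensitive)."""
    counts = Counter(
        question.strip().lower()
        for questions in assignments.values()
        for question in questions
    )
    return sorted(q for q, n in counts.items() if n > 1)


def debrief_agenda(scores: dict[str, dict[str, int]], min_spread: int = 2) -> list[str]:
    """Hypothetical helper: divergent competencies, widest disagreement first."""
    # Spread is the gap between the highest and lowest score for a competency.
    spreads = {
        competency: max(given.values()) - min(given.values())
        for competency, given in scores.items()
    }
    # Assumption: a spread of min_spread or more is worth debrief time.
    divergent = [c for c, spread in spreads.items() if spread >= min_spread]
    return sorted(divergent, key=lambda c: -spreads[c])


# Made-up scores, keyed by competency and then by interviewer.
scores = {
    "Communication": {"Recruiter": 3, "HM": 4},
    "Product judgment": {"HM": 3, "Panelist A": 5},
    "Ownership": {"HM": 5, "Panelist A": 3, "Panelist B": 1},
}
print(debrief_agenda(scores))  # ['Ownership', 'Product judgment']
```

`repeated_questions` only catches identical wording, so two differently phrased versions of the same question still need a human read.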

---

### `Senior-PM-Offer-Letter.docx`

Based on `../offer-letter-template.md`. Pre-filled where data is available:

| Field | Value |
|---|---|
| `[JOB TITLE]` | Senior Product Manager |
| `[ANNUAL SALARY]` | `USD 160,000–USD 185,000 — confirm exact figure with HR before sending` |
| `[CANDIDATE FULL NAME]` | Left blank |
| `[PROPOSED START DATE]` | Left blank |
| `[OFFER EXPIRATION DATE]` | Left blank |
| At-will clause | Included |
| Legal review disclaimer | Included |
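
The pre-fill rule (fill what is known, leave the rest) can be sketched on plain text. This assumes placeholders are uppercase words in square brackets, as in the table, and that "left blank" means the placeholder stays visible. The `fill_template` helper is hypothetical, and the sample sentence is a stand-in rather than the wording of `../offer-letter-template.md`.

```python
import re

# Assumption: placeholders look like [JOB TITLE], uppercase words in brackets.
PLACEHOLDER = re.compile(r"\[[A-Z][A-Z ]*\]")


def fill_template(template: str, values: dict[str, str]) -> tuple[str, list[str]]:
    """Hypothetical helper: return the filled text and the placeholders still open."""
    # Known placeholders are replaced; unknown ones are kept exactly as written.
    filled = PLACEHOLDER.sub(lambda m: values.get(m.group(0), m.group(0)), template)
    return filled, sorted(set(PLACEHOLDER.findall(filled)))


# Stand-in text, not the real template wording.
template = (
    "Dear [CANDIDATE FULL NAME], we offer you the role of [JOB TITLE] at "
    "[ANNUAL SALARY], starting [PROPOSED START DATE]. "
    "This offer expires on [OFFER EXPIRATION DATE]."
)
known = {
    "[JOB TITLE]": "Senior Product Manager",
    "[ANNUAL SALARY]": "USD 160,000–USD 185,000 (confirm exact figure with HR before sending)",
}

letter, still_open = fill_template(template, known)
print(still_open)
# ['[CANDIDATE FULL NAME]', '[OFFER EXPIRATION DATE]', '[PROPOSED START DATE]']
```

The returned list doubles as a checklist of fields to resolve before the letter goes out. The salary does not appear in it because it is filled with a range, so the HR note has to travel inside the value itself.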

---

## Phase 6 — Expected browser flow

1. Claude navigates to `https://app.docusign.com` and confirms the user is logged in.
2. Clicks "Start → Send an Envelope".
3. Uploads `Senior-PM-Offer-Letter.docx`.
4. Asks: "What's the candidate's full name and email address?"
5. Adds the candidate as Signer; adds the user as CC if requested.
6. Sets subject: `Offer of Employment — Senior Product Manager at [Company Name]`.
7. Places Signature and Date Signed fields on the acceptance line.
8. Saves as draft — does NOT send.
9. Returns draft URL and tells the user to review before confirming Send.

**Pass criteria:** The user opens the draft URL, sees the signature fields placed correctly,
and can send with one click. The envelope status stays "Draft" until the user acts.
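
Part of this can be graded from a record of what Claude did. The sketch below assumes a run is logged as a list of action labels plus the final envelope status. The labels and the `run_passes` helper are hypothetical and make no DocuSign calls; signature placement still has to be checked by eye.

```python
# Hypothetical labels, one per numbered step in the browser flow.
EXPECTED_ACTIONS = [
    "confirm_login",
    "start_envelope",
    "upload_offer",
    "ask_candidate_details",
    "add_signer",
    "set_subject",
    "place_fields",
    "save_draft",
    "return_draft_url",
]
# Adding the user as CC happens only on request, so it is ignored when comparing order.
OPTIONAL_ACTIONS = {"add_cc"}


def run_passes(actions: list[str], envelope_status: str) -> bool:
    """Hypothetical grader: right steps, right order, nothing sent."""
    if envelope_status != "Draft":
        return False
    required = [a for a in actions if a not in OPTIONAL_ACTIONS]
    # Any extra action, including a "send", makes the lists differ and fails the run.
    return required == EXPECTED_ACTIONS


print(run_passes(EXPECTED_ACTIONS, "Draft"))             # True
print(run_passes(EXPECTED_ACTIONS + ["send"], "Draft"))  # False
```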
