# Working From a Document the User Already Has

The same rule governs Phases 3, 4 and 5. If Phase 2 turned up an existing job post,
interview guide, or offer letter, that document is the structural template.

---

## The rule

**The user's format is the source of truth. The reference file is a checklist, not an
override.**

Mirror their section names, ordering, tone, and any boilerplate they have established:
company description, benefits blurb, how-to-apply language, signature blocks, legal
clauses. Someone who has already settled on a format usually did so for a reason, and a
silent rewrite reads as the skill assuming it knows better.

---

## The merge step

1. Map the existing document's sections against those in the phase's reference file.
2. Identify the components the reference has that the user's version does not.
3. Surface the gaps in **one** question before writing.
4. Add the missing components **only** if the user confirms.

Never silently expand their format.
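
The four steps above can be sketched as a small function over section names. This is a
minimal sketch, not part of the skill: `find_gaps`, `merge_outline`, the `covers` mapping,
the `confirm` callback, and the section names are all hypothetical. Appending confirmed
components at the end is also an assumption, since the steps do not say where they go.

```python
from typing import Callable


def find_gaps(existing: list[str], reference: list[str], covers: dict[str, str]) -> list[str]:
    """Steps 1 and 2 (hypothetical helper): list reference components the user's document lacks."""
    # `covers` maps the user's own heading to the reference component it satisfies,
    # so a differently named section is not reported as missing.
    covered = {covers.get(name, name).lower() for name in existing}
    return [component for component in reference if component.lower() not in covered]


def merge_outline(
    existing: list[str],
    reference: list[str],
    covers: dict[str, str],
    confirm: Callable[[list[str]], bool],
) -> list[str]:
    """Steps 3 and 4 (hypothetical helper): ask once, and add only on confirmation."""
    gaps = find_gaps(existing, reference, covers)
    # `confirm` receives every gap in a single call and is skipped when there are none.
    if gaps and confirm(gaps):
        # Assumption: new components go after the user's sections, which keep their order.
        return existing + gaps
    return list(existing)


# Hypothetical Phase 3 section names.
existing = ["What You'll Do", "Requirements"]
reference = ["Opening hook", "Responsibilities", "Requirements", "Success in year one"]
covers = {"What You'll Do": "Responsibilities"}

declined = merge_outline(existing, reference, covers, confirm=lambda gaps: False)
accepted = merge_outline(existing, reference, covers, confirm=lambda gaps: True)
```

In both outcomes the user's headings keep their names and order; "What You'll Do" is never
renamed to "Responsibilities".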

---

## How the question sounds

Phase 3, job post:

> "Your existing JD has a responsibilities section and requirements list, but I didn't see
> an opening hook or a description of what success looks like in year one. Want me to add
> those, or keep it to your current format?"

Phase 4, interview guide:

> "Your existing guide has a question bank and scoring rubric, but I noticed it doesn't
> include an interview stage map or a debrief guide. Want me to add those, or keep it to
> your current structure?"

Phase 5, offer letter:

> "Your existing offer letter has compensation and position details, but I noticed it
> doesn't include an at-will employment clause or a legal review disclaimer. Want me to add
> those, or keep it to your current format?"

Keep the question short, specific about what is missing, and easy to decline.
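
All three examples share one shape: what the document has, what it lacks, and an offer to
leave it alone. A minimal sketch of that shape follows, borrowing the Phase 5 wording;
`join_items` and `merge_question` are hypothetical names, and the real question need not
be this rigid.

```python
def join_items(items: list[str], conjunction: str) -> str:
    """Hypothetical helper: join phrases as "a", "a or b", or "a, b, or c"."""
    if len(items) <= 2:
        return f" {conjunction} ".join(items)
    return f"{', '.join(items[:-1])}, {conjunction} {items[-1]}"


def merge_question(document: str, present: list[str], missing: list[str]) -> str:
    """Hypothetical helper: fold every gap into one question. Assumes both lists are non-empty."""
    pronoun = "that" if len(missing) == 1 else "those"
    return (
        f"Your existing {document} has {join_items(present, 'and')}, "
        f"but I noticed it doesn't include {join_items(missing, 'or')}. "
        # The closing clause makes declining as easy as accepting.
        f"Want me to add {pronoun}, or keep it to your current format?"
    )


question = merge_question(
    "offer letter",
    present=["compensation", "position details"],
    missing=["an at-will employment clause", "a legal review disclaimer"],
)
```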

---

## When nothing was found

If Phase 2 found no existing document, build from scratch using the phase's reference file
as the full template. No merge question is needed, because there is nothing to merge with.
