# Gotchas

## 1. DocuSign login state

✗ **Bad:** Claude navigates to `https://app.docusign.com` and immediately tries
to upload the offer letter without checking whether the user is logged in.

✓ **Good:** Immediately after navigating to DocuSign, check for a login screen.
If a login prompt appears, pause and ask the user to log in, then wait for
confirmation before continuing.

**Why it matters:** DocuSign silently redirects unauthenticated sessions to a login
screen. If the login check is skipped, the automation tries to click UI elements
that aren't on the page and fails mid-flow with no clear error.
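
A minimal sketch of the check, pause, and re-check loop. The names `ensure_logged_in`,
`login_visible`, `ask_user`, and `max_prompts` are hypothetical: they stand in for
whatever the browser tooling provides and are not DocuSign or Chrome APIs. The
three-prompt limit is also an assumption.

```python
from typing import Callable


def ensure_logged_in(
    login_visible: Callable[[], bool],  # hypothetical: True if a login screen is showing
    ask_user: Callable[[str], None],    # hypothetical: blocks until the user confirms
    max_prompts: int = 3,               # assumption: stop asking after three prompts
) -> bool:
    """Return True only when no login screen is showing."""
    for _ in range(max_prompts):
        if not login_visible():
            return True
        ask_user("DocuSign is asking you to log in. Tell me when you're done.")
    # Check once more, since the user may have logged in after the last prompt.
    return not login_visible()
```

The sketch looks at the page again after each confirmation, because "I'm done" does
not prove the login succeeded. A `False` result means the upload should not start.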

---

## 2. Missing candidate details before entering the browser

✗ **Bad:** Claude reaches Phase 6, opens DocuSign in Chrome, and then asks mid-flow:
"What's the candidate's email address?"

✓ **Good:** If the user chose DocuSign delivery in Phase 1, collect the candidate's
full name and email address before Phase 6 begins, either in Phase 1 or at the
end of Phase 5. Never enter the browser flow without both fields.

**Why it matters:** Pausing an open browser session to collect missing data leaves
the DocuSign flow half finished and confuses the user.
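
One way to express this rule is a preflight check that runs before the browser opens.
This is a sketch: the function name, the `full_name` and `email` keys, and the
`"docusign"` delivery value are assumptions made for illustration.

```python
# Hypothetical keys for the two fields DocuSign delivery needs.
REQUIRED_FOR_DOCUSIGN = ("full_name", "email")


def missing_before_phase_6(delivery: str, candidate: dict) -> list:
    """List the required candidate fields that are absent or blank."""
    if delivery != "docusign":  # assumption: other delivery methods skip this check
        return []
    return [
        field
        for field in REQUIRED_FOR_DOCUSIGN
        # Treat None, "", and whitespace-only values as missing.
        if not (candidate.get(field) or "").strip()
    ]


print(missing_before_phase_6("docusign", {"full_name": "Sam Lee"}))  # ['email']
```

Phase 6 starts only when the returned list is empty. Otherwise, ask for the listed
fields first.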

---

## 3. Re-asking for context the user already provided

✗ **Bad:** The user says "we need to hire a senior PM, fully remote, USD 160–180k"
and Phase 1 asks for role title, location, and compensation anyway.

✓ **Good:** Extract role title, location, and compensation from the message, confirm
them in a single sentence, and ask only for the fields that are genuinely missing.

**Why it matters:** The skill explicitly requires "one focused clarifying question
rather than a long form." Redundant questions break trust and slow the workflow.
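
A minimal sketch of "confirm what is known, ask only for the rest", assuming the
fields have already been extracted from the user's message into a dict. The function
name, the dict keys, and the reply wording are hypothetical.

```python
# Hypothetical keys mapped to the labels shown to the user.
FIELD_LABELS = {
    "role_title": "role title",
    "location": "location",
    "compensation": "compensation",
}


def phase_1_reply(extracted: dict) -> str:
    """Build one confirming sentence plus at most one question."""
    known = [extracted[key] for key in FIELD_LABELS if extracted.get(key)]
    missing = [label for key, label in FIELD_LABELS.items() if not extracted.get(key)]
    parts = []
    if known:
        parts.append(f"Confirming: {', '.join(known)}.")
    if missing:
        # All gaps go into a single question instead of a form.
        parts.append(f"Could you share the following: {', '.join(missing)}?")
    return " ".join(parts)


print(phase_1_reply({"role_title": "senior PM", "location": "fully remote"}))
# Confirming: senior PM, fully remote. Could you share the following: compensation?
```

When all three fields are present, the reply is a confirmation with no question.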

---

## 4. Silently expanding the user's existing format

✗ **Bad:** The user has a 3-section job post on file. Claude produces a 7-section
post based on `job-post-structure.md` without asking.

✓ **Good:** Compare the user's existing format with `job-post-structure.md`, identify
the missing sections, and ask one question: "Your existing JD has X and Y. Want me
to add Z, or keep your current format?"

**Why it matters:** The user's format is the source of truth. Overriding it silently
may conflict with internal HR or legal standards the user hasn't mentioned.
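
The comparison can be sketched as a diff of section names. The function name and the
section names in the example call are hypothetical (they are not taken from
`job-post-structure.md`), and matching on a case-insensitive name is a simplifying
assumption.

```python
from typing import List, Optional


def format_question(user: List[str], reference: List[str]) -> Optional[str]:
    """Return the one question to ask, or None if no reference section is missing."""
    # Assumption: sections match by name, ignoring case and surrounding spaces.
    have = {name.strip().lower() for name in user}
    missing = [name for name in reference if name.strip().lower() not in have]
    if not missing:
        return None
    return (
        f"Your existing JD has {', '.join(user)}. "
        f"Want me to add {', '.join(missing)}, or keep your current format?"
    )


# Hypothetical section names.
print(format_question(["Role", "Requirements"], ["Role", "Requirements", "Benefits"]))
```

The sketch returns a question and never a rewritten post, so the user's format stays
unchanged until they answer. Real posts also need judgment on synonyms, since
"What you'll do" and "Responsibilities" may be the same section.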

---

## 5. Inventing compensation figures

✗ **Bad:** No salary range was provided, so Claude writes "USD 120,000–USD 150,000 DOE"
in the job post or offer letter.

✓ **Good:** If compensation isn't provided, omit the range from the job post entirely.
In the offer letter, use `[ANNUAL SALARY — confirm with HR]` as a bracketed placeholder.

**Why it matters:** Inventing compensation figures creates legal and HR liability.
The skill's instructions are explicit: "Don't invent a range."
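
A minimal sketch of how the two documents treat a missing figure differently. The
function names and the `Compensation:` label are hypothetical; the placeholder text
is the one this gotcha prescribes.

```python
from typing import List, Optional

# \u2014 is the dash character used in the prescribed placeholder.
SALARY_PLACEHOLDER = "[ANNUAL SALARY \u2014 confirm with HR]"


def job_post_pay_lines(provided: Optional[str]) -> List[str]:
    """Job post: emit no compensation line unless the user gave a figure."""
    return [f"Compensation: {provided}"] if provided else []  # hypothetical label


def offer_letter_salary(provided: Optional[str]) -> str:
    """Offer letter: use the user's figure verbatim, else the bracketed placeholder."""
    return provided or SALARY_PLACEHOLDER


print(job_post_pay_lines(None))  # []
```

Neither function has a default number or an estimate, so every figure in the output
traces back to something the user supplied.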
