# Interview Guide Structure

This reference covers how to build the interview guide and scoring rubric.
A good guide reduces bias, improves consistency, and sharpens the debrief,
because every interviewer evaluates against the same criteria in the same way.

---

## Recommended Document Structure

### Section 1: Role Summary
One paragraph. Remind interviewers what role we're hiring for and why.
State which stage of the process this guide covers (phone screen, full loop, etc.).

### Section 2: Interview Stage Map
A simple table showing who interviews the candidate at each stage and which
competencies that stage assesses. This keeps interviewers from asking the same
questions and lets each one bring evidence on a different dimension to the debrief.

| Stage | Interviewer(s) | Competencies Assessed |
|---|---|---|
| Phone screen | Recruiter | Communication, baseline fit |
| Hiring manager interview | Hiring manager | Role-specific scope, leadership |
| Peer interview | Team member | Collaboration, working style |
| Skills/case interview | Senior individual contributor (IC) | Technical depth, problem-solving |
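
When a stage map grows past a few rows, overlaps are easy to miss by eye. Here is a
minimal sketch of an overlap check, assuming the map is kept as a dictionary of
stage to competencies. The names `STAGE_MAP` and `find_overlaps` are hypothetical,
and case-insensitive matching on exact wording is an assumption.

```python
from collections import defaultdict

# Hypothetical encoding of the stage map table: stage -> competencies assessed.
STAGE_MAP = {
    "Phone screen": ["Communication", "baseline fit"],
    "Hiring manager interview": ["Role-specific scope", "leadership"],
    "Peer interview": ["Collaboration", "working style"],
    "Skills/case interview": ["Technical depth", "problem-solving"],
}


def find_overlaps(stage_map):
    """Hypothetical helper: return competencies assigned to more than one stage."""
    stages_by_competency = defaultdict(list)
    for stage, competencies in stage_map.items():
        for competency in competencies:
            # Assumption: names match when they are equal ignoring case.
            stages_by_competency[competency.lower()].append(stage)
    return {c: s for c, s in stages_by_competency.items() if len(s) > 1}


print(find_overlaps(STAGE_MAP))  # {} (no competency appears in two stages)
```

Each competency should be owned by one stage, so treat any result as a prompt to
review the map. If two interviewers would ask the same thing, assign different
angles instead.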

### Section 3: Competency Question Bank
For each competency, include 4–6 behavioral questions and 2–3 follow-up probes.
The format below shows sample question stems and a pool of probes to choose from.

**Format:**

#### [Competency Name]
*What we're evaluating:* [1-sentence description of what good looks like]

**Questions:**
1. Tell me about a time you [specific situation relevant to this competency]...
2. Describe a moment when you had to [challenge]...
3. Walk me through how you [process or decision relevant to the role]...

**Follow-up probes (use any of these to go deeper):**
- What was the outcome?
- What would you do differently?
- Who else was involved and what was your specific role?
- What was the hardest part?

**Typical competency areas to cover (adapt to the role):**
- Communication & stakeholder management
- Problem-solving & analytical thinking
- Ownership & accountability
- Collaboration & influence
- Domain/technical skills
- Adaptability & learning
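
If the question bank is drafted as structured data before being formatted, the
counts for this section (4–6 questions, 2–3 probes per competency) can be checked
mechanically. This is a small sketch under that assumption; the dictionary layout,
the name `check_question_bank`, and the placeholder entries are all hypothetical.

```python
def check_question_bank(bank):
    """Hypothetical helper: list competencies whose counts fall outside the ranges."""
    problems = []
    for competency, entry in bank.items():
        n_questions = len(entry["questions"])
        n_probes = len(entry["probes"])
        if not 4 <= n_questions <= 6:
            problems.append(f"{competency}: {n_questions} questions (want 4-6)")
        if not 2 <= n_probes <= 3:
            problems.append(f"{competency}: {n_probes} probes (want 2-3)")
    return problems


# Assumed layout with placeholder questions; only the counts matter here.
bank = {
    "Ownership & accountability": {
        "questions": ["Q1", "Q2", "Q3"],
        "probes": ["What was the outcome?", "What was the hardest part?"],
    },
}

print(check_question_bank(bank))
# ['Ownership & accountability: 3 questions (want 4-6)']
```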

### Section 4: Scoring Rubric
Score each competency on the 1–5 scale below and define what a 1, a 3, and a 5 look like.
This gives interviewers a shared frame of reference and guards against grade inflation.

| Score | Label | What it means |
|---|---|---|
| 5 | Exceptional | Exceeds bar; would be a top 10% hire for this competency |
| 4 | Strong | Clearly meets bar; evidence is specific and compelling |
| 3 | Meets bar | Adequate evidence; some gaps but nothing disqualifying |
| 2 | Below bar | Gaps are significant; would need close management in this area |
| 1 | Does not meet bar | Clear deficiency; would be a blocker for this role |

Write out the 1/3/5 behavioral anchors for each competency so interviewers
score against observable behavior instead of gut feel.

**Example (Ownership & Accountability):**
- **5:** Proactively identified a problem no one asked them to solve; drove it
  to resolution and documented learnings for the team.
- **3:** Followed through on assigned work reliably; flagged risks early but
  didn't typically expand scope independently.
- **1:** Waited for direction; examples were vague about their personal
  contribution vs. the team's contribution.

### Section 5: Debrief Guide
A short set of instructions for running the post-interview debrief:
- Have each interviewer submit scores independently before discussion begins, so
  no one anchors on another interviewer's opinion
- Focus debrief time on competencies where scores diverged
- Identify any disqualifying signals separately from the overall score
- Frame the decision as "Would we be excited to have this person on the team?",
  not just "Did they clear the bar?"
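
The steps above can be sketched as a small agenda builder that ranks competencies
by score spread and lists disqualifying signals separately. It assumes scores are
collected per competency and per interviewer, that a spread of 2 or more points
counts as diverged, and that a score of 1 (a blocker in the rubric) is the
disqualifying signal. The name `debrief_agenda` and the sample scores are hypothetical.

```python
def debrief_agenda(scores, min_spread=2, blocker_score=1):
    """Hypothetical helper: return (diverged competencies, blocker competencies).

    scores maps competency -> {interviewer: score on the 1-5 scale}.
    """
    # Spread is the gap between the highest and lowest score given.
    spreads = {c: max(s.values()) - min(s.values()) for c, s in scores.items()}
    # Assumption: a spread of min_spread or more deserves discussion; widest first.
    diverged = sorted(
        (c for c, spread in spreads.items() if spread >= min_spread),
        key=lambda c: spreads[c],
        reverse=True,
    )
    # Blockers are listed on their own so an average cannot hide them.
    blockers = [c for c, s in scores.items() if min(s.values()) <= blocker_score]
    return diverged, blockers


# Made-up scores for illustration only.
scores = {
    "Communication": {"A": 4, "B": 4},
    "Ownership": {"A": 5, "B": 2},
    "Technical depth": {"A": 1, "B": 3},
}

diverged, blockers = debrief_agenda(scores)
print(diverged)  # ['Ownership', 'Technical depth']
print(blockers)  # ['Technical depth']
```

A competency scored by only one interviewer has a spread of 0, so it never appears
as diverged, though it can still be flagged as a blocker.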

---

## Question Writing Tips

- Behavioral questions ("Tell me about a time...") surface real evidence, not hypotheticals
- Situational questions ("What would you do if...") are fine for roles where
  the candidate has no prior experience in that specific domain
- Avoid leading questions ("We value collaboration — how collaborative are you?")
- One question at a time — don't bundle two questions into one
