# Job Post Structure Guide

Use this structure for every job post. The goal is a posting that attracts strong,
self-aware candidates, not one that merely checks an HR box.

---

## Recommended Structure

### 1. Opening Hook (2–3 sentences)
Lead with the *why*: why this role exists, what problem it solves, or what
stage the company is at. This is what makes a candidate stop scrolling.

> Bad: "We are looking for an experienced marketing manager."
>
> Good: "We're doubling our go-to-market team this year and need someone to own
> how we show up in enterprise accounts, from first touch through renewal."

### 2. About the Company (3–4 sentences)
Brief, honest, specific. What does the company do, who does it serve, and why
does that matter? Avoid buzzwords. If the company has a notable proof point (funding,
growth rate, customer names), one sentence about it here earns trust.

### 3. About the Role (1 paragraph)
Describe what success in this role looks like 12 months in. What will this person
have built, shipped, or changed? This grounds the responsibilities that follow.

### 4. What You'll Do (bulleted list, 4–7 items)
Start each bullet with an action verb and describe what the person will *own*, not
what they'll *help with*. Avoid laundry lists: prioritize the 4–7 things that
matter most.

### 5. What We're Looking For (2 subsections)
**Required:**
- Keep this tight. Each line is a filter. Ask: "Would we reject a strong candidate
  who didn't have this?" If not, move it to Preferred.
- Use "experience with" rather than "expertise in" where possible; it's less
  intimidating and still accurate.

**Preferred (nice to have):**
- Skills or experience that would make a candidate exceptional but whose absence
  isn't a dealbreaker.

### 6. Compensation + Benefits (if provided)
List the salary range, equity if applicable, and 3–5 standout benefits. If the user
doesn't provide compensation details, omit this section entirely. Don't invent a range.

### 7. How to Apply
One clear sentence. Link or email. No hoops.

---

## Writing Principles

**Inclusive language checklist:**
- Avoid "rockstar", "ninja", "guru", "hustle culture" signals
- Avoid unnecessary degree requirements if experience is a valid substitute
- Avoid gendered language
- Aim for a Flesch-Kincaid grade level of 10–12
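
The word list and the reading-level target can be checked mechanically; degree
requirements and gendered language still need a human read. Here is a minimal sketch
using the standard Flesch-Kincaid grade formula. The function names are hypothetical,
and the vowel-group syllable counter is an assumed approximation, so treat the grade
as a rough estimate.

```python
import re

# Terms taken from the checklist; extend as needed.
FLAGGED_TERMS = ["rockstar", "ninja", "guru", "hustle culture"]


def flagged_terms(text: str) -> list:
    """Hypothetical helper: return checklist terms found as whole words."""
    lowered = text.lower()
    return [t for t in FLAGGED_TERMS if re.search(rf"\b{re.escape(t)}\b", lowered)]


def count_syllables(word: str) -> int:
    """Assumption: one syllable per vowel group, minus a silent final 'e'."""
    word = word.lower()
    count = len(re.findall(r"[aeiouy]+", word))
    if word.endswith("e") and not word.endswith("le") and count > 1:
        count -= 1
    return max(count, 1)


def fk_grade(text: str) -> float:
    """Hypothetical helper: estimate the Flesch-Kincaid grade level."""
    words = re.findall(r"[A-Za-z']+", text)
    if not words:
        raise ValueError("text contains no words")
    # Assumption: each run of ., !, or ? ends one sentence.
    sentences = max(len(re.findall(r"[.!?]+", text)), 1)
    syllables = sum(count_syllables(w) for w in words)
    # Grade = 0.39 * (words per sentence) + 11.8 * (syllables per word) - 15.59
    return 0.39 * len(words) / sentences + 11.8 * syllables / len(words) - 15.59


print(flagged_terms("We need a marketing ninja."))  # ['ninja']
```

Bullets without closing punctuation get counted as one long sentence, which inflates
the grade, so the estimate is likely more useful on the paragraph sections of a post.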

**Length:** 400–700 words is the sweet spot. Under 300 feels thin; over 900 loses candidates.
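
These thresholds can be sketched as a quick check on a draft. The function name is
hypothetical, splitting on whitespace is an assumed way to count words, and the
"borderline" label for the ranges between the thresholds is also an assumption.

```python
def length_verdict(text: str) -> str:
    """Hypothetical helper: classify a draft by word count."""
    n = len(text.split())  # Assumption: whitespace-separated tokens count as words.
    if n < 300:
        return "thin"
    if n > 900:
        return "too long"
    if 400 <= n <= 700:
        return "on target"
    # Assumption: 300-399 and 701-900 words are neither ideal nor ruled out.
    return "borderline"


print(length_verdict("word " * 550))  # on target
```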

**Tone:** Match the company's voice. A startup sounds different from a regulated enterprise.
Infer the voice from any existing materials you've found, or ask the user if unsure.
