# Offer Letter Template

Use this as the base template for the offer letter .docx file.
Replace all `[BRACKETED FIELDS]` with actual values or leave them as placeholders
for the user to fill in. Clearly mark every placeholder left in the letter so it's
obvious what still needs to be completed before sending.
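
The fill-and-mark step can be sketched as below. This is a minimal sketch, assuming
the letter is available as plain text before it is written to .docx. The
`fill_offer` and `field_name` helpers, the `TODO` marker, and the sample values are
hypothetical names chosen for illustration, not part of any existing tool.

```python
import re

# Assumption: a placeholder is any innermost [...] span. <...> spans are matched
# too, in case that style slips into a draft. Both may span line breaks.
PLACEHOLDER = re.compile(r"\[([^\[\]]+)\]|<([^<>]+)>")


def field_name(match):
    """Hypothetical helper: placeholder text with whitespace collapsed."""
    return " ".join((match.group(1) or match.group(2)).split())


def fill_offer(template, values):
    """Hypothetical helper: return (marked_text, unfilled_field_names)."""
    # Substitute known fields and leave unknown ones untouched.
    filled = PLACEHOLDER.sub(
        lambda m: values.get(field_name(m), m.group(0)), template
    )
    # Scan after filling, so an outer bracket whose inner field was just
    # filled is still reported.
    unfilled = [field_name(m) for m in PLACEHOLDER.finditer(filled)]
    # Prefix whatever remains with a visible marker (assumed: "TODO").
    marked = PLACEHOLDER.sub(lambda m: "TODO " + m.group(0), filled)
    return marked, unfilled


draft = "Dear [CANDIDATE FIRST NAME], you start on [PROPOSED START DATE]."
letter, missing = fill_offer(draft, {"CANDIDATE FIRST NAME": "Sam"})
print(letter)   # Dear Sam, you start on TODO [PROPOSED START DATE].
print(missing)  # ['PROPOSED START DATE']
```

An empty `missing` list only shows that no bracketed text remains. Choices such as
keeping or deleting an optional section still need a person to decide.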

> ⚠️ Legal reminder: This template requires review by qualified legal counsel
> before use. Employment law varies by jurisdiction. The default clauses below
> (at-will employment, FLSA exempt status, 401(k)) are US terms; outside the
> US they are placeholders for the equivalent local terms, not defaults.

---

## Template

---

[COMPANY LETTERHEAD / LOGO]

[DATE]

[CANDIDATE FULL NAME]
[CANDIDATE ADDRESS LINE 1]
[CANDIDATE ADDRESS LINE 2]
[CITY, STATE, ZIP]

Dear [CANDIDATE FIRST NAME],

We are thrilled to offer you the position of **[JOB TITLE]** at [COMPANY NAME].
We were genuinely impressed by [a brief, specific, warm note about the candidate,
e.g., "your approach to the product design challenge and your thoughtful questions
about the team's roadmap"], and we believe you will be an outstanding addition to
our team.

**Position Details**

| | |
|---|---|
| Position Title | [JOB TITLE] |
| Department | [DEPARTMENT] |
| Reports To | [MANAGER NAME], [MANAGER TITLE] |
| Employment Type | [Full-Time / Part-Time] |
| FLSA Status | [Exempt / Non-Exempt] |
| Start Date | [PROPOSED START DATE] |
| Work Location | [OFFICE ADDRESS / Remote / Hybrid — specify days on-site if applicable] |

**Compensation**

Your starting base salary will be **[ANNUAL SALARY OR HOURLY RATE]**,
paid [bi-weekly / semi-monthly / monthly] in accordance with [COMPANY NAME]'s
standard payroll schedule.

[IF APPLICABLE — EQUITY]
You will be eligible to receive a grant of **<NUMBER> <shares or options>** of
<COMPANY NAME> [common stock / stock options] at the fair market value on the
date of grant, subject to approval by the Board of Directors and the terms of
the company's equity incentive plan. Your grant will vest over [VESTING SCHEDULE,
e.g., "four years with a one-year cliff"].

[IF APPLICABLE — BONUS]
You will be eligible to participate in <COMPANY NAME>'s annual bonus program,
with a target bonus of **<BONUS AMOUNT OR %>** of your base salary, subject to
company and individual performance.

[IF APPLICABLE — BENEFITS. Delete this whole section when the employer has
named no benefits program. Many small businesses have none, and an
unedited paragraph promising one is a promise the owner did not make.]

**Benefits**

You will be eligible to participate in [COMPANY NAME]'s benefits program,
which includes [list 3–5 key benefits, e.g., medical/dental/vision insurance,
401(k) with employer match, paid parental leave]. Full details will be
provided during your onboarding.

**Conditions of Employment**

This offer is contingent upon:
- [Successful completion of a background check — delete if not applicable]
- [Satisfactory reference checks — delete if not applicable]
- [Verification of your legal right to work in [COUNTRY/JURISDICTION]]
- Your execution of [COMPANY NAME]'s standard Confidentiality and Intellectual
  Property Agreement ([enclosed / provided separately])

**Employment At-Will**

[Include or delete depending on jurisdiction and employment type]
Your employment with [COMPANY NAME] is at-will, meaning either you or the
company may terminate the employment relationship at any time, with or without
cause or advance notice.

**Acceptance**

To accept this offer, please sign and return this letter by **[OFFER EXPIRATION DATE]**.
We've enclosed a copy for your records.

[DOCUSIGN ENVELOPE LINK — paste here before sending]

We are excited about the prospect of you joining [COMPANY NAME] and look forward
to welcoming you to the team. Please don't hesitate to reach out to [HR CONTACT NAME]
at [HR CONTACT EMAIL] if you have any questions.

Sincerely,

[HIRING MANAGER NAME]
[HIRING MANAGER TITLE]
[COMPANY NAME]
[DATE]

---

**Acceptance:**

I, [CANDIDATE FULL NAME], accept the offer of employment described in this letter
under the terms and conditions stated above.

Signature: _______________________________ Date: _______________

[CANDIDATE FULL NAME] (printed)

---

*⚠️ This template requires legal review before use in any employment context.
Compensation ranges, equity terms, and at-will provisions vary by jurisdiction
and should be reviewed by qualified legal counsel.*

---

## Field Reference

| Field | Description |
|---|---|
| [COMPANY LETTERHEAD / LOGO] | Replace with actual letterhead or remove |
| [DATE] | Date the letter is signed/sent |
| [CANDIDATE FULL NAME] | Full legal name |
| [JOB TITLE] | Exact title as posted |
| [DEPARTMENT] | Team or business unit |
| [MANAGER NAME / TITLE] | Direct manager |
| [PROPOSED START DATE] | Target start date |
| [ANNUAL SALARY OR HOURLY RATE] | Confirmed compensation; verify with HR |
| [EQUITY FIELDS] | Delete entire section if no equity |
| [BONUS FIELDS] | Delete entire section if no bonus |
| [BENEFITS FIELDS] | Delete entire section if no benefits program |
| [OFFER EXPIRATION DATE] | Typically 3–5 business days after the letter is sent |
| [HR CONTACT NAME / EMAIL] | Person the candidate should contact with questions |
| [DOCUSIGN ENVELOPE LINK] | Paste after uploading the .docx to DocuSign |
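
The 3–5 business-day window for the offer expiration date can be computed roughly
as below. This is a minimal sketch, assuming a Monday-to-Friday work week and that
counting starts the day after the letter is sent. The `offer_expiration` function,
its `holidays` parameter, and the sample dates are hypothetical.

```python
from datetime import date, timedelta


def offer_expiration(sent, business_days=5, holidays=frozenset()):
    """Hypothetical helper: date that falls `business_days` after `sent`."""
    if business_days < 1:
        raise ValueError("business_days must be at least 1")
    current = sent
    remaining = business_days
    while remaining > 0:
        # Assumption: the send date itself does not count.
        current += timedelta(days=1)
        # Assumption: weekday() 0-4 (Monday to Friday) are working days.
        if current.weekday() < 5 and current not in holidays:
            remaining -= 1
    return current


sent_on = date(2025, 1, 2)  # a Thursday
print(offer_expiration(sent_on, 3))  # 2025-01-07
print(offer_expiration(sent_on, 5))  # 2025-01-09
```

Holidays are passed in rather than built in because they differ by jurisdiction
and by employer.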
