# Role Intake

This file lists everything Phase 1 needs to collect before any research or writing starts.

Ask for whatever is genuinely missing in one grouped message rather than one question
at a time. If the user has already provided most of these fields (including a stated
preference like "send it to DocuSign"), extract the answers and confirm them rather than
asking again.

**Never guess at a field to avoid asking.** A wrong assumption about compensation or
credentials costs more than a question.

---

## Fields

| Field | What to get |
|---|---|
| Role title | The exact title they want to post |
| Team and function | Who this person reports to and works with |
| Key responsibilities | Three to five things this person will own day to day |
| Must-have qualifications | Hard requirements: years of experience, specific skills, credentials |
| Nice-to-have qualifications | Preferred but not required |
| Location and remote policy | On-site, hybrid, or fully remote; location where it matters |
| Compensation range | The salary band if they have one. Flag that it needs HR or legal sign-off |
| Existing JD or template | Ask whether a prior version sits in Google Drive or M365, or on their Desktop |
| Offer delivery preference | See below |
| Interview process | See below |
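
A minimal sketch of the "one grouped message" rule applied to this table. The dictionary
keys, function names, and message wording are hypothetical, as is the convention that an
absent key or `None` means the user has not answered yet.

```python
from typing import Optional

# Hypothetical keys, one per row of the fields table, in table order.
FIELDS = {
    "role_title": "Role title",
    "team": "Team and function",
    "responsibilities": "Key responsibilities",
    "must_have": "Must-have qualifications",
    "nice_to_have": "Nice-to-have qualifications",
    "location": "Location and remote policy",
    "compensation": "Compensation range",
    "existing_jd": "Existing JD or template",
    "offer_delivery": "Offer delivery preference",
    "interview_process": "Interview process",
}


def missing_fields(intake: dict) -> list:
    """Return the labels of unanswered fields, in table order."""
    # Assumption: only an absent key or None counts as unanswered, so an
    # explicit answer such as "no band yet" is not asked about again.
    return [label for key, label in FIELDS.items() if intake.get(key) is None]


def grouped_question(intake: dict) -> Optional[str]:
    """Build one message covering every gap, or None if nothing is missing."""
    missing = missing_fields(intake)
    if not missing:
        return None
    bullets = "\n".join(f"- {label}" for label in missing)
    return f"Before I start, could you fill in:\n{bullets}"
```

The sketch never supplies a default value: a gap turns into a question, not a guess.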

---

## Offer delivery preference

Capture this in Phase 1 so the right Phase 5 and 6 path is clear before any writing starts.

- **Send via DocuSign:** the skill opens DocuSign in Chrome, uploads the letter, sets up
  the envelope, and saves a draft for review before sending.
- **Word doc only:** the skill saves the offer letter as a `.docx` and stops. The user
  handles routing themselves.
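
The two paths can be sketched as a simple branch. The enum, its values, and the function
name are hypothetical; the step strings only restate the options above and do not drive
DocuSign or Chrome.

```python
from enum import Enum
from typing import Optional


class Delivery(Enum):
    """Hypothetical labels for the two delivery options."""
    DOCUSIGN = "docusign"
    WORD_ONLY = "word_only"


def delivery_steps(preference: Optional[Delivery]) -> list:
    """Return the planned steps for the chosen path (descriptions only)."""
    if preference is None:
        # An unknown preference is raised as a question rather than guessed.
        raise ValueError("Ask the user for an offer delivery preference")
    if preference is Delivery.DOCUSIGN:
        # The planned steps end at a saved draft for review.
        return [
            "open DocuSign in Chrome",
            "upload the letter",
            "set up the envelope",
            "save a draft for review",
        ]
    # Word doc only: save the file and stop; the user handles routing.
    return ["save the offer letter as a .docx"]
```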

---

## Interview process

This field is critical because the interview guide is organized by stage, and each stage
gets its own question set. Ask:

- How many rounds or stages are there?
- Who conducts each stage? For example: recruiter, hiring manager, peer, skip-level, or panel.
- What is each stage meant to assess? For example: culture fit, technical depth, or
  cross-functional collaboration.
- Is there a take-home exercise or work sample at any stage?

If the user does not know yet, suggest a sensible default based on role level and company
size, then confirm before proceeding.
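
One way to hold the answers is a record per stage, so the interview guide can be built
stage by stage. A minimal sketch, assuming the hypothetical names `Stage` and
`open_questions`, and assuming `None` marks an answer still to collect.

```python
from dataclasses import dataclass
from typing import Optional


@dataclass
class Stage:
    """Hypothetical record for one interview stage; None means unanswered."""
    name: str
    interviewer: Optional[str] = None
    focus: Optional[str] = None
    has_work_sample: Optional[bool] = None


def open_questions(stages: list) -> list:
    """List the interview-process questions that still need an answer."""
    if not stages:
        # No stages recorded yet, so start with the number of rounds.
        return ["How many rounds or stages are there?"]
    questions = []
    for stage in stages:
        if stage.interviewer is None:
            questions.append(f"Who conducts {stage.name}?")
        if stage.focus is None:
            questions.append(f"What is {stage.name} meant to assess?")
        # False is a real answer ("no work sample"), so test for None only.
        if stage.has_work_sample is None:
            questions.append(f"Does {stage.name} include a work sample?")
    return questions
```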

### Default for a business under roughly 25 people

There is no recruiter and no skip-level. Default to two owner-run stages plus a work
sample:

1. A 20-minute screening call
2. A working interview
3. A short final talk on terms and start date

### Default for a mid-senior individual-contributor role at a larger company

| Stage | Interviewer | Focus |
|---|---|---|
| Phone screen | Recruiter | Communication, baseline fit, logistics |
| Hiring manager interview | Hiring manager | Scope, ownership, role-specific depth |
| Peer interview | Team member | Collaboration, working style |
| Skills or case exercise | Senior IC | Relevant technical or domain depth |
| Final or culture interview | Skip-level or exec | Values, long-term trajectory |
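
Choosing between the two defaults can be sketched as follows. The function name and the
`"mid-senior-ic"` label are hypothetical, and a hard cutoff at 25 stands in for "roughly
25 people".

```python
from typing import Optional

SMALL_BUSINESS = [
    "20-minute screening call",
    "Working interview",
    "Final talk on terms and start date",
]

MID_SENIOR_IC = [
    "Phone screen",
    "Hiring manager interview",
    "Peer interview",
    "Skills or case exercise",
    "Final or culture interview",
]


def suggest_stages(headcount: int, role_level: str) -> Optional[list]:
    """Suggest default stages; the user still confirms before proceeding."""
    # Assumption: a strict cutoff of 25 approximates "under roughly 25 people".
    if headcount < 25:
        return list(SMALL_BUSINESS)
    # Hypothetical label for a mid-senior individual-contributor role.
    if role_level == "mid-senior-ic":
        return list(MID_SENIOR_IC)
    # Neither listed default covers this case.
    return None
```

A `None` result means neither listed default applies, so any suggestion has to be worked
out from role level and company size and then confirmed with the user.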
