# Gotchas

Failure modes that produce a list nobody calls, or worse, one that damages the owner.

---

## Gotcha: asking the owner to describe their ideal customer

**Why it matters:** Owners describe who they wish they sold to. The data describes who actually pays. The two rarely match, and the gap between them is usually the whole insight.

### Bad

```
Claude: "Who's your ideal customer?"
Owner:  "Mid-size commercial clients, really anyone who values quality."
```

That produces a search with no usable filters.

### Good

```
Claude: [reads 340 customers from QuickBooks, ranks by value, compares quartiles]
        "Your best customers are commercial property managers with 3 to 15
        buildings inside 25 miles, who came by referral. Your worst are
        residential emergency calls from search ads. Does that match?"
Owner:  "Yes — but over 15 buildings they go to the big regional firms."
```

The owner's job is to correct the profile, not to invent it.
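
A minimal sketch of the rank-and-compare step, assuming customers have already been exported as plain records. The field names (`value`, `segment`, `source`), the helper `compare_quartiles`, and the sample rows are hypothetical, not a QuickBooks schema.

```python
from collections import Counter


def compare_quartiles(customers, attribute):
    """Return the most common `attribute` among the top and bottom value quartiles."""
    # Assumption: each record has a hypothetical numeric "value" field.
    ranked = sorted(customers, key=lambda c: c["value"], reverse=True)
    size = max(1, len(ranked) // 4)  # at least one record per group
    top, bottom = ranked[:size], ranked[-size:]

    def most_common(group):
        return Counter(c[attribute] for c in group).most_common(1)[0][0]

    return {"best": most_common(top), "worst": most_common(bottom)}


# Placeholder rows for illustration only.
customers = [
    {"value": 9000, "segment": "property manager", "source": "referral"},
    {"value": 8200, "segment": "property manager", "source": "referral"},
    {"value": 4100, "segment": "retail", "source": "referral"},
    {"value": 3500, "segment": "retail", "source": "search ad"},
    {"value": 2000, "segment": "restaurant", "source": "referral"},
    {"value": 1200, "segment": "restaurant", "source": "search ad"},
    {"value": 300, "segment": "residential emergency", "source": "search ad"},
    {"value": 250, "segment": "residential emergency", "source": "search ad"},
]

profile = {a: compare_quartiles(customers, a) for a in ("segment", "source")}
print(profile["source"])  # {'best': 'referral', 'worst': 'search ad'}
```

The result is a draft to read back to the owner, not a finished profile.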

---

## Gotcha: the five-hundred-row list

**Why it matters:** A huge list transfers the qualification work back to the owner, which is the work they were trying to hand off. They open it, cannot tell where to start, and never open it again.

### Bad

Scrape every company in the category within 50 miles. Deliver 512 rows.

### Good

Deliver forty to sixty rows, each with a reason to call, sorted by score. Say what was cut and why:

```
47 companies met the bar; 61 more were found and cut for weak fit.
```
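
One way to filter, sort, cap, and report in a single step, sketched under assumptions: the `score` and `reason` fields, the `build_list` helper, and the score threshold are hypothetical, and a row with no reason to call is counted as weak fit.

```python
def build_list(candidates, min_score, max_rows=60):
    """Return the rows to deliver and a one-line summary of what was cut."""
    # Assumption: "score" and "reason" are hypothetical field names.
    qualified = [c for c in candidates if c["score"] >= min_score and c["reason"]]
    qualified.sort(key=lambda c: c["score"], reverse=True)  # best rows first

    weak = len(candidates) - len(qualified)
    summary = (
        f"{len(qualified)} companies met the bar; "
        f"{weak} more were found and cut for weak fit."
    )
    # Qualified rows dropped by the cap are reported too, not hidden.
    if len(qualified) > max_rows:
        summary += f" Showing the top {max_rows}."
    return qualified[:max_rows], summary


# Placeholder candidates with scores 0 through 107.
candidates = [
    {"name": f"Company {i}", "score": i, "reason": "fits profile"}
    for i in range(108)
]
rows, summary = build_list(candidates, min_score=61)
print(summary)  # 47 companies met the bar; 61 more were found and cut for weak fit.
```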

---

## Gotcha: a fabricated email address

**Why it matters:** This is the most damaging failure in the skill. Guessed addresses often bounce, and sending to them at volume can get the owner's sending domain flagged as a spam source. That hurts delivery of their real customer email for months, and they will not connect the problem to a prospect list from six weeks ago.

### Bad

```
Contact: dana.whitfield@ridgelinepg.com
```

Constructed from a naming pattern and presented as fact.

### Good

```
Contact:    Dana Whitfield, Facilities Director
Route:      dana.whitfield@ridgelinepg.com
Confidence: inferred (pattern-matched from two other addresses at this
            company, not verified)
```

The downstream outreach step treats inferred addresses differently from verified ones. It can only do that if the confidence level is honest.
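
A minimal sketch of making confidence a required field, so an address cannot be recorded without saying how it was obtained. The `Contact` fields and the helper are this example's own.

```python
from dataclasses import dataclass
from enum import Enum


class Confidence(Enum):
    VERIFIED = "verified"
    INFERRED = "inferred"


@dataclass(frozen=True)
class Contact:
    name: str
    route: str
    confidence: Confidence  # no default, so the caller must state it
    basis: str              # how the address was obtained


def split_for_outreach(contacts):
    """Separate verified contacts from inferred ones."""
    verified = [c for c in contacts if c.confidence is Confidence.VERIFIED]
    inferred = [c for c in contacts if c.confidence is Confidence.INFERRED]
    return verified, inferred


contacts = [
    Contact("Dana Whitfield", "dana.whitfield@ridgelinepg.com",
            Confidence.INFERRED, "pattern-matched from two other addresses"),
    # Placeholder contact for illustration.
    Contact("Front desk", "info@example.com",
            Confidence.VERIFIED, "published on the company site"),
]
verified, inferred = split_for_outreach(contacts)
print([c.name for c in inferred])  # ['Dana Whitfield']
```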

---

## Gotcha: an invented buying signal

**Why it matters:** The owner opens the call with the signal. If it is wrong, the call ends immediately and they stop trusting every row on the list.

### Bad

```
Why now: Likely expanding based on industry trends
```

That is a guess wearing the costume of a fact.

### Good

```
Why now: Filed a permit for a 7th building on Mar 14 (county records)
```

Or, honestly:

```
Why now: No specific trigger found — strong fit, cold approach
```

A row with no signal is fine. A row with a fictional one is not.
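
The rule can be sketched as a formatter that prints a signal only when it comes with a date and a source. The `why_now` helper and its parameters are hypothetical.

```python
NO_SIGNAL = "Why now: No specific trigger found; strong fit, cold approach"


def why_now(event=None, when=None, source=None):
    """Format a signal only if event, date, and source are all present."""
    # Assumption: a signal without a date and a citable source counts as a guess.
    if event and when and source:
        return f"Why now: {event} on {when} ({source})"
    return NO_SIGNAL


sourced = why_now("Filed a permit for a 7th building", "Mar 14", "county records")
guessed = why_now("Likely expanding based on industry trends")
print(sourced)  # Why now: Filed a permit for a 7th building on Mar 14 (county records)
print(guessed)  # Why now: No specific trigger found; strong fit, cold approach
```

This only enforces that a source is named. Someone still has to confirm the source says what the row claims.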

---

## Gotcha: writing to the CRM without approval

**Why it matters:** A bulk import of 47 companies and 39 contacts into a live CRM takes hours to unwind if the owner did not want it, and there is no undo button they can reach.

### Bad

Create the records, then mention it.

### Good

State exactly what will be created, including the tag, and confirm that no existing records will change. Wait for a yes before writing anything.
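
A minimal sketch of an approval gate. The `ask` and `create` callbacks stand in for the owner prompt and the CRM write; they, the tag name, and matching existing records by `name` are hypothetical, not a real CRM API.

```python
def import_if_approved(companies, contacts, tag, existing, ask, create):
    """Preview the import, then write only after an explicit yes. Return the count."""
    # Assumption: matching on "name" is enough to spot existing records.
    new_companies = [c for c in companies if c["name"] not in existing]
    new_contacts = [c for c in contacts if c["name"] not in existing]

    preview = (
        f"Will create {len(new_companies)} companies and {len(new_contacts)} "
        f"contacts, tagged '{tag}'. No existing records will change. Proceed?"
    )
    # Anything other than "yes" counts as a no.
    if ask(preview).strip().lower() != "yes":
        return 0

    for record in new_companies + new_contacts:
        create({**record, "tag": tag})
    return len(new_companies) + len(new_contacts)


# Placeholder records; `created` stands in for the CRM.
companies = [{"name": f"Company {i}"} for i in range(47)]
contacts = [{"name": f"Contact {i}"} for i in range(39)]
created = []
count = import_if_approved(companies, contacts, "lead-finder", set(),
                           ask=lambda message: "not yet", create=created.append)
print(count, len(created))  # 0 0
```

Skipping names already in the CRM is what keeps the "no existing records will change" promise true.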

---

## Gotcha: dead companies on the list

**Why it matters:** Directories go stale. After three dead numbers in a row, the owner abandons the list, regardless of how good rows 4 through 47 are.

### Bad

Take the association roster at face value.

### Good

Confirm each company still exists and still looks active before it goes on the list. The check is quick, and it protects the first ten rows, the only ones that get a chance to earn trust.
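
One possible reading of "still looks active", sketched under assumptions: a company passes only if something other than the directory shows recent activity. The `evidence` field, the `looks_active` helper, the one-year window, and the sample rows are all hypothetical.

```python
from datetime import date, timedelta


def looks_active(company, today, max_age_days=365):
    """Return True if a non-directory source shows activity inside the window."""
    # Assumption: one year is a reasonable window; tune it per industry.
    cutoff = today - timedelta(days=max_age_days)
    # The directory listing is the claim being checked, so it does not count.
    return any(
        source != "directory" and seen >= cutoff
        for source, seen in company["evidence"]
    )


# Placeholder roster: each evidence item is (source, date last seen).
roster = [
    {"name": "A", "evidence": [("directory", date(2025, 1, 10)),
                               ("permit filing", date(2025, 3, 14))]},
    {"name": "B", "evidence": [("directory", date(2025, 1, 10))]},
    {"name": "C", "evidence": [("review site", date(2022, 5, 2))]},
]
active = [c["name"] for c in roster if looks_active(c, today=date(2025, 6, 1))]
print(active)  # ['A']
```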

---

## Gotcha: treating missing Apollo as a blocker

**Why it matters:** Most owners in this segment have no data provider connected and never will. If the skill stalls without one, it does not work for the majority of its audience.

### Bad

```
"I need Apollo connected to build a prospect list."
```

### Good

```
"Apollo isn't connected, so I'll build this from public sources — permit
filings, the property association roster, and review sites. Expect a shorter
list than a data provider would give, but every row will be one I actually
checked."
```

Web-sourced lists are often better per row, because each row was checked on the way in. Say that plainly rather than apologizing for the missing provider.
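
A minimal sketch of the fallback. The `choose_sources` helper and the `"apollo"` and `"clay"` keys are this example's own; the point is that a missing provider still returns a usable plan and does not stop the skill.

```python
PUBLIC_SOURCES = ["permit filings", "property association roster", "review sites"]


def choose_sources(connected):
    """Return (sources, note to the owner) whether or not a provider is connected."""
    # `connected` is a set of lowercase tool names.
    providers = [p for p in ("apollo", "clay") if p in connected]
    if len(providers) == 2:
        return providers, (
            "Apollo and Clay are both connected. "
            "Which one do you want to spend credits in for this run?"
        )
    if providers:
        return providers, f"Building this from {providers[0].title()}."
    # No provider: fall back to public sources and set expectations up front.
    note = (
        "Apollo isn't connected, so I'll build this from public sources. "
        "Expect a shorter list than a data provider would give."
    )
    return list(PUBLIC_SOURCES), note


sources, note = choose_sources({"quickbooks"})
print(sources)  # ['permit filings', 'property association roster', 'review sites']
```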
