# Deriving the Ideal Customer Profile

The profile comes from customers who already pay, not from the owner's description. Owners describe aspiration; the data describes reality, and the two usually differ in a way that changes whom you target.

---

## The method

**1. Pull every customer with revenue attached.**

From QuickBooks: customer name, total revenue, first invoice date, average days to pay. From HubSpot: industry, size, source, deal cycle length. From an uploaded CSV: whatever columns exist.
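
When billing and CRM data arrive as two separate exports, they have to be joined before anything can be ranked. A minimal sketch, assuming both are CSV text: the column names, the helper names, and the sample rows are hypothetical, not the real QuickBooks or HubSpot export format.

```python
import csv
import io
from datetime import date


def normalize(name):
    """Lowercase and collapse whitespace so names match across exports."""
    return " ".join(name.lower().split())


def merge_exports(billing_csv, crm_csv):
    """Attach CRM fields to each billing row. Column names are assumptions."""
    crm = {normalize(r["company"]): r for r in csv.DictReader(io.StringIO(crm_csv))}
    merged = []
    for row in csv.DictReader(io.StringIO(billing_csv)):
        # Customers missing from the CRM are kept, with None for CRM fields.
        extra = crm.get(normalize(row["customer"]), {})
        merged.append({
            "customer": row["customer"],
            "revenue": float(row["revenue"]),
            "first_invoice": date.fromisoformat(row["first_invoice"]),
            "avg_days_to_pay": float(row["avg_days_to_pay"]),
            "industry": extra.get("industry"),
            "source": extra.get("source"),
        })
    return merged


# Made-up rows for illustration only.
billing = (
    "customer,revenue,first_invoice,avg_days_to_pay\n"
    "Acme  Property,22000,2021-03-01,12\n"
    "Oak Street Home,900,2024-07-15,45\n"
)
crm = "company,industry,source\nacme property,property management,referral\n"

customers = merge_exports(billing, crm)
```

The billing export drives the join because revenue is the required field: a paying customer with no CRM record still belongs in the ranking. Name matching this simple will miss variants such as "Inc." suffixes, so check the unmatched rows by eye.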

**2. Rank by value, not by revenue alone.**

A customer worth having is one that pays well, pays on time, and stays. Rank on all three:

```
value = total revenue x tenure in years, discounted for slow payment
```

A USD 40,000 customer who took 70 days to pay and left after a year is not better than a USD 22,000 customer in year four who pays in 12 days.
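
The formula leaves the slow-payment discount open, so here is one possible way to fill it in, applied to those two customers. The function name, the 30-day terms, the shape of the discount, and counting "year four" as four years of tenure are all assumptions.

```python
def customer_value(total_revenue, tenure_years, avg_days_to_pay, terms_days=30):
    """Revenue x tenure, discounted for slow payment.

    Assumption: no discount within terms_days (hypothetical, 30 by default);
    beyond that, value scales by terms_days / avg_days_to_pay.
    """
    # max(..., 1) avoids dividing by zero for customers who pay on the spot.
    discount = min(1.0, terms_days / max(avg_days_to_pay, 1))
    return total_revenue * tenure_years * discount


slow_and_gone = customer_value(40_000, 1, 70)
steady = customer_value(22_000, 4, 12)
print(round(slow_and_gone), round(steady))  # 17143 88000
```

Total revenue already grows with tenure, so multiplying by tenure again weights loyalty heavily. Only the ordering matters for the ranking, so the exact discount curve matters less than applying the same one to every customer.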

**3. Split top and bottom quartile.**

Take the top 25% and the bottom 25% by value. The middle half only blurs the contrast, so leave it out.
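
A minimal sketch of the split, assuming each customer is a dict with a precomputed `value` field. The field name, the function name, and rounding the quartile size down are assumptions.

```python
def split_quartiles(customers):
    """Return (top, bottom) quartiles by the hypothetical "value" field."""
    ranked = sorted(customers, key=lambda c: c["value"], reverse=True)
    n = len(ranked) // 4  # assumption: round the quartile size down
    if n == 0:
        # ranked[-0:] would return the whole list, so refuse instead.
        raise ValueError("need at least 4 customers to form quartiles")
    return ranked[:n], ranked[-n:]


# Made-up customers with values 1 through 12.
customers = [{"name": f"c{i}", "value": i} for i in range(1, 13)]
top, bottom = split_quartiles(customers)
print([c["value"] for c in top], [c["value"] for c in bottom])  # [12, 11, 10] [3, 2, 1]
```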

**4. Find what separates them.**

Compare across every dimension available:

- Industry or trade
- Company size: employees, locations, revenue band
- Geography: distance from the owner, urban or rural
- How they arrived: referral, search, ads, walk-in
- What they bought first
- Season or month they arrived

The useful finding is a dimension where the two quartiles have a clearly different mix. If both quartiles are spread across industries in the same way, industry is not part of the profile. Say so rather than including it for completeness.
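
One way to make "differ" concrete is to compare the share of each value in the two quartiles and keep the dimensions with a large gap. This is a sketch: the 0.3 threshold, the function and field names, and the sample rows are assumptions, and a share gap is a rule of thumb rather than a significance test.

```python
from collections import Counter


def shares(group, dimension):
    """Fraction of the group holding each value of one dimension."""
    counts = Counter(c[dimension] for c in group)
    return {value: n / len(group) for value, n in counts.items()}


def separating_dimensions(top, bottom, dimensions, min_gap=0.3):
    """Map each separating dimension to its largest top-vs-bottom share gap.

    min_gap is a hypothetical cutoff (30 percentage points).
    """
    found = {}
    for dim in dimensions:
        t, b = shares(top, dim), shares(bottom, dim)
        gap = max(abs(t.get(v, 0) - b.get(v, 0)) for v in t.keys() | b.keys())
        if gap >= min_gap:
            found[dim] = gap
    return found


# Made-up quartiles: same industry mix, different channel mix.
top = [
    {"industry": "retail", "channel": "referral"},
    {"industry": "office", "channel": "referral"},
    {"industry": "retail", "channel": "referral"},
    {"industry": "office", "channel": "ads"},
]
bottom = [
    {"industry": "retail", "channel": "ads"},
    {"industry": "office", "channel": "ads"},
    {"industry": "retail", "channel": "ads"},
    {"industry": "office", "channel": "ads"},
]
print(separating_dimensions(top, bottom, ["industry", "channel"]))  # {'channel': 0.75}
```

Numeric dimensions such as employee count or distance need to be bucketed into bands first; otherwise nearly every value is unique and the shares mean little.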

**5. State the profile in the owner's language.**

```
Best customers look like:
  <industry or trade>, <size band>, <geography>
  usually found via <channel>
  first purchase is typically <product or service>

Worst customers look like:
  <the counter-pattern, when it's clear>
```

The counter-pattern matters as much as the pattern. "Anyone under 10 employees churns inside a year" saves more money than any targeting criterion.

---

## Worked example

The input is an HVAC contractor's customer export: 340 rows, so 85 customers per quartile.

**Top quartile shared:** commercial property managers, 3 or more buildings, within 25 miles, arrived by referral, first job was a maintenance contract rather than a repair.

**Bottom quartile shared:** single-property residential, arrived from a search ad, first job was an emergency repair.

**Profile written back:**

```
Best customers look like:
  Commercial property managers with 3+ buildings, inside 25 miles.
  Usually arrive by referral.
  First job is a maintenance contract, not an emergency call.

Worst customers look like:
  Single-property residential from search ads calling for an emergency fix.
  They pay once and never come back.
```

The owner's correction: "Right, but property managers with more than about 15 buildings go to the big regional firms. Cap it."

That correction is worth more than the entire enrichment step, and it surfaces only when you show the profile back to the owner.
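
As a rough sketch, the corrected profile can be written as a filter over prospects. The thresholds come from this example; the function name, the field names, treating both bounds as inclusive, and the sample leads are assumptions.

```python
def matches_profile(lead, max_buildings=15):
    """Check a prospect against the corrected profile (field names are hypothetical)."""
    return (
        lead["type"] == "commercial property manager"
        # Lower bound from the data, upper bound from the owner's correction.
        and 3 <= lead["buildings"] <= max_buildings
        and lead["miles"] <= 25
    )


# Made-up prospects for illustration only.
leads = [
    {"name": "A", "type": "commercial property manager", "buildings": 6, "miles": 10},
    {"name": "B", "type": "commercial property manager", "buildings": 40, "miles": 5},
    {"name": "C", "type": "residential", "buildings": 1, "miles": 3},
]
print([lead["name"] for lead in leads if matches_profile(lead)])  # ['A']
```

Lead B passes every criterion the data produced and is removed only by the cap. Channel and first job are left out of the filter because a prospect has neither yet.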

---

## When there's very little data

Some owners have twenty customers and no CRM. The method still works; it just runs by hand. Read the twenty, ask the owner which five they would clone, and find what those five share.

With fewer than about ten customers, the honest answer is that there is no statistical pattern yet. Say so, and build the profile from the owner's judgment instead. Do not dress up a hunch as analysis.

---

## What not to include in the profile

**Anything the owner can't act on.** "Companies with strong internal culture" is not a targeting criterion.

**Dimensions where top and bottom look the same.** Including them makes the profile look thorough and makes the search worse.

**More than five criteria.** Each additional filter keeps only a fraction of what survived the previous one, so the result set shrinks geometrically. Five criteria are usually enough to find look-alikes; eight find nobody.
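
A back-of-the-envelope sketch of that shrinkage, assuming a hypothetical pool of 10,000 companies and independent filters that each keep 30%. Both numbers and the function name are assumptions, chosen only to show the shape of the drop.

```python
def expected_matches(pool, keep_rate, criteria):
    """Expected survivors if each filter independently keeps keep_rate of the pool."""
    return pool * keep_rate ** criteria


# Hypothetical inputs: 10,000 companies, each filter keeps 30%.
for n in (3, 5, 8):
    print(n, round(expected_matches(10_000, 0.3, n), 1))
# 3 270.0
# 5 24.3
# 8 0.7
```

Real criteria are often correlated, which slows the drop, but the direction holds.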
