# Output Template

Chat summary first, XLSX second, CRM write only after approval.

---

## Chat summary

```
## Prospect list — <count> companies

<One sentence on what the profile turned out to be.>

### Start with these

1. **<Company>** — <size, location> · <the signal, with date and source>
   <Contact name, title, how to reach them>
2. ...

<Through 10.>

### About this list

Built from <n> of your customers. Profile: <one line>.
Sourced via <Apollo | web research>. <count> companies met the bar; <cut count>
more were found and cut for weak fit.

<Full list attached as XLSX with all columns.>
```

Ten companies in chat is the right number. That is as many as an owner will actually read before deciding whether the list is any good.
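
One way the "Start with these" block could be rendered is sketched here. The `Prospect` record, its field names, and `render_top` are hypothetical, and ranking by total score is an assumption borrowed from the XLSX sort order.

```python
from dataclasses import dataclass

CHAT_LIMIT = 10  # the chat summary stops at ten companies
DASH = "\u2014"  # separator the template puts after the company name


@dataclass
class Prospect:
    """Hypothetical record; the field names are assumptions for this sketch."""
    company: str
    size_location: str  # e.g. "6 buildings, 18 mi"
    signal: str         # the signal, with date and source
    contact: str        # empty string when no contact was found
    total_score: float


def render_top(prospects, limit=CHAT_LIMIT):
    """Return the 'Start with these' section for the highest-scoring prospects."""
    # Assumption: chat order follows total score, highest first.
    ranked = sorted(prospects, key=lambda p: p.total_score, reverse=True)
    lines = ["### Start with these", ""]
    for position, p in enumerate(ranked[:limit], start=1):
        marker = f"{position}. "
        lines.append(f"{marker}**{p.company}** {DASH} {p.size_location} · {p.signal}")
        # Indent by the marker width so the contact line stays inside item 10 too.
        lines.append(" " * len(marker) + (p.contact or "Contact unknown"))
    return "\n".join(lines)
```

A prospect with no contact keeps its place in the ranking and is labeled "Contact unknown" rather than dropped.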

---

## Worked example

```
## Prospect list — 47 companies

Your best customers are commercial property managers with 3 to 15 buildings
inside 25 miles who came in through referrals — not the residential emergency
calls that make up most of your volume.

### Start with these

1. **Ridgeline Property Group** — 6 buildings, 18 mi · Filed a permit for a 7th
   on Mar 14 (county records). Current HVAC vendor has three 2-star reviews
   this quarter.
   Dana Whitfield, Facilities Director · direct line verified

2. **Corwin & Bay Management** — 9 buildings, 11 mi · Hired a Facilities
   Manager, posted Apr 2. Shares a tenant with your customer Alder Street
   Partners — possible warm intro.
   Marcus Ilo, Operations Director · email inferred, not verified

3. **Fairmount Commercial** — 4 buildings, 23 mi · Opened their second
   location in February.
   Contact unknown — general office line only

### About this list

Built from 340 of your customers. Profile: commercial property managers,
3–15 buildings, within 25 miles, referral-sourced, maintenance contract first.
Sourced via web research (Apollo not connected) — county permit filings,
property association roster, and review platforms.
47 companies met the bar; 61 more were found and cut for weak fit.

Full list attached as XLSX.
```

Note entry 3: contact unknown, kept anyway, marked honestly. The owner may already know someone there.

---

## XLSX columns

Use this order. The first six columns are what the owner acts on; the rest are evidence.

| Column | Notes |
|---|---|
| Rank | 1 to n |
| Company | Company name |
| Why now | The signal, in one sentence, with its date |
| Contact | Name and title, or "unknown" |
| Contact route | Email, phone, or the path to find one |
| Contact confidence | verified · inferred · unknown |
| Fit score | 0–10 |
| Signal score | 0–10 |
| Reachability score | 0–10 |
| Total score | The sort key for the sheet |
| Size | Employees, locations, or revenue band |
| Location | City and distance from the owner |
| Signal source | Where the trigger came from, with a link where one exists |
| Warm path | Shared customer or connection, if any |
| Notes | Anything that didn't fit above |

Freeze the header row. Sort by total score descending. Format scores as numbers, not text.
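
A minimal sketch of those three rules, assuming each prospect arrives as a dict keyed by column name with its total score already computed. `build_rows` and `write_xlsx` are hypothetical helpers, and `openpyxl` is one possible library choice, not a requirement.

```python
COLUMNS = [
    "Rank", "Company", "Why now", "Contact", "Contact route",
    "Contact confidence", "Fit score", "Signal score", "Reachability score",
    "Total score", "Size", "Location", "Signal source", "Warm path", "Notes",
]
SCORE_COLUMNS = ["Fit score", "Signal score", "Reachability score", "Total score"]


def build_rows(prospects):
    """Hypothetical helper: return the header plus ranked rows in column order."""
    cleaned = []
    for prospect in prospects:
        row = dict(prospect)  # copy so the caller's data is left unchanged
        for column in SCORE_COLUMNS:
            row[column] = float(row[column])  # numbers, not text
        row.setdefault("Contact", "unknown")
        row.setdefault("Contact confidence", "unknown")
        cleaned.append(row)

    cleaned.sort(key=lambda r: r["Total score"], reverse=True)

    rows = [list(COLUMNS)]
    for rank, row in enumerate(cleaned, start=1):
        row["Rank"] = rank  # assigned after sorting, so rank 1 is the top score
        rows.append([row.get(column, "") for column in COLUMNS])
    return rows


def write_xlsx(rows, path):
    """Hypothetical helper: save the rows with the header frozen."""
    from openpyxl import Workbook  # assumption: openpyxl is installed

    workbook = Workbook()
    sheet = workbook.active
    for row in rows:
        sheet.append(row)
    sheet.freeze_panes = "A2"  # keeps row 1 visible while scrolling
    workbook.save(path)
```

Converting scores before sorting matters: compared as text, "9" sorts above "21".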

---

## The CRM write

First say exactly what will happen, then write only after an explicit yes:

```
Ready to add to HubSpot: 47 companies and 39 contacts, tagged
"prospect-list-2026-07". Nothing existing gets modified. Say go and I'll create them.
```

Name the tag. Confirm that no existing record is modified. A bad bulk import takes hours to unwind, and the owner has no way to preview it themselves.

If the owner declines, the XLSX is the deliverable. That is a complete outcome, not a partial one.
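
The announce-then-approve flow could be sketched like this. All function names are hypothetical, `create_records` stands in for whatever CRM call is available (it is not a HubSpot API), and both the name-based duplicate check and the set of accepted replies are assumptions.

```python
APPROVALS = {"go", "yes"}  # assumption: only these replies count as an explicit yes


def plan_import(prospects, existing_names):
    """Return the companies and contacts to create, skipping companies already in the CRM."""
    # Assumption: a case-insensitive name match identifies an existing company.
    existing = {name.strip().lower() for name in existing_names}
    companies = [p for p in prospects if p["company"].strip().lower() not in existing]
    contacts = [p["contact"] for p in companies if p.get("contact")]
    return companies, contacts


def confirmation_message(companies, contacts, tag):
    """State the counts and the tag before anything is written."""
    return (
        f"Ready to add to HubSpot: {len(companies)} companies and "
        f'{len(contacts)} contacts, tagged "{tag}". '
        "Nothing existing gets modified. Say go and I'll create them."
    )


def run_import(reply, companies, contacts, tag, create_records):
    """Call the hypothetical create_records callable only on an explicit yes."""
    if reply.strip().lower().rstrip(".!") not in APPROVALS:
        return False  # declined or unclear: the XLSX remains the deliverable
    create_records(companies, contacts, tag)
    return True
```

The message is built from the same lists that get written, so the counts the owner approves are the counts that get created. A real import would also need to check contacts against existing records.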

---

## Contact confidence is not optional

Every contact row carries its confidence level.

- **verified** — the address or number came from a source that confirms it
- **inferred** — constructed from a pattern, such as a standard email format
- **unknown** — no route found

Sending to inferred addresses at volume is how a domain gets flagged as spam. That damage lasts months, and it hits the owner's real customer email too. Mark every inferred address so the outreach step can treat it differently.
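
A minimal sketch of enforcing the label, assuming rows are dicts keyed by the XLSX column names. `Confidence` and `group_by_confidence` are hypothetical names.

```python
from enum import Enum


class Confidence(Enum):
    """The three allowed levels (hypothetical type name)."""
    VERIFIED = "verified"
    INFERRED = "inferred"
    UNKNOWN = "unknown"


def group_by_confidence(rows):
    """Split contact rows by level so outreach can handle each group separately."""
    groups = {level: [] for level in Confidence}
    for row in rows:
        # Enum lookup raises ValueError for a missing or unrecognized label.
        level = Confidence(row.get("Contact confidence"))
        groups[level].append(row)
    return groups
```

Failing on an unlabeled row is deliberate: a silent default could let an inferred address pass as verified.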
