# Scoring

Three components. The score sets the order in which the owner works the list, and that order is the main thing the list is for.

```
score = (fit x 0.4) + (signal x 0.4) + (reachability x 0.2)
```

Each component runs 0 to 10, so the total does too. Signal deliberately carries the same weight as fit: a good-fit company with nothing happening is a cold call, and cold calls are what the owner was already doing badly.
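
A minimal sketch of the formula, assuming whole-number component scores. The function name `score`, the range check, and the sample inputs are illustrative, not part of the skill.

```python
def score(fit: int, signal: int, reachability: int) -> float:
    """Hypothetical helper: weighted lead score on a 0 to 10 scale."""
    components = {"fit": fit, "signal": signal, "reachability": reachability}
    for name, value in components.items():
        if not 0 <= value <= 10:
            raise ValueError(f"{name} must be between 0 and 10, got {value}")
    # Weights 0.4, 0.4, 0.2 expressed in tenths. Assumes integer inputs, so
    # the sum is exact and equal totals compare as equal.
    return (4 * fit + 4 * signal + 2 * reachability) / 10


# Illustrative inputs: same reachability, different fit and signal.
perfect_fit_but_quiet = score(fit=10, signal=2, reachability=8)
good_fit_and_active = score(fit=7, signal=10, reachability=8)
print(perfect_fit_but_quiet, good_fit_and_active)  # 6.4 8.4
```

The perfect-fit company with nothing happening lands two points below the good-fit company with a live trigger.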

---

## Fit — 40%

How closely the company matches the profile from `icp_method.md`.

| Score | Meaning |
|---|---|
| 9–10 | Matches every profile criterion |
| 7–8 | Matches the core criteria, off on one secondary dimension |
| 5–6 | Plausible, but missing something that matters |
| 3–4 | Adjacent — worth including only if signal is strong |
| 0–2 | Do not include it |

If the profile has a counter-pattern ("under 10 employees churns"), a company that matches it caps at 4 regardless of everything else.
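
The cap and the bottom two rows of the table act as rules, not just scores. One way to sketch them, with the caller saying whether the signal is strong. Both helper names are hypothetical.

```python
COUNTER_PATTERN_CAP = 4


def capped_fit(raw_fit: int, matches_counter_pattern: bool) -> int:
    """Hypothetical helper: apply the counter-pattern cap to a fit score."""
    if matches_counter_pattern:
        return min(raw_fit, COUNTER_PATTERN_CAP)
    return raw_fit


def passes_fit_gate(fit: int, signal_is_strong: bool) -> bool:
    """Hypothetical helper: decide whether fit allows a company on the list."""
    if fit <= 2:
        return False                    # 0 to 2: never included
    if fit <= 4:
        return signal_is_strong         # 3 to 4: only with a strong signal
    return True


# A 9 that matches the counter-pattern drops to 4 and now needs a strong signal.
fit = capped_fit(9, matches_counter_pattern=True)
print(fit, passes_fit_gate(fit, signal_is_strong=False), passes_fit_gate(fit, signal_is_strong=True))  # 4 False True
```

The gate runs separately from the weighted total because the total alone does not enforce it: fit 2, signal 10, and reachability 8 still add up to 6.4.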

---

## Signal — 40%

Evidence that something is happening at the company right now. This is the difference between a prospect list and a directory.

| Signal | Score | Why it matters |
|---|---|---|
| New location, expansion, or major permit filed | 10 | They are spending and their existing vendors may not scale |
| Hiring for a role related to what the owner sells | 9 | Budget already approved |
| Leadership or ownership change | 8 | New decision-makers re-evaluate vendors |
| Funding, acquisition, or major contract won | 8 | Money and new needs at once |
| Recent poor reviews of their current provider | 8 | Active dissatisfaction, usually the warmest signal available |
| Seasonal timing matches their buying cycle | 6 | Right time, no specific trigger |
| Recent website or brand refresh | 5 | Investing, but weak evidence of need |
| Nothing found | 2 | Not disqualifying, just cold |

**A signal needs a date and a source.** "Expanding" is a rumor. "Filed a permit for a second location on Mar 14, county records" is a reason to call this week.

Never invent a signal. A prospect list with fabricated triggers destroys the owner's credibility on the first call, and the owner will never trust the skill again.
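
A rough sketch of the date-and-source rule applied to the table. The `Signal` type, the short keys, and the year on the sample date are placeholders.

```python
from dataclasses import dataclass
from datetime import date
from typing import Optional

# Hypothetical keys; the scores come from the signal table.
SIGNAL_SCORES = {
    "expansion": 10,
    "hiring": 9,
    "leadership_change": 8,
    "funding": 8,
    "poor_provider_reviews": 8,
    "seasonal_timing": 6,
    "brand_refresh": 5,
}
NOTHING_FOUND = 2


@dataclass(frozen=True)
class Signal:
    """Hypothetical record of one observed trigger."""
    kind: str
    observed_on: Optional[date] = None
    source: Optional[str] = None


def signal_score(signal: Signal) -> int:
    # Anything missing a date or a source is a rumor and is ignored.
    if signal.observed_on is None or not signal.source:
        return NOTHING_FOUND
    return SIGNAL_SCORES[signal.kind]


rumor = Signal("expansion")
permit = Signal("expansion", date(2025, 3, 14), "county records")  # placeholder year
print(signal_score(rumor), signal_score(permit))  # 2 10
```

An undated, unsourced "expanding" scores the same as finding nothing, which removes any payoff for padding a row with guesses.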

---

## Reachability — 20%

How directly the owner can get in front of the decision-maker.

| Route | Score |
|---|---|
| Shared customer or mutual connection who would introduce | 10 |
| Named decision-maker with a verified direct contact | 8 |
| Named decision-maker, contact inferred but unverified | 6 |
| Named person, but not the decision-maker | 4 |
| General company contact only | 3 |
| No contact route found | 1 |

**Warm paths are worth hunting for.** Cross-check target companies against the owner's existing customer list, shared associations, and overlapping geography. A referral route converts several times better than anything cold, and owners consistently underestimate how many they already have.
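
A small sketch of the lookup and the cross-check, assuming the best available route sets the score and that names match after trimming whitespace and ignoring case. Real customer lists usually need looser matching than this. The route keys, helper names, and sample names are all hypothetical.

```python
# Hypothetical keys; the scores come from the reachability table.
ROUTE_SCORES = {
    "warm_intro": 10,
    "decision_maker_verified": 8,
    "decision_maker_inferred": 6,
    "non_decision_maker": 4,
    "general_contact": 3,
}
NO_ROUTE = 1


def reachability_score(routes: list[str]) -> int:
    # Assumption: the best available route counts; routes do not stack.
    return max((ROUTE_SCORES[route] for route in routes), default=NO_ROUTE)


def possible_warm_paths(target_links: list[str], owner_links: list[str]) -> list[str]:
    """Return normalized names that appear in both lists, sorted."""
    def normalize(names: list[str]) -> set[str]:
        return {name.strip().casefold() for name in names}

    return sorted(normalize(target_links) & normalize(owner_links))


# Made-up names for illustration.
overlap = possible_warm_paths(
    ["Example Dental", "County Builders Association"],
    ["example dental ", "Sample Bakery"],
)
print(overlap)  # ['example dental']
```

An overlap is only a candidate. The 10 requires a connection who would actually make the introduction, so confirm that with the owner before scoring it.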

---

## Presenting the score

Show the rank and the reason, not the arithmetic. Owners do not want to see a weighted formula; they want to know why this company is number three.

**Bad:**
```
Ridgeline Property Group — score 8.4
```

**Good:**
```
3. Ridgeline Property Group — 6 buildings, 18 miles out.
   Filed a permit for a 7th on Mar 14. Their current HVAC vendor has
   three 2-star reviews this quarter. Contact: Dana Whitfield, Facilities
   Director, direct line verified.
```

Same company, same score. Only the second version gets the owner to call.
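
One possible way to produce the good version. The `format_lead` helper, its parameters, the line width, and the fallback wording for a lead with no signal are assumptions.

```python
import textwrap


def format_lead(rank: int, company: str, profile: str,
                reasons: list[str], contact: str) -> str:
    """Hypothetical helper: render rank and reasons. It never sees the score."""
    prefix = f"{rank}. "
    indent = " " * len(prefix)
    # Assumed fallback: say so plainly when there is no signal to report.
    sentences = reasons or ["No recent signal found."]
    body = " ".join([*sentences, f"Contact: {contact}."])
    wrapped = textwrap.fill(body, width=76,  # assumed width
                            initial_indent=indent, subsequent_indent=indent)
    return f"{prefix}{company}: {profile}.\n{wrapped}"


entry = format_lead(
    3,
    "Ridgeline Property Group",
    "6 buildings, 18 miles out",
    ["Filed a permit for a 7th on Mar 14.",
     "Their current HVAC vendor has three 2-star reviews this quarter."],
    "Dana Whitfield, Facilities Director, direct line verified",
)
print(entry)
```

Leaving the score out of the signature keeps the arithmetic from leaking into what the owner reads.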

---

## Ties and cutoffs

Break ties in favor of the more recent signal. A trigger from last week beats one from last quarter.

Anything with a total score below 4 does not go on the list at all. Including weak rows to reach a target count is the fastest way to make the ranking meaningless, and the ranking is the product.
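
Both rules fit in a filter and a sort. This sketch assumes that a lead with no dated signal loses any tie. The `Lead` type and the sample rows are made up.

```python
from dataclasses import dataclass
from datetime import date
from typing import Optional

CUTOFF = 4  # below this is dropped; exactly 4 stays


@dataclass(frozen=True)
class Lead:
    """Hypothetical row in the prospect list."""
    name: str
    score: float
    signal_date: Optional[date] = None


def rank_leads(leads: list[Lead]) -> list[Lead]:
    kept = [lead for lead in leads if lead.score >= CUTOFF]
    # Highest score first, then newest signal. Assumption: no date sorts as
    # the oldest possible date, so it loses ties.
    return sorted(
        kept,
        key=lambda lead: (lead.score, lead.signal_date or date.min),
        reverse=True,
    )


# Made-up rows for illustration.
ranked = rank_leads([
    Lead("A", 8.4, date(2025, 1, 10)),
    Lead("B", 8.4, date(2025, 3, 14)),
    Lead("C", 3.8, date(2025, 3, 20)),
    Lead("D", 4.0),
])
print([lead.name for lead in ranked])  # ['B', 'A', 'D']
```

There is no target-count parameter on purpose: if only three companies clear the cutoff, the list has three rows.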
