# Sourcing Look-alikes

Two paths: a data provider (Apollo or Clay) when one is connected, web research when neither is. Both produce a real list.

---

## With Apollo

The primary path. Filter on the profile dimensions, then pull contacts and signals in the same pass.

Useful filters, in rough order of value for this segment:

- Industry and sub-industry
- Employee count band
- Location radius from the owner
- Technologies in use, where it indicates fit
- Recent hiring activity
- Funding or ownership change
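
The top three filters (industry, employee band, radius) can be sketched as a plain check on a candidate row, which is handy for spot-checking what a search returns. This is a minimal sketch, not Apollo's filter syntax: `Company`, `Profile`, their fields, and both functions are hypothetical, and the radius is assumed to mean straight-line (haversine) distance.

```python
from dataclasses import dataclass
from math import asin, cos, radians, sin, sqrt

EARTH_RADIUS_MILES = 3958.8  # mean Earth radius


@dataclass
class Company:  # hypothetical row shape, not a provider schema
    name: str
    industry: str
    employees: int
    lat: float
    lon: float


@dataclass
class Profile:  # hypothetical look-alike profile; lat/lon is the owner's location
    industries: set
    min_employees: int
    max_employees: int
    lat: float
    lon: float
    radius_miles: float


def miles_between(lat1, lon1, lat2, lon2):
    """Great-circle distance in miles (haversine formula)."""
    dlat = radians(lat2 - lat1)
    dlon = radians(lon2 - lon1)
    h = sin(dlat / 2) ** 2 + cos(radians(lat1)) * cos(radians(lat2)) * sin(dlon / 2) ** 2
    return 2 * EARTH_RADIUS_MILES * asin(sqrt(h))


def matches_profile(company, profile):
    """True when industry, employee band, and radius all match."""
    return (
        company.industry in profile.industries
        and profile.min_employees <= company.employees <= profile.max_employees
        # Assumption: straight-line distance, not drive time.
        and miles_between(company.lat, company.lon, profile.lat, profile.lon)
        <= profile.radius_miles
    )
```

The remaining filters (technologies, hiring, funding) are left out of this sketch.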

Pull contacts by title rather than by name. For SMB targets, the decision-maker titles worth searching are owner, president, general manager, operations manager, and facilities manager. Titles vary enormously by trade, so check which titles the owner's existing contacts hold and search for those.
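
One way to build the title list is to put the titles that recur among the owner's existing contacts first, then fall back to the five defaults. A minimal sketch: `search_titles` is a hypothetical helper, and the cutoff of two occurrences is an assumption.

```python
from collections import Counter

DEFAULT_TITLES = [
    "owner",
    "president",
    "general manager",
    "operations manager",
    "facilities manager",
]


def search_titles(existing_titles, min_count=2):  # min_count=2 is an assumed cutoff
    """Hypothetical helper: recurring observed titles first, then unused defaults."""
    # Normalize case and whitespace so variants of one title count together.
    counts = Counter(t.strip().lower() for t in existing_titles if t.strip())
    observed = [title for title, n in counts.most_common() if n >= min_count]
    return observed + [title for title in DEFAULT_TITLES if title not in observed]
```

If "service manager" keeps turning up in the owner's contacts, it lands ahead of any default title that does not recur there.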

**Clay** is a peer of Apollo (`../../../shared/connector-neutrality.md`): whichever is connected runs the search. The approach is the same and only the tools differ: `find-and-enrich-company` for the look-alike companies, `find-and-enrich-contacts-at-company` for the people. Both are metered, so state the estimated credits before searching.
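
The credit estimate can be simple arithmetic. A minimal sketch, assuming a flat charge per company and per contact: `estimate_credits` is hypothetical, and the rates shown are placeholders, not Apollo or Clay pricing. Take the real rates from the connected account.

```python
def estimate_credits(companies, contacts_per_company, credits_per_company, credits_per_contact):
    """Hypothetical estimate; assumes flat per-record pricing."""
    return companies * (credits_per_company + contacts_per_company * credits_per_contact)


# Placeholder inputs: 2 contacts per company, 1 credit per company, 2 credits per contact.
low = estimate_credits(40, 2, 1, 2)
high = estimate_credits(60, 2, 1, 2)
print(f"Estimated cost: {low} to {high} credits")  # Estimated cost: 200 to 300 credits
```

Quoting a range across the 40 to 60 row target gives the owner a low and a high figure before any credits are spent.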

---

## Without Apollo — web research

Slower, smaller, and often higher quality per row because each company was actually looked at. Do not treat this as degraded output.

### General sources

- Industry association member directories (usually the single best source)
- State and county business registries and license lookups
- Chamber of commerce member lists
- Review platforms, filtered by category and geography
- LinkedIn company search
- Local news for expansions, openings, and awards

### By industry

| Industry | Where the list lives |
|---|---|
| Trades and construction | Contractor license databases, permit filings, builder association rosters |
| Healthcare | State provider directories, practice association lists, facility licensing records |
| Restaurants and retail | Health inspection databases, delivery platform listings, mall and district directories |
| Professional services | Bar and CPA association directories, industry award lists |
| Manufacturing | Supplier directories, trade show exhibitor lists, industry registries |
| Nonprofits | Grantmaker databases, state charity registries, foundation 990 filings |
| Property management | Property records, apartment association rosters, listing sites |

**Permit and license filings are the most underrated source for trades.** They are public, dated, and a filing is itself a buying signal.
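
Because filings are dated, they can be reduced to one row per company, newest first. A minimal sketch: `recent_filers`, the `company` and `filed_on` fields, ISO-formatted dates, and the 90-day window are all assumptions, since every registry exports its own format.

```python
from datetime import date, timedelta


def recent_filers(filings, today, window_days=90):  # 90 days is an assumed window
    """Hypothetical helper: (company, latest filing date) pairs, newest first."""
    cutoff = today - timedelta(days=window_days)
    latest = {}
    for filing in filings:
        # Assumed fields: "company" and an ISO "filed_on" date (YYYY-MM-DD).
        filed = date.fromisoformat(filing["filed_on"])
        if not cutoff <= filed <= today:
            continue
        name = filing["company"].strip()
        # Keep only the most recent filing per company.
        if name not in latest or filed > latest[name]:
            latest[name] = filed
    return sorted(latest.items(), key=lambda pair: pair[1], reverse=True)
```

The filing date can double as the reason attached to the row.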

### Contact discovery without a data provider

- Company website team and about pages
- Public filings that name officers
- Association member listings, which often include a named contact
- Review responses, which are frequently signed by the owner

When a contact cannot be found, keep the company and mark the contact as unknown. Do not drop a good-fit company because the name is missing; the owner may already know someone there.
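
The lookup can be sketched as a fallback chain that always returns a row. `attach_contact`, the source labels, and the output fields are hypothetical, and trying the sources in the order listed is an assumption.

```python
# Hypothetical labels; the priority order is assumed from the list order.
SOURCE_ORDER = ["website", "public_filing", "association_listing", "review_response"]


def attach_contact(company, found):
    """Return a row for the company whether or not a contact was found.

    `found` maps a source label to the name found there (or None).
    """
    for source in SOURCE_ORDER:
        name = found.get(source)
        if name:
            return {"company": company, "contact": name, "contact_source": source}
    # No name anywhere: keep the company and mark the contact unknown.
    return {"company": company, "contact": "unknown", "contact_source": None}
```

Recording where the name came from lets the owner judge how far to trust it.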

---

## How many rows

Target 40 to 60 companies.

A five-hundred-row scrape looks impressive and gets ignored. The owner cannot tell which twenty to start with, and finding out takes more effort than the original manual process did. Forty researched rows, each with a reason attached, get worked.

If the profile is genuinely narrow and only 12 companies exist, deliver 12 and say so. A short honest list is fine. Padding it with poor fits to hit a number destroys the ranking, which is the entire value of the deliverable.
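
The sizing rule can be sketched as: drop poor fits, rank, cap at 60, and flag a short list instead of padding it. `finalize_list`, the `fit` and `total_score` keys, and the `min_fit` cutoff are this example's own names; the 40 to 60 target comes from this page.

```python
TARGET_MIN, TARGET_MAX = 40, 60


def finalize_list(rows, min_fit):
    """Hypothetical helper: return (ranked rows, note for the owner or None)."""
    # Drop poor fits, then sort by total score descending.
    good = [row for row in rows if row["fit"] >= min_fit]
    good.sort(key=lambda row: row["total_score"], reverse=True)
    final = good[:TARGET_MAX]
    note = None
    if len(final) < TARGET_MIN:
        # Say the list is short; never lower min_fit to reach the target.
        note = f"Only {len(final)} companies matched the profile."
    return final, note
```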

---

## Verification

Before a row goes on the list, confirm the company still exists and still matches. Directories go stale, businesses close, and a list with dead companies on it gets abandoned after the third bounce.

Check that the website resolves and the business looks active. This is quick, and it is the difference between a list that gets worked and one that gets deleted.
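
The "website resolves" half of the check can be sketched with the standard library. `site_status`, its status labels, the User-Agent string, and the 10-second timeout are assumptions. It only shows whether a server answers; whether the business looks active still needs a look at the page.

```python
from http.client import HTTPException
from urllib.error import HTTPError
from urllib.request import Request, urlopen


def site_status(url, timeout=10, opener=urlopen):  # timeout is an assumed value
    """Hypothetical check: returns "up", "gone", "review", or "unreachable"."""
    # The URL must include a scheme, e.g. https://
    request = Request(url, headers={"User-Agent": "lead-list-check/0.1"})  # placeholder
    try:
        with opener(request, timeout=timeout):
            return "up"
    except HTTPError as err:
        # 404/410 mean the page is missing; other errors may just be bot blocking.
        return "gone" if err.code in (404, 410) else "review"
    except HTTPException:
        return "review"  # malformed URL or response
    except OSError:
        return "unreachable"  # DNS failure, refused connection, TLS error, timeout
```

Treat anything other than "up" as a prompt to check by hand rather than an automatic drop, since a live business can have a site that blocks scripted requests.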
