---
name: lead-triage
version: 0.1.1
description: >
  Scores inbound HubSpot leads by engagement signals, company fit, and urgency
  markers, ranks the ones worth a call today with talking points, drafts the
  follow-ups, and proposes calendar times for the owner to book. Use when the
  owner asks to prioritize, score, or rank leads, asks "who should I call
  first," or asks about their pipeline. A request to turn the ranked leads
  into a call list with time blocked on the calendar routes to /call-list,
  which runs this skill first and then books the time.
---

# Lead Triage

## Quick start

Pull inbound leads from HubSpot, score them, and surface a ranked call list with talking points. Draft follow-ups and propose calendar slots, but never send or book without owner approval.

```
User: "prioritize my leads"
→ Pull contacts: lifecycle stage Lead or MQL, status ≠ Unqualified
→ Score each across engagement, company fit, urgency, recency
→ Return ranked list (size adapts to volume) with talking points
→ Offer to draft follow-ups and propose calendar slots
```
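
The first step of that flow is a two-condition filter. This is a minimal sketch that takes each contact as a plain dict keyed by the property names this skill uses, with the values the skill names: `Lead`, `MQL` and `Unqualified`. `is_triage_candidate` is a hypothetical helper name.

```python
LEAD_STAGES = {"Lead", "MQL"}


def is_triage_candidate(contact: dict) -> bool:
    """Hypothetical helper: True for Lead/MQL or blank-stage contacts not marked Unqualified."""
    stage = contact.get("lifecyclestage")
    # A blank stage stays in, to be shown with a warning flag (reference/gotchas.md).
    in_lead_stage = stage in LEAD_STAGES or not stage
    # A missing status is not Unqualified, so the contact stays in.
    not_unqualified = contact.get("hs_lead_status") != "Unqualified"
    return in_lead_stage and not_unqualified
```

Because the stage check is an allow-list, `Customer` and `Evangelist` contacts drop out without a separate rule.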

## Workflow

1. **Pull leads from HubSpot.** Fetch contacts with `lifecyclestage` = `Lead` or `MQL` and `hs_lead_status` ≠ `Unqualified`. Use the field list in [reference/hubspot-scoring.md](reference/hubspot-scoring.md). If HubSpot is unavailable (not installed, not connected, or returning errors), do not stop. Say so plainly and run the "No HubSpot?" path near the bottom of this file: ask for a CSV export or a rough pasted list, and score that instead.
   - **Empty portal check.** If the filtered pull comes back empty, count contacts across all lifecycle stages. If that count is also zero, the portal is empty; the filter is not the problem. Say so in one line, offer HubSpot's own setup (`manage_onboarding`, action `SET_GOAL`) or the "No HubSpot?" path, and do not diagnose lifecycle stages on a portal with nothing in it. The count is the test: `get_user_details` returns an `onboarded` flag, but a portal can report `onboarded: false` while holding hundreds of contacts, so the flag alone never decides this.

2. **Clarify if the trigger is ambiguous.** If the owner said only "pipeline" without a qualifier, ask: *"Quick pipeline overview (deal stages + total value) or prioritized call list?"* Route according to the answer. Do not score leads on a bare "pipeline."

3. **Score each lead.** Apply the four-dimension model in [reference/hubspot-scoring.md](reference/hubspot-scoring.md):
   - **Engagement:** email replies, opens, and site visits recorded in HubSpot (last 30 days only).
   - **Company fit:** industry and employee count vs. the owner's ideal customer profile (ICP; default: any industry, 1–50 employees). Read these from the company associated with the lead, not from the contact record (see the scoring reference). When leads have no associated company and a lead-data connector (Apollo or Clay) is connected, the enrichment leg in the scoring reference fills in industry and size from the lead's email domain. Enrichment is metered: say how many rows it would enrich and what that costs in credits, and run it only if the owner says yes for this run. Enriched data is never written back to the CRM from this skill.
   - **Urgency:** lead age, stage duration, and notes containing "urgent," "ASAP," "deadline," or "budget approved." The keyword check needs the note bodies, fetched via the contact → notes association (follow the "Fetch note bodies" section of the scoring reference); the note count alone cannot trigger it.
   - **Recency penalty:** subtract points if the last activity was <24 hours ago (the lead was just touched).

   **Then check whether the scores actually separated.** If the highest and lowest composite scores differ by less than 10 points, the CRM has no signal to rank on. Do not present the order as a ranking. Run the flat-score path in the scoring reference, say plainly that the signals are empty, and order by CRM facts instead. A false ranking sends the owner to call the wrong person.

4. **Build the ranked list.** Sort descending by composite score. Adapt list size to volume:
   - ≤10 leads → show all
   - 11–30 leads → show top 5
   - >30 leads → show top 8

   For each lead: name, company, score, one-paragraph talking point, last activity summary. If engagement signals are all >30 days old, flag: *"Engagement signals are stale — approach as cold outreach."*

5. **Offer follow-up drafts.** Ask: *"Draft follow-ups for any of these?"* If yes, write one email per selected lead in the owner's voice per [the shared voice profile](../../shared/voice-profile.md). If that file has no profile yet, follow its "When there is no sample" instruction: ask for three emails the owner was happy with. If they decline, write plain, neutral drafts and say the drafts are un-voiced. Never invent a personality. Show the drafts; do not send them. If Mail is unavailable, hand the drafts over in chat as subject plus body for the owner to paste; that is a complete outcome.

6. **Render the triage board as an artifact.** After the short chat answer (never instead of it), build an HTML page using [the house artifact style](../../shared/artifact-style.md): a ranked table with each lead's composite score in mono, an urgency status pill per row (good / warn / critical), and a talking-points line under each lead. If the flat-score path fired, say so on the page and drop the pill colors to neutral.

7. **Offer calendar slots.** Ask: *"Propose call slots for any of these?"* If yes, check Calendar for open 30-minute windows in the next two business days, skipping any window that falls within 15 minutes before or after an existing event. Propose two options per lead. Never create calendar events without explicit owner approval. If Calendar is unavailable, ask the owner for two or three windows they can offer and use those instead of inventing times.
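
The time-window and keyword checks in step 3 can be sketched as small predicates. This assumes note bodies and activity timestamps have already been fetched, and that keywords match as whole words regardless of case. The function names are hypothetical, and point values are left to the scoring reference.

```python
import re
from datetime import datetime, timedelta

# Assumption: whole-word, case-insensitive matching on the four keywords.
URGENCY_PATTERN = re.compile(
    r"\b(urgent|asap|deadline|budget approved)\b", re.IGNORECASE
)


def urgency_keywords(note_bodies: list[str]) -> list[str]:
    """Hypothetical helper: distinct urgency keywords found in note text."""
    hits = {m.lower() for body in note_bodies for m in URGENCY_PATTERN.findall(body)}
    return sorted(hits)


def recent_engagement(events: list[datetime], now: datetime) -> list[datetime]:
    """Hypothetical helper: keep only engagement events from the last 30 days."""
    return [event for event in events if now - event <= timedelta(days=30)]


def recency_penalty_applies(last_activity: datetime, now: datetime) -> bool:
    """Hypothetical helper: True when the lead was touched under 24 hours ago."""
    return now - last_activity < timedelta(hours=24)
```

`urgency_keywords` takes note text as its only input, which is why a note count can never trigger it.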
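
The flat-score check in step 3 and the list sizing in step 4 combine into one decision. A minimal sketch, assuming composites are already computed; `ScoredLead`, `build_ranked_list`, and the `"empty"` / `"flat"` / `"ranked"` labels are hypothetical names.

```python
from dataclasses import dataclass

MIN_SPREAD = 10  # composites closer than this carry no ranking signal


@dataclass
class ScoredLead:  # hypothetical record shape
    name: str
    composite: float
    days_since_engagement: int  # age of the most recent engagement signal

    @property
    def is_stale(self) -> bool:
        # If the newest signal is over 30 days old, all of them are.
        return self.days_since_engagement > 30


def list_size(count: int) -> int:
    """Show all of 10 or fewer, the top 5 of 11-30, the top 8 above 30."""
    if count <= 10:
        return count
    return 5 if count <= 30 else 8


def build_ranked_list(leads: list[ScoredLead]) -> tuple[str, list[ScoredLead]]:
    """Hypothetical helper: return a mode label and the leads to show."""
    if not leads:
        return "empty", []
    scores = [lead.composite for lead in leads]
    if max(scores) - min(scores) < MIN_SPREAD:
        # Left unsorted: the flat-score path orders by CRM facts instead.
        return "flat", list(leads)
    ranked = sorted(leads, key=lambda lead: lead.composite, reverse=True)
    return "ranked", ranked[: list_size(len(leads))]
```

Returning the mode alongside the leads lets both the chat answer and the triage board know when to drop the ranking language.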
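
The slot search in step 7 might look like the sketch below. The 09:00 to 17:00 working day, the Monday to Friday week with no holidays, the half-hour grid, and starting the search on the day after today are all assumptions, and the function names are hypothetical. It only computes proposals; it never books anything.

```python
from datetime import date, datetime, time, timedelta

SLOT = timedelta(minutes=30)
BUFFER = timedelta(minutes=15)
DAY_START, DAY_END = time(9), time(17)  # assumed working hours


def next_business_days(today: date, count: int = 2) -> list[date]:
    """Assumption: weekdays after today, ignoring holidays."""
    days, day = [], today
    while len(days) < count:
        day += timedelta(days=1)
        if day.weekday() < 5:  # 0-4 are Monday through Friday
            days.append(day)
    return days


def open_slots(today: date, events: list[tuple[datetime, datetime]]) -> list[datetime]:
    """Hypothetical helper: start times clear of every event plus its buffer."""
    slots = []
    for day in next_business_days(today):
        start, close = datetime.combine(day, DAY_START), datetime.combine(day, DAY_END)
        while start + SLOT <= close:
            end = start + SLOT
            if all(end <= ev_start - BUFFER or start >= ev_end + BUFFER
                   for ev_start, ev_end in events):
                slots.append(start)
            start = end
    return slots


def propose(leads: list[str], slots: list[datetime]) -> dict[str, list[datetime]]:
    """Give each lead its own two slots; later leads get fewer if slots run out."""
    return {lead: slots[2 * i : 2 * i + 2] for i, lead in enumerate(leads)}
```

Handing each lead a distinct pair means two leads are never offered the same time.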

## Approval gates

- **Never send an email.** Draft only; owner sends from their inbox.
- **Never create calendar events** until the owner explicitly approves them.
- **Never change lifecycle stage or mark a lead Unqualified** unless the owner explicitly asks.
- **Never include `Customer` or `Evangelist` lifecycle contacts** in the lead list.
- **If zero leads match the filter** but the portal has contacts, explain why and offer to check which lifecycle stages are in use. Do not fabricate a list.
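
An empty result has three possible causes (no HubSpot, an empty portal, or a filter that matched nothing), and each one routes differently. A minimal sketch of that routing, assuming both an unfiltered contact count and a filtered lead count are available; `route_after_pull` and its return labels are hypothetical.

```python
def route_after_pull(hubspot_available: bool, total_contacts: int,
                     matching_leads: int) -> str:
    """Hypothetical helper: pick the next path after the lead pull."""
    if not hubspot_available:
        return "no_hubspot"    # ask for a CSV export or pasted list
    if total_contacts == 0:
        return "empty_portal"  # offer HubSpot setup; skip stage diagnosis
    if matching_leads == 0:
        return "check_stages"  # contacts exist, but none passed the filter
    return "score"
```

The `onboarded` flag is deliberately not an input, since the contact count decides whether the portal is empty.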

## Reference

- [reference/hubspot-scoring.md](reference/hubspot-scoring.md) — HubSpot field names, scoring weights, ICP defaults
- [reference/gotchas.md](reference/gotchas.md) — edge cases: stale data, zero leads, pipeline disambiguation, customer contamination
- [reference/examples/happy-path-triage.md](reference/examples/happy-path-triage.md) — worked output for a 7-lead list with draft and slot proposal

## Closing offer

End with one line on what the triage produced, then the most relevant next step with its trigger phrase, usually "call list" (`/call-list`) to add calendar blocks around the ranking. Add up to two others when they fit: "write this outreach" (`outreach-composer`) or "update the CRM" (`crm-autopilot`). Never offer more than three, and never re-offer something the owner already declined this session.
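
That selection rule can be sketched as follows, assuming the usual case where `/call-list` leads and that the session tracks which offers fit and which were declined. `closing_offers` and its parameters are hypothetical.

```python
PRIMARY = "/call-list"  # assumption: the usual most relevant next step
OPTIONAL = ("outreach-composer", "crm-autopilot")


def closing_offers(fits: set[str], declined: set[str]) -> list[str]:
    """Hypothetical helper: up to three next steps, none already declined."""
    candidates = [PRIMARY] + [step for step in OPTIONAL if step in fits]
    return [step for step in candidates if step not in declined][:3]
```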

## No HubSpot?

Ask the owner to paste or upload the lead list; a CSV export or even a rough list works. Scoring and talking points run the same way. The ranked call list comes back in chat plus a file, and nothing is written to a CRM.
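
One way to bring a CSV into the same shape as a HubSpot pull is to map its headers onto property names and apply the same exclusions. In this sketch the column headers in `HEADER_MAP` are assumptions about what an export might contain, keeping rows with a blank stage is an assumed policy for rough lists, and `parse_lead_csv` is a hypothetical helper.

```python
import csv
import io

# Assumed column headers (lowercased); adjust to the owner's actual file.
HEADER_MAP = {
    "email": "email",
    "company name": "company",
    "lifecycle stage": "lifecyclestage",
    "lead status": "hs_lead_status",
}
LEAD_STAGES = {"Lead", "MQL"}


def parse_lead_csv(text: str) -> list[dict]:
    """Hypothetical helper: normalize CSV rows and drop non-lead contacts."""
    leads = []
    for row in csv.DictReader(io.StringIO(text)):
        # Keep known columns only; overflow cells arrive under a None header.
        lead = {
            HEADER_MAP[header.strip().lower()]: (value or "").strip()
            for header, value in row.items()
            if header and header.strip().lower() in HEADER_MAP
        }
        stage = lead.get("lifecyclestage", "")
        if stage and stage not in LEAD_STAGES:
            continue  # e.g. Customer or Evangelist
        if lead.get("hs_lead_status") == "Unqualified":
            continue
        leads.append(lead)  # assumption: a blank stage still counts as a lead
    return leads
```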

## Using a tool that isn't listed

The connectors named in this skill are the tested paths, not the only ones allowed. If the owner wants this flow to use a tool that isn't connected or listed, offer `build-connector`. It checks the connector directory first, falls back to Zapier otherwise, and never hand-builds against a raw API. Once the connection exists, the tool joins this skill like any other optional connector, under the same approval gates.
