# Example: Happy-path triage — 7-lead list

The list has 7 leads, so all are shown (≤10 rule). Owner's ideal customer profile (ICP): SaaS, 10–50 employees.
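
A minimal sketch of these two setup checks, the ≤10 display rule and the ICP match. The names `fits_icp` and `leads_to_show` are hypothetical. This example does not cover lists longer than 10.

```python
SHOW_ALL_MAX = 10          # the ≤10 rule
ICP_INDUSTRY = "SaaS"      # owner ICP: industry
ICP_MIN, ICP_MAX = 10, 50  # owner ICP: employee range


def fits_icp(industry: str, employees: int) -> bool:
    """Hypothetical helper: True when industry and headcount both match."""
    return industry == ICP_INDUSTRY and ICP_MIN <= employees <= ICP_MAX


def leads_to_show(ranked: list) -> list:
    """Hypothetical helper: pick which already-ranked leads to display."""
    if len(ranked) <= SHOW_ALL_MAX:
        return list(ranked)
    raise NotImplementedError("This example does not cover lists longer than 10.")


print(len(leads_to_show(list(range(7)))))  # 7
print(fits_icp("SaaS", 31))                # True (Loop Analytics headcount)
```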

---

## Ranked output

```
Here are your 7 leads, ranked by priority:

─────────────────────────────────────
1. Sarah Chen · Acme SaaS · Score: 78
   Last activity: 2 days ago (email reply)
   Sarah replied asking about API limits — evaluating for a 22-person team.
   Strong ICP fit. Lead is 12 days old (prime window). Open with her API
   question; offer a 20-min demo to walk through limits live.

2. Marcus Webb · Loop Analytics · Score: 64
   Last activity: 5 days ago (site visit)
   Visited pricing page twice this week, no reply to outreach. 31 employees,
   SaaS — good fit. Try a softer touch: share a case study instead of another
   demo ask.

3. Priya Nair · BuildFast · Score: 51
   Last activity: 9 days ago (email open)
   Opened the intro email, no reply. 18 days old — approaching stale. One
   more value-add touch (ROI one-pager) before deprioritizing.

[Leads 4–7 follow the same format, scores 30–45]
─────────────────────────────────────

Draft follow-ups for any of these? (e.g., "draft for 1 and 2")
Propose call slots? (e.g., "find times for Sarah and Marcus")
```
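
The ordering above can be sketched as a descending sort on score, followed by building each lead's header line. `Lead` and `ranked_headers` are hypothetical names, and the scores are assumed to be computed already (the scoring formula is not part of this example).

```python
from dataclasses import dataclass


@dataclass
class Lead:  # hypothetical record; score is assumed precomputed
    name: str
    company: str
    score: int


def ranked_headers(leads: list) -> list:
    """Hypothetical helper: one header line per lead, highest score first."""
    # sorted() is stable, so tied scores keep their input order.
    ordered = sorted(leads, key=lambda lead: lead.score, reverse=True)
    return [
        f"{rank}. {lead.name} · {lead.company} · Score: {lead.score}"
        for rank, lead in enumerate(ordered, start=1)
    ]


leads = [
    Lead("Priya Nair", "BuildFast", 51),
    Lead("Sarah Chen", "Acme SaaS", 78),
    Lead("Marcus Webb", "Loop Analytics", 64),
]
print(ranked_headers(leads)[0])  # 1. Sarah Chen · Acme SaaS · Score: 78
```

Numbering after the sort is what lets a reply like "draft for 1 and 2" map back to specific leads.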

---

## Follow-up draft — Sarah Chen

```
Subject: Re: API limits question

Hi Sarah,

Happy to answer the API limits question properly on a short call rather
than over email.

[Owner adds availability after booking]

Would that work?

[Owner name]
```

The draft is shown to the owner but not sent.

---

## Calendar proposal — Sarah Chen

```
Open 30-min slots (next 2 business days):
  • Thu Apr 25 · 10:00–10:30 AM
  • Thu Apr 25 · 2:00–2:30 PM
  • Fri Apr 26 · 9:00–9:30 AM

No events created — pick one and book it directly.
```
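
One way to derive such a proposal is to walk the next 2 business days in 30-minute steps and keep the steps that overlap no busy interval. In this sketch the function names are hypothetical, and the 9:00–17:00 working day, the year 2024, the start date, and the busy intervals are assumptions chosen to reproduce the three slots above. Holidays and time zones are ignored.

```python
from datetime import date, datetime, time, timedelta

SLOT = timedelta(minutes=30)
DAY_START, DAY_END = time(9), time(17)  # assumed working hours


def next_business_days(today: date, count: int) -> list:
    """Hypothetical helper: the next `count` weekdays after `today`."""
    days, day = [], today
    while len(days) < count:
        day += timedelta(days=1)
        if day.weekday() < 5:  # Monday=0 through Friday=4
            days.append(day)
    return days


def open_slots(today: date, busy: list, days: int = 2) -> list:
    """Hypothetical helper: start times of free slots. Creates no events."""
    slots = []
    for day in next_business_days(today, days):
        start = datetime.combine(day, DAY_START)
        close = datetime.combine(day, DAY_END)
        while start + SLOT <= close:
            end = start + SLOT
            # Free if the slot ends by, or starts at or after, every busy interval.
            if all(end <= b0 or start >= b1 for b0, b1 in busy):
                slots.append(start)
            start = end
    return slots


# Assumed calendar data, for illustration only.
busy = [
    (datetime(2024, 4, 25, 9, 0), datetime(2024, 4, 25, 10, 0)),
    (datetime(2024, 4, 25, 10, 30), datetime(2024, 4, 25, 14, 0)),
    (datetime(2024, 4, 25, 14, 30), datetime(2024, 4, 25, 17, 0)),
    (datetime(2024, 4, 26, 9, 30), datetime(2024, 4, 26, 17, 0)),
]
slots = open_slots(date(2024, 4, 24), busy)
for slot in slots:
    print(f"{slot:%a %b %d} · {slot:%H:%M}")
```

The function only reads busy times and returns candidates, which leaves booking to the owner.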
