# Gotchas — lead-triage

---

## Gotcha: Bare "pipeline" trigger runs full scoring when the user just wants a status check

**Why it matters:** "Pipeline" alone is ambiguous: the owner may want deal-stage totals rather than a scored call list.

### ✗ Bad
```
User: "how's my pipeline?"
Claude: [runs full scoring, returns 12-lead ranked list]
```

### ✓ Good
```
User: "how's my pipeline?"
Claude: "Quick pipeline overview (deal stages + total value) or prioritized
         call list for today?"
```
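
A minimal sketch of the ask-before-scoring rule, assuming a simple keyword check stands in for real intent detection. The keyword sets, the route names, and `route_pipeline_request` are hypothetical; only the clarifying question comes from this gotcha.

```python
import re

# Hypothetical keyword sets: tune them to how the owner actually phrases requests.
CALL_LIST_WORDS = {"call", "calls", "prioritize", "prioritized", "rank", "ranked"}
OVERVIEW_WORDS = {"overview", "stage", "stages", "total", "totals", "value"}

CLARIFYING_QUESTION = (
    "Quick pipeline overview (deal stages + total value) or prioritized "
    "call list for today?"
)


def route_pipeline_request(message: str) -> str:
    """Hypothetical router: returns "call_list", "overview", or "clarify"."""
    words = set(re.findall(r"[a-z]+", message.lower()))
    wants_calls = bool(words & CALL_LIST_WORDS)
    wants_overview = bool(words & OVERVIEW_WORDS)
    if wants_calls and not wants_overview:
        return "call_list"
    if wants_overview and not wants_calls:
        return "overview"
    # Neither or both matched: ask instead of guessing.
    return "clarify"


if route_pipeline_request("how's my pipeline?") == "clarify":
    print(CLARIFYING_QUESTION)
```

The default is `"clarify"`, so full scoring runs only when the request clearly asks for a call list.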

---

## Gotcha: Stale engagement data inflates scores

**Why it matters:** `hs_email_open` is a cumulative count with no time window, so opens from a year-old campaign make a cold lead look hot.

### ✗ Bad
```
Lead has 20 opens (all 11 months ago). Scores 25/25 on engagement.
Appears as #1. Owner calls; lead has no memory of the brand.
```

### ✓ Good
```
Count only engagement signals from the last 30 days. If all signals are
older than 30 days, set the engagement score to 0 and add this talking point:
"Engagement signals are stale (last: [date]); approach as cold outreach."
```
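
A minimal sketch of the 30-day window, assuming each engagement signal arrives with its own date (a cumulative count alone cannot be windowed). The 30-day cutoff and the 25-point maximum come from this gotcha; the 5-points-per-signal weight, `score_engagement`, and the sample dates are hypothetical.

```python
from datetime import date, timedelta
from typing import List, Optional, Tuple

WINDOW = timedelta(days=30)
MAX_SCORE = 25
POINTS_PER_SIGNAL = 5  # Hypothetical weight, not from the skill's scoring rules.


def score_engagement(
    signal_dates: List[date], today: date
) -> Tuple[int, Optional[str]]:
    """Hypothetical helper: returns (score, optional talking point)."""
    recent = [d for d in signal_dates if today - d <= WINDOW]
    if recent:
        # Only signals inside the window earn points, capped at the maximum.
        return min(MAX_SCORE, POINTS_PER_SIGNAL * len(recent)), None
    if signal_dates:
        # Signals exist but all are stale: score 0 and flag as cold outreach.
        last = max(signal_dates).isoformat()
        return 0, (
            f"Engagement signals are stale (last: {last}); "
            "approach as cold outreach."
        )
    # No signals at all: nothing to call stale.
    return 0, None


# Hypothetical lead: 20 opens, all 11 months old.
print(score_engagement([date(2024, 7, 1)] * 20, today=date(2025, 6, 1)))
```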

---

## Gotcha: Customers appear in the lead list

**Why it matters:** Calling an existing `Customer` or `Evangelist` as if they were a new lead is embarrassing for the owner.

### ✗ Bad
```
Lifecycle filter not applied → existing customer appears as #2 on the list.
```

### ✓ Good
```
Filter strictly: lifecyclestage = Lead or MQL (marketing qualified lead) only.
One exception: if the lifecycle stage is blank, include the contact with a warning flag:
"⚠ Lifecycle stage not set. Confirm this is a lead before calling."
```
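
A minimal sketch of this filter, assuming contacts are plain dicts with a `lifecyclestage` key and that Lead and MQL are stored as `lead` and `marketingqualifiedlead` (check the values in your own CRM). `filter_leads`, the `warning` field, and the sample contacts are hypothetical.

```python
from typing import Dict, List

# Assumed internal values for Lead and MQL; confirm against your CRM.
ALLOWED_STAGES = {"lead", "marketingqualifiedlead"}
BLANK_STAGE_WARNING = (
    "⚠ Lifecycle stage not set. Confirm this is a lead before calling."
)


def filter_leads(contacts: List[Dict]) -> List[Dict]:
    """Hypothetical helper: keep Lead/MQL, flag blanks, drop everything else."""
    kept = []
    for contact in contacts:
        # Treat a missing key, None, and whitespace as a blank stage.
        stage = (contact.get("lifecyclestage") or "").strip().lower()
        if stage in ALLOWED_STAGES:
            kept.append({**contact, "warning": None})
        elif not stage:
            kept.append({**contact, "warning": BLANK_STAGE_WARNING})
        # Any other stage (customer, evangelist, ...) is left out.
    return kept


# Hypothetical sample data.
contacts = [
    {"name": "A", "lifecyclestage": "lead"},
    {"name": "B", "lifecyclestage": "customer"},
    {"name": "C", "lifecyclestage": None},
]
print([c["name"] for c in filter_leads(contacts)])  # → ['A', 'C']
```

An allowlist is safer than blocking `customer` and `evangelist` by name, because any stage not on the list is excluded by default.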

---

## Gotcha: Proposing calendar slots that conflict with existing events

**Why it matters:** Proposing a time when the owner is already booked erodes trust immediately.

### ✗ Bad
```
Claude proposes "Tuesday 2–2:30 PM" without checking Calendar.
Owner already has a client call in that slot.
```

### ✓ Good
```
Fetch Calendar events for the next two business days before proposing any slot.
Only propose windows that sit at least 15 minutes clear of every existing event.
If no free window exists, say so and offer to look further out.
```
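
A minimal sketch of the buffer check, assuming events are already fetched as `(start, end)` pairs in the owner's local time. The two-business-day range and the 15-minute buffer come from this gotcha; the 9:00 to 17:00 workday, the 30-minute slot grid, both function names, and the sample dates are hypothetical, and holidays are ignored.

```python
from datetime import date, datetime, time, timedelta
from typing import List, Tuple

Interval = Tuple[datetime, datetime]

BUFFER = timedelta(minutes=15)
SLOT = timedelta(minutes=30)            # Hypothetical call length and step.
DAY_START, DAY_END = time(9), time(17)  # Hypothetical working hours.


def next_business_days(today: date, count: int = 2) -> List[date]:
    """Hypothetical helper: the next `count` weekdays after `today`."""
    days, day = [], today
    while len(days) < count:
        day += timedelta(days=1)
        if day.weekday() < 5:  # Monday=0 through Friday=4
            days.append(day)
    return days


def free_slots(events: List[Interval], today: date) -> List[Interval]:
    """Hypothetical helper: slots that clear every event by the buffer."""
    slots = []
    for day in next_business_days(today):
        start = datetime.combine(day, DAY_START)
        close = datetime.combine(day, DAY_END)
        while start + SLOT <= close:
            end = start + SLOT
            # Overlap test against each event padded by BUFFER on both sides.
            clash = any(
                start < ev_end + BUFFER and ev_start - BUFFER < end
                for ev_start, ev_end in events
            )
            if not clash:
                slots.append((start, end))
            start += SLOT
    return slots


# Hypothetical calendar: a client call on Tuesday from 2:00 to 2:30 PM.
events = [(datetime(2025, 6, 3, 14, 0), datetime(2025, 6, 3, 14, 30))]
slots = free_slots(events, today=date(2025, 6, 2))
if not slots:
    print("No free window in the next two business days. Look further out?")
```

With the sample event, the buffer also removes the 1:30 and 2:30 PM slots on Tuesday, not just the 2:00 PM one.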
