# HubSpot Scoring — lead-triage

Field names, scoring weights, and ideal customer profile (ICP) defaults.

---

## Fields to pull

| HubSpot field | Used for |
|---|---|
| `firstname`, `lastname` | Display |
| `company` | Display. Usually empty — prefer the associated company's `name`, below. |
| `email` | Follow-up draft recipient |
| `lifecyclestage` | Filter (keep Lead, MQL) |
| `hs_lead_status` | Filter (exclude Unqualified) + tie-break |
| `jobtitle` | Authority tie-break |
| `hs_buying_role` | Authority tie-break |
| `num_associated_deals` | Tie-break — a lead with pipeline attached outranks one without |
| `hs_is_unworked` | Tie-break — `true` means nobody has touched it yet |
| `createdate` | Urgency — lead age |
| `notes_last_updated` | Recency penalty. HubSpot labels this "Last Activity Date". There is no `hs_last_activity_date` on the contact object — do not look for one. |
| `num_notes` | Pre-filter for the note-body fetch below — a count alone cannot fire the keyword signal |
| `hs_sales_email_last_replied` | Engagement — reply signal |
| `hs_email_open` | Engagement — open count (use only if within 30 days) |
| `hs_analytics_last_visit_timestamp` | Engagement — site visit |
| `num_contacted_notes` | Engagement — outreach volume |
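
The two filter rows in this table can be sketched as one predicate. This is a minimal sketch, assuming HubSpot's default internal values (`lead`, `marketingqualifiedlead`, `UNQUALIFIED`) and a contact passed in as a plain dict of properties; `is_triage_candidate` is a hypothetical name.

```python
# Assumption: default HubSpot internal values. A portal with custom stages
# or statuses needs its own values here.
KEEP_STAGES = {"lead", "marketingqualifiedlead"}
EXCLUDED_STATUS = "UNQUALIFIED"


def is_triage_candidate(props: dict) -> bool:
    """Hypothetical helper: keep Leads and MQLs that are not Unqualified."""
    # Missing or null properties are treated as empty strings.
    stage = (props.get("lifecyclestage") or "").lower()
    status = (props.get("hs_lead_status") or "").upper()
    return stage in KEEP_STAGES and status != EXCLUDED_STATUS
```

An empty `hs_lead_status` passes the filter, since only Unqualified is excluded.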

### Company fit fields live on the COMPANY record, not the contact

`industry` and `numemployees` exist on the contact object but are almost never
filled in. The populated copies live on the company associated with the contact.
Pull those instead:

| COMPANY field | Used for |
|---|---|
| `name` | Display — the real company name |
| `industry` | Company fit |
| `numberofemployees` | Company fit — exact headcount |
| `hs_employee_range` | Company fit — fallback when `numberofemployees` is empty |

Fetch the associated company for each lead, then read fit from there. Only fall
back to the contact-level `industry` / `numemployees` if there is no associated
company at all.
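
One way to express this lookup order, as a minimal sketch: it assumes both records arrive as dicts of properties and that `None` means no associated company. `fit_inputs` and its output keys are hypothetical.

```python
from typing import Optional


def fit_inputs(contact: dict, company: Optional[dict]) -> dict:
    """Hypothetical helper: pick the display name, industry, and size."""
    if company is None:
        # No association at all: the only case that reads contact-level fit fields.
        return {
            "name": contact.get("company") or None,
            "industry": contact.get("industry") or None,
            "size": contact.get("numemployees") or None,
            "source": "contact",
        }
    return {
        # Prefer the company record's name for display.
        "name": company.get("name") or contact.get("company") or None,
        "industry": company.get("industry") or None,
        # Exact headcount first, then the range as a fallback.
        "size": company.get("numberofemployees")
        or company.get("hs_employee_range")
        or None,
        "source": "company",
    }
```

An associated company with an empty `industry` stays unknown; it does not borrow the contact's value.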

### The enrichment leg: when there is no associated company

When no lead in a portal has a company association, company fit scores 5 across
the board and the dimension contributes nothing. If a lead-data connector is
available (Apollo or Clay, peers per `../../../shared/connector-neutrality.md`),
fill the gap from each lead's email domain instead of scoring it flat:

1. Collect the leads with no associated company and a business email domain
   (skip gmail, outlook, yahoo, icloud and the like — nothing to enrich).
2. **Say the count and ask once.** Enrichment is metered: each row spends
   credits. *"32 leads have no company on file. Enriching them from their
   email domains costs roughly 32 credits in Clay. Go ahead?"* Run only on a
   yes for this run; a no means the flat ladder below applies to those rows.
3. Enrich by domain:
   - **Clay:** `find-and-enrich-company` per domain, reading industry and
     employee count from the returned company data points. Batch through
     `find-and-enrich-list-of-contacts` when the connector offers it for the
     whole set.
   - **Apollo:** `apollo_organizations_enrich` per domain, reading
     `industry` and `estimated_num_employees`.
4. Score company fit from the enriched values using the same table as an
   associated company. Mark those rows "fit from enrichment" in the caveats.
5. **Never write the enriched fields back to the CRM from this skill.**
   Offer it as a `crm-autopilot` hygiene run afterward, behind its write
   gate, if the owner wants the company records created.

Without a lead-data connector, or if the owner says no, skip enrichment and use
the ladder under "When the scores come out flat".
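
A minimal sketch of the collect, ask, and enrich steps. Every name here is hypothetical: `company_id` stands in for the association, `confirm` for the single question to the owner, and `enrich` for whichever connector call is in use. The free-mail list is a partial assumption.

```python
from typing import Callable

# Assumption: a partial list; extend it with other consumer mail domains.
FREE_MAIL = {"gmail.com", "outlook.com", "yahoo.com", "icloud.com"}


def enrichable_domains(leads: list) -> list:
    """One business domain per lead that has no associated company."""
    domains = []
    for lead in leads:
        if lead.get("company_id"):  # hypothetical association marker
            continue
        _, at, domain = (lead.get("email") or "").rpartition("@")
        domain = domain.strip().lower()
        if at and domain and domain not in FREE_MAIL:
            domains.append(domain)
    return domains


def enrich_gaps(
    leads: list,
    confirm: Callable[[int], bool],  # hypothetical: asks the owner once
    enrich: Callable[[str], dict],  # hypothetical: wraps the connector call
) -> dict:
    """Return {domain: fit data} in memory; nothing is written to the CRM."""
    domains = enrichable_domains(leads)
    if not domains or not confirm(len(domains)):
        return {}
    # dict.fromkeys drops repeated domains, so each one is looked up once.
    return {d: enrich(d) for d in dict.fromkeys(domains)}
```

Leads that share a domain share one lookup in this sketch, so the lead count quoted to the owner is never lower than the number of calls made.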

### Fetch note bodies for the urgency scan

The urgency keywords live in note *bodies*, and note bodies are engagements —
they never arrive with the contact property pull. `num_notes` only says a note
exists; the +15 keyword signal cannot fire unless the bodies are actually read.

How to do it without flooding the API:

1. Score every lead first *without* the note-keyword signal (provisional score).
2. Fetch associated notes only for the top ~25 leads by provisional score — or
   for every lead with `num_notes` > 0 when fewer than 25 have notes.
3. Pull via the contact → notes association and read the note body
   (`hs_note_body`). One page of notes per lead, most recent first, is enough.
4. Scan the bodies for the urgency keywords and re-score with the +15 where a
   keyword hits. Say in the caveats when notes existed but were not fetched
   (beyond the cap) rather than claiming they contained nothing.
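
The steps above can be sketched as follows, assuming `num_notes` is applied as a pre-filter before ranking and that a keyword hit is a case-insensitive substring match. `id`, `provisional`, `fetch_bodies`, and `scan_notes` are hypothetical names.

```python
from typing import Callable, Iterable

NOTE_CAP = 25
KEYWORDS = ("urgent", "asap", "deadline", "budget approved")


def scan_notes(
    leads: list,
    fetch_bodies: Callable[[str], Iterable[str]],  # hypothetical: one page of hs_note_body
    cap: int = NOTE_CAP,
) -> tuple:
    """Return (ids with a keyword hit, ids whose notes were not fetched)."""
    # Assumption: drop leads without notes first, then rank what is left.
    with_notes = [lead for lead in leads if int(lead.get("num_notes") or 0) > 0]
    with_notes.sort(key=lambda lead: lead["provisional"], reverse=True)

    hits = set()
    for lead in with_notes[:cap]:
        text = "\n".join(fetch_bodies(lead["id"])).lower()
        if any(keyword in text for keyword in KEYWORDS):
            hits.add(lead["id"])

    # Leads beyond the cap belong in the caveats as "not fetched".
    return hits, [lead["id"] for lead in with_notes[cap:]]
```

The second return value keeps "not fetched" distinct from "fetched, no keyword". A substring match also fires on phrases like "not urgent", so a hit is worth a glance before it is quoted to the owner.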

---

## Scoring model (0–100 composite)

Four dimensions, each 0–25. Sum for composite.

### Engagement (0–25)
Only count signals from the last 30 days. Older signals score 0.

| Signal | Points |
|---|---|
| Email reply in last 14 days | +15 |
| Email open in last 7 days (no reply) | +8 |
| Site visit in last 7 days | +5 |
| >3 outreach attempts, no reply | −5 |
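
A minimal sketch of this table, with three assumptions: "no reply" means no reply in the last 30 days, the result is clamped to 0–25, and a last-open timestamp is available (`hs_email_open` is only a count). The function and parameter names are hypothetical.

```python
from datetime import datetime, timedelta
from typing import Optional


def within(ts: Optional[datetime], now: datetime, days: int) -> bool:
    """True when ts is set and no more than `days` days old."""
    return ts is not None and now - ts <= timedelta(days=days)


def engagement_score(
    now: datetime,
    last_reply: Optional[datetime] = None,
    last_open: Optional[datetime] = None,  # assumption: an open timestamp is available
    last_visit: Optional[datetime] = None,
    attempts: int = 0,
) -> int:
    # Assumption: a reply older than 30 days counts as "no reply".
    replied = within(last_reply, now, 30)
    score = 0
    if within(last_reply, now, 14):
        score += 15
    if not replied and within(last_open, now, 7):
        score += 8
    if within(last_visit, now, 7):
        score += 5
    if not replied and attempts > 3:
        score -= 5
    return max(0, min(25, score))  # assumption: clamp to the dimension's range
```

The reply and open rows are mutually exclusive, so the highest reachable score is 15 + 5 = 20.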

### Company fit (0–25)
Default ICP if owner hasn't stated one: any industry, 1–50 employees.

| Match | Points |
|---|---|
| Industry + size both match ICP | 25 |
| Size matches, industry unknown | 15 |
| Industry matches, size unknown | 12 |
| Neither matches or both unknown | 5 |
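
Each input has three states (match, mismatch, unknown), which a short sketch makes explicit. The table has no row for one match plus one known mismatch; this sketch returns `None` for that case. It assumes size is already an integer headcount. `fit_score` and its parameters are hypothetical.

```python
from typing import Optional


def fit_score(
    industry: Optional[str],
    size: Optional[int],
    icp_industries: Optional[set] = None,  # lowercase names; None means any industry
    icp_size: tuple = (1, 50),
) -> Optional[int]:
    # Each check is True (match), False (mismatch), or None (unknown).
    industry_ok = None
    if industry:
        industry_ok = icp_industries is None or industry.lower() in icp_industries
    size_ok = None if size is None else icp_size[0] <= size <= icp_size[1]

    if industry_ok and size_ok:
        return 25
    if size_ok and industry_ok is None:
        return 15
    if industry_ok and size_ok is None:
        return 12
    if industry_ok or size_ok:
        # One match plus one known mismatch: the table has no row for it.
        return None
    return 5
```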

### Urgency (0–25)

| Signal | Points |
|---|---|
| Note body contains "urgent", "ASAP", "deadline", or "budget approved" (requires the note-body fetch above; `num_notes` alone cannot fire this) | +15 |
| Lead age 7–21 days (prime follow-up window) | +10 |
| Lead age <7 days | +5 |
| Lead age >60 days | −5 |
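
A minimal sketch, assuming lead age is counted in whole days from `createdate`, ages 22–60 (which have no row) add nothing, and the result is clamped to 0–25. `urgency_score` and its parameters are hypothetical.

```python
def urgency_score(age_days: int, keyword_hit: bool = False) -> int:
    """Hypothetical helper: keyword signal plus one lead-age band."""
    score = 15 if keyword_hit else 0
    if age_days < 7:
        score += 5
    elif age_days <= 21:
        score += 10  # prime follow-up window
    elif age_days > 60:
        score -= 5
    # Assumption: ages 22 to 60 add nothing, and the total is clamped.
    return max(0, min(25, score))
```

With the clamp in place, a 90-day-old lead scores 0 without a keyword and 15 − 5 = 10 with one, so the re-score should recompute the dimension rather than add 15 to the provisional total.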

### Recency penalty (subtracted from composite)

| Last activity | Subtract |
|---|---|
| <24 hours ago | 25 |
| 1–3 days ago | 10 |
| 4–7 days ago | 5 |
| >7 days ago | 0 |
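
The penalty and the final sum might look like this. It is a sketch under three assumptions: elapsed time is bucketed in whole days, an empty `notes_last_updated` carries no penalty, and the composite is floored at 0. Both function names are hypothetical.

```python
from datetime import datetime
from typing import Optional


def recency_penalty(last_activity: Optional[datetime], now: datetime) -> int:
    """Points to subtract, returned as a positive number."""
    if last_activity is None:
        return 0  # assumption: no logged activity means no penalty
    days = (now - last_activity).days  # whole days elapsed; 0 means under 24 hours
    if days < 1:
        return 25
    if days <= 3:
        return 10
    if days <= 7:
        return 5
    return 0


def composite(engagement: int, fit: int, urgency: int, penalty: int) -> int:
    # Assumption: floor at 0 so a recent touch cannot push the score negative.
    return max(0, engagement + fit + urgency - penalty)
```

For example, engagement 20, fit 25, and urgency 10 with last activity two days ago gives 20 + 25 + 10 − 10 = 45.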

---

## Custom ICP (runtime override)

If the owner states an ICP at runtime ("focus on SaaS, 10–100 employees"), apply it for that session only.
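
One way to keep the override from leaking into later sessions is an immutable default that each session copies. This is a minimal sketch; the `ICP` class and its fields are hypothetical.

```python
from dataclasses import dataclass, replace
from typing import Optional


@dataclass(frozen=True)
class ICP:
    """Hypothetical ICP record; frozen so the default cannot be mutated."""

    industries: Optional[frozenset] = None  # None means any industry
    min_size: int = 1
    max_size: int = 50


DEFAULT_ICP = ICP()

# "focus on SaaS, 10-100 employees": a new object for this session only.
session_icp = replace(
    DEFAULT_ICP, industries=frozenset({"saas"}), min_size=10, max_size=100
)
```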

---

## When the scores come out flat

A CRM with no logged engagement scores every lead the same: ten leads, ten
identical composites of 0. Sorting
identical scores produces arbitrary order, and presenting that as a priority
list is worse than saying nothing.

**Check for this before showing a ranked list.** If the top and bottom composite
differ by less than 10 points, the model has not separated anything. Say so
plainly:

> *"These leads score almost identically — your CRM has no logged emails, calls,
> or site visits for them, so the engagement and fit signals are all empty. Here
> they are ordered by what the CRM does know."*

Then order by this ladder instead of by composite, and label it as such:

1. `hs_lead_status` — `NEW` before `IN_PROGRESS` before empty
2. `hs_is_unworked` = `true` — nobody has touched it yet
3. `hs_buying_role` — contains `DECISION_MAKER`, then `CHAMPION`, then the rest
4. `jobtitle` — seniority words (VP, Director, Head, Chief, Owner, Manager)
5. `num_associated_deals` ≥ 1 — pipeline already attached
6. `createdate` — newest first

**Never present ladder order as a score.** Show it as "ordered by CRM signal"
and drop the numeric score column entirely, so the owner is not reading
precision that does not exist.
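
A minimal sketch of the flat check, the ladder, and the dropped score column together. It assumes properties arrive as strings, `createdate` is ISO 8601, any other `hs_lead_status` ranks with empty, and all seniority words count equally. The `score` key and the function names are hypothetical.

```python
import re
from datetime import datetime

FLAT_SPREAD = 10
STATUS_RANK = {"NEW": 0, "IN_PROGRESS": 1}  # assumption: anything else ranks 2
SENIORITY = re.compile(r"\b(VP|Director|Head|Chief|Owner|Manager)\b", re.IGNORECASE)


def ladder_key(lead: dict) -> tuple:
    """Ascending sort key with one element per rung; smaller sorts first."""
    role = lead.get("hs_buying_role") or ""
    role_rank = 0 if "DECISION_MAKER" in role else 1 if "CHAMPION" in role else 2
    # Assumption: ISO 8601; "Z" is rewritten for Python versions before 3.11.
    created = datetime.fromisoformat(lead["createdate"].replace("Z", "+00:00"))
    return (
        STATUS_RANK.get(lead.get("hs_lead_status"), 2),
        str(lead.get("hs_is_unworked")).lower() != "true",  # False sorts first
        role_rank,
        SENIORITY.search(lead.get("jobtitle") or "") is None,
        int(lead.get("num_associated_deals") or 0) < 1,
        -created.timestamp(),  # negated so the newest lead comes first
    )


def order_for_display(leads: list) -> tuple:
    """Return (label, rows); ladder rows carry no score."""
    scores = [lead["score"] for lead in leads]
    if scores and max(scores) - min(scores) < FLAT_SPREAD:
        rows = [
            {k: v for k, v in lead.items() if k != "score"}
            for lead in sorted(leads, key=ladder_key)
        ]
        return "ordered by CRM signal", rows
    return "ranked by score", sorted(leads, key=lambda lead: lead["score"], reverse=True)
```

Tuples compare element by element, so a rung only matters when every rung above it ties.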
