---
name: marketing-monday
description: Delivers the weekly growth briefing as one merged read — whether the growth engine is working, what customers are saying in public and private, what competitors actually changed, and the three growth actions worth taking this week. The growth twin of the Monday brief, chaining growth-pulse and review-reputation and adding a web-native competitor scan, merged into a single page rather than three reports. Offers to run on a weekly cadence once, and sets it up on a yes. Use this whenever the owner wants a recurring or one-off growth check, including phrasings like "how's marketing doing," "growth check for the week," "give me my Monday growth brief," "what should I be doing about growth this week," "are we winning or losing out there," or "set up a weekly marketing update." Reach for it when the owner asks how the business is growing rather than how it is paying its bills.
---

Run the weekly growth briefing by chaining two skills (`growth-pulse` for whether the engine is working, `review-reputation` for what customers are saying) and then adding a web-native competitor scan. The three parts feed one merged brief; this is not three reports stapled together.

Connectors: any one of PayPal, Shopify, or HubSpot is enough to run. Apollo, Clay, Mailchimp, Square, Stripe, and TikTok Ads each add a layer.

TikTok Ads contributes the paid layer to Step 1 through `growth-pulse`: last week's spend, results, and cost per result beside the sales trend. Report these as the platform's own claim next to the CRM's lead count, never blended with it (`../growth-pulse/reference/data_sources.md`).

Mailchimp contributes the email channel to Step 1: campaign analytics with revenue attribution and audience-growth numbers. Its `get_capabilities` call needs `user_request` and a `category` (`../../shared/connector-call-shapes.md`). Mailchimp is read-only in this brief: nothing is drafted or sent from here, and its attributed revenue is reported as the email channel's own claim beside the platform and CRM numbers, never blended into one figure.

With no connectors at all, work from CSV exports and pasted reviews; the competitor scan is web-native and needs no connector either way.
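
A minimal sketch of the "never blended" rule, assuming each number has already been pulled. The `Claim` record, the `side_by_side` helper, and the sample values are hypothetical, not a connector's real response shape.

```python
from dataclasses import dataclass


# Hypothetical record: one number plus the system that claims it.
@dataclass(frozen=True)
class Claim:
    source: str
    metric: str
    value: float


def side_by_side(claims: list[Claim]) -> list[str]:
    """Render one labeled line per claim; values are never summed across sources."""
    return [f"{c.source} reports {c.metric}: {c.value:,.0f}" for c in claims]


# Placeholder numbers for illustration only.
claims = [
    Claim("TikTok Ads", "results", 42),
    Claim("HubSpot", "new leads", 30),
    Claim("Mailchimp", "attributed revenue", 1800),
]
lines = side_by_side(claims)
```

Keeping the source on every line stops two systems that may be counting the same customer from being added together.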

Default window: the last 7 days for the pulse, the last 90 days for reviews, and since the last run for the competitor watchlist.
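
One way to compute those windows, as a sketch. The `default_windows` helper is hypothetical.

```python
from datetime import date, timedelta


def default_windows(today: date, last_run: date) -> dict[str, tuple[date, date]]:
    """Hypothetical helper: return a (start, end) pair for each leg of the brief."""
    pulse_start = today - timedelta(days=7)
    return {
        "pulse": (pulse_start, today),
        "reviews": (today - timedelta(days=90), today),
        "competitors": (last_run, today),
    }
```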

## Step 1 — Is the engine working (growth-pulse)

Trigger the `growth-pulse` skill workflow. Pull every connector in one parallel batch; a serial run is a wait nobody sits through twice.

**In:** whatever is connected, or exports. **Out:** channel trend, funnel conversion, campaign return, product performance, and sentiment, each with a status. Mark anything missing "n/a" rather than silently dropping it.
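
A sketch of the parallel pull, assuming each connector is wrapped in a zero-argument function. `pull_all` and the two stand-in fetchers are hypothetical; the point is that a failed source becomes a named "n/a" instead of a missing row.

```python
from concurrent.futures import ThreadPoolExecutor
from typing import Any, Callable


def pull_all(fetchers: dict[str, Callable[[], Any]]) -> tuple[dict[str, Any], list[str]]:
    """Hypothetical helper: run every fetcher at once, return (data, failed names)."""
    data: dict[str, Any] = {}
    failed: list[str] = []
    if not fetchers:  # ThreadPoolExecutor rejects max_workers=0
        return data, failed
    with ThreadPoolExecutor(max_workers=len(fetchers)) as pool:
        futures = {name: pool.submit(fn) for name, fn in fetchers.items()}
        for name, future in futures.items():
            try:
                data[name] = future.result()
            except Exception:
                data[name] = "n/a"   # visible gap in the brief
                failed.append(name)  # named in the sources line
    return data, failed


# Hypothetical stand-ins for real connector calls; values are placeholders.
def fetch_shopify() -> dict[str, int]:
    return {"orders": 12}


def fetch_hubspot() -> dict[str, int]:
    raise TimeoutError("connector did not respond")


data, failed = pull_all({"Shopify": fetch_shopify, "HubSpot": fetch_hubspot})
```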

**Handoff:** carry forward the single sentence that explains the period, plus the biggest drop-off in the funnel and any product carrying the whole trend. Do not carry the full five-view dashboard into the merged brief.
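
A minimal sketch of finding the biggest drop-off, assuming "biggest" means the largest percentage loss between adjacent stages. The function, stage names, and counts are hypothetical.

```python
from typing import Optional


def biggest_dropoff(funnel: list[tuple[str, int]]) -> Optional[tuple[str, str, float]]:
    """Hypothetical helper: return (from_stage, to_stage, share_lost) for the worst step."""
    worst: Optional[tuple[str, str, float]] = None
    for (stage, count), (next_stage, next_count) in zip(funnel, funnel[1:]):
        if count == 0:
            continue  # an empty stage has no conversion rate
        loss = 1 - next_count / count
        if worst is None or loss > worst[2]:
            worst = (stage, next_stage, loss)
    return worst


# Placeholder counts for illustration only.
funnel = [("visits", 1000), ("leads", 400), ("quotes", 100), ("won", 50)]
print(biggest_dropoff(funnel))  # ('leads', 'quotes', 0.75)
```

Ranking by share lost rather than raw count keeps the top of the funnel from winning just because it is the largest stage.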

**No gate here.** The command was invoked; run it. Reading data is not an approval-worthy action.

## Step 2 — What customers are saying (review-reputation)

Trigger the `review-reputation` skill workflow.

**In:** public reviews, PayPal disputes, HubSpot tickets, complaint-language email threads, and pasted or exported reviews when nothing reads them directly. **Out:** three to five themes with verbatim quotes, reviews needing a reply, and customers who have gone quiet.

**Handoff:** carry forward the themes and the rating direction. Carry the drafted replies as a separate approval queue, not as brief content.

**Gate:** nothing posts publicly without the owner reading it first, one review at a time. This gate survives the chain intact — a merged brief does not become blanket approval to reply on the owner's behalf.
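
A sketch of that gate, with hypothetical `ask_owner` and `post` callbacks. Each draft needs its own explicit yes; anything else leaves it unposted.

```python
from typing import Callable, Optional


def process_reply_queue(
    drafts: dict[str, str],
    ask_owner: Callable[[str, str], Optional[str]],  # hypothetical: shows one draft, returns the answer
    post: Callable[[str, str], None],                # hypothetical: publishes one reply
) -> list[str]:
    """Post only the replies the owner approves one by one; return their review IDs."""
    posted: list[str] = []
    for review_id, text in drafts.items():
        # Approval never carries over: a yes covers this review only.
        if ask_owner(review_id, text) == "yes":
            post(review_id, text)
            posted.append(review_id)
    return posted
```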

If the quiet-customer list is worth working, point at `/reactivate` rather than starting win-back drafts inside this brief.

## Step 3 — What competitors did (web research)

Run this leg inline — it needs no connector. Check the owner's saved watchlist of competitors (or ask for three or four names the first time, then save them) and scan public sources: their site and pricing pages, social and ad activity, job postings, and any press. Add HubSpot win-loss notes when HubSpot is connected.

**Out:** what changed, with observed facts and inferences labeled separately and everything dated. Never present an inference as an observation.

**Handoff:** carry forward only material changes. Report a quiet week as a quiet week: three lines, no padding. That honesty is what makes the brief land hard in the week when something real does happen.
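
One possible shape for this section, as a sketch. The `Finding` record and its `material` flag are hypothetical.

```python
from dataclasses import dataclass
from datetime import date


# Hypothetical record for one scan result.
@dataclass(frozen=True)
class Finding:
    competitor: str
    kind: str  # "observed" or "inferred"
    seen_on: date
    text: str
    material: bool


def competitor_section(findings: list[Finding]) -> list[str]:
    """Keep material changes only; label and date every line."""
    material = [f for f in findings if f.material]
    if not material:
        return ["Nothing material changed."]
    return [
        f"[{f.kind}, {f.seen_on.isoformat()}] {f.competitor}: {f.text}"
        for f in material
    ]
```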

**Gate:** nothing acts on the intel. A price move or a campaign is the owner's decision.

## Step 4 — Merge into one brief

This is the step that makes the command worth having, so do not shortcut it.

The output is **one page**, not three sections handed over intact. Read the three inputs together and find where they explain each other. The connections that usually matter:

- Sentiment sliding while revenue holds is the early warning that shows up in revenue two months out.
- A competitor's price move against a product whose margin is already thin is a decision, not a note.
- Falling win rate with strong lead volume, plus review complaints about response time, is one story told twice.
- A quiet-customer list growing alongside a new competitor location is churn with a named cause.
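
The four patterns above can be sketched as rules that fire only when all of their signals appear together. The signal names are hypothetical, and deciding whether a signal is present is still a judgment call made while reading the three inputs.

```python
# Hypothetical signal names; most rules combine evidence from different legs of the brief.
RULES: list[tuple[set[str], str]] = [
    ({"sentiment_sliding", "revenue_holding"},
     "Early warning: revenue may follow sentiment"),
    ({"competitor_price_move", "thin_margin"},
     "Decision needed on pricing"),
    ({"win_rate_falling", "lead_volume_strong", "response_time_complaints"},
     "One story: slow response is losing deals"),
    ({"quiet_list_growing", "new_competitor_location"},
     "Churn with a named cause"),
]


def find_connections(signals: set[str]) -> list[str]:
    """Return the message for every rule whose signals are all present."""
    return [message for needed, message in RULES if needed <= signals]
```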

Structure:

1. **Headline:** the one thing that matters this week, in a sentence
2. **How growth performed:** the numbers, each with its comparison
3. **What customers said:** themes with verbatim quotes
4. **What changed around you:** competitor moves, observed and dated
5. **Do these three things this week:** exactly three whenever action is warranted, ranked by size of impact

Every action states what to do, the number from this brief that justifies it, and roughly what it is worth. Rank by impact, not by ease: an owner like Ray Okonkwo can judge what is easy, but only the brief can tell him what is big.

If the honest answer is that nothing needs to change, say that instead of filling the three slots. A brief that manufactures three actions every week trains the owner to ignore all of them.
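
A minimal sketch of the action rules, assuming each candidate carries a rough value estimate in one currency. `Action` and `top_actions` are hypothetical names.

```python
from dataclasses import dataclass


# Hypothetical record; est_value is assumed to be a rough money estimate.
@dataclass(frozen=True)
class Action:
    what: str
    evidence: str  # the number from this brief that justifies it
    est_value: float


def top_actions(candidates: list[Action]) -> list[str]:
    """Drop unsupported actions, rank by impact, and keep at most three."""
    supported = [a for a in candidates if a.evidence and a.est_value > 0]
    if not supported:
        return ["Nothing needs to change this week."]
    supported.sort(key=lambda a: a.est_value, reverse=True)
    return [f"{a.what} ({a.evidence}; worth ~{a.est_value:,.0f})" for a in supported[:3]]
```

There is deliberately no effort field, so ease cannot leak into the ranking.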

## Step 5 — Offer the cadence, once

Offer to run this weekly. Ask once. On a yes, set the schedule and confirm the day and time. On a no or no answer, move on and do not ask again in the same run.

Each scheduled run compares against the previous one and then becomes the new baseline, because change means something only against a baseline.
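
A sketch of the compare-and-roll step, assuming metrics are stored as a flat name-to-number mapping between runs. `compare_and_roll` is hypothetical, as is marking a metric with no usable prior value "n/a".

```python
from typing import Optional


def compare_and_roll(
    current: dict[str, float], baseline: Optional[dict[str, float]]
) -> tuple[dict[str, str], dict[str, float]]:
    """Hypothetical helper: return (percent change per metric, baseline for next run)."""
    changes: dict[str, str] = {}
    for metric, value in current.items():
        previous = (baseline or {}).get(metric)
        # Assumption: a missing or zero prior value has no meaningful percent change.
        changes[metric] = f"{(value - previous) / previous:+.0%}" if previous else "n/a"
    return changes, dict(current)  # copy, so later edits cannot alter the baseline
```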

## Approval gates (must hold)

- No public review response posts without per-review approval.
- No win-back message sends from this command — that is `/reactivate`.
- No pricing or campaign action is taken on competitor intel. Recommend and stop.
- The cadence is set only on an explicit yes.
- If a connector fails, name it in the sources line and continue. A named gap is information; a silent one looks like good news.

## What not to do

- **Do not staple three reports together.** One merged brief with three actions at the end is the deliverable. If the output reads as a growth section, then a review section, then a competitor section with no connective sentence between them, it failed.
- **Do not pad a quiet week.** Saying "Nothing material changed" protects the brief's credibility for the week when something does change.
- **Do not invent attribution or a competitor move.** Both get repeated to other people, so an invented one spreads.
- **Do not report CRM forecast value as revenue.** Deal values are hopes; invoices are facts.
- **Do not ask about the schedule more than once.**
- **Do not exceed three actions.** Four is a to-do list nobody works.
- **Do not read expenses or margin from the QuickBooks P&L summary.** Its `totalExpenses` can be zero against real rows; total the rows or `monthlyBreakdown` (`../../shared/quickbooks-report-traps.md`, Trap 2).

## Output

One page in chat, with the three actions last. Offer once to save it as a file or post it to Slack, then stop asking.

Also deliver the merged brief per the owner's stored output preference — never default to a markdown file. Check the `## Business context` block's `Output preference` (shared style guide rule, `../../shared/artifact-style.md`):

- **Visual artifact (the default):** render the brief as an HTML page in the house style. One page, mirroring the merge: growth stat tiles for the headline numbers, a sentiment-themes panel with verbatim quotes, the competitor-changes list dated and labeled observed vs. inferred, and a three-actions panel last. The chat summary stays — the artifact is additive, never the only copy.
- **docx / md / notion / canva preference:** deliver the same content in that form: a DOCX or markdown file, a Notion page created via the connector (named destination, never overwriting), or a Canva Doc created via the Canva connector (a new design each run, named with the date; tables become lists). If Notion or Canva is not connected, fall back to the visual artifact and tell the owner that is why.
- **Best for skill:** use the visual artifact — a weekly brief is scanned, not filed.
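
The routing above can be sketched as a small lookup. `resolve_output` is hypothetical. The `## Business context` block stores the preference as one of `visual artifacts`, `docx`, `md`, `notion`, `canva` or `best for skill`.

```python
from typing import Optional


def resolve_output(preference: Optional[str], connected: set[str]) -> tuple[str, Optional[str]]:
    """Hypothetical helper: return (format, reason to tell the owner on a fallback)."""
    pref = (preference or "").strip().lower()
    if pref in {"docx", "md"}:
        return pref, None
    if pref in {"notion", "canva"}:
        # The caller passes connected as lowercase connector names.
        if pref in connected:
            return pref, None
        return "visual artifact", f"{pref.title()} is not connected"
    # Unset, "visual artifacts", and "best for skill" all land on the default.
    return "visual artifact", None
```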

## Closing offer

End with one line on what was delivered — the week's headline and the three actions. Then offer the single most relevant next step with its exact trigger phrase, usually "win back quiet customers" (`/reactivate`) when the quiet-customer list is worth working. Offer at most two others drawn from the router's table, such as "what should I promote?" (`content-strategy`) or "who should I call?" (`lead-triage`). Three offers maximum, and never re-offer something the owner already declined this session.
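
A sketch of the offer limits, assuming candidates arrive already ordered by relevance. `closing_offers` is a hypothetical name.

```python
def closing_offers(ranked: list[str], declined: set[str]) -> list[str]:
    """Hypothetical helper: skip anything declined this session, then cap at three."""
    # Assumption: ranked is ordered most relevant first.
    return [offer for offer in ranked if offer not in declined][:3]


offers = closing_offers(
    ["win back quiet customers", "what should I promote?", "who should I call?"],
    declined={"what should I promote?"},
)
```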

## Using a tool that isn't listed

The connectors named in this skill are the tested paths, not a wall. If the owner wants this flow to use a tool that isn't connected or listed, offer `build-connector` — it checks the connector directory first and connects through Zapier otherwise, never hand-building against a raw API. Once the connection exists, the tool joins this skill like any other optional connector, under the same approval gates.
