---
name: month-end-prep
description: >
  Reconciles the accounting ledger (MYOB, NetSuite, QuickBooks, Xero, or Zoho
  Books) against PayPal, Shopify, Square, and Stripe settlements, flags
  transactions that need attention, suspicious duplicates, and missing
  receipts, then writes a plain-English P&L narrative and exports a close
  packet (xlsx + one-page PDF). This is the first link of the /close-month
  command; a request to close the month or the books routes there, and the
  command runs this skill before refreshing the forecast and distributing
  the packet. Use this skill directly only when the owner wants the
  reconciliation alone, with no forecast refresh and no distribution: "just
  reconcile, no packet," "what's missing from the books," "flag the
  duplicates and missing receipts," or "write the P&L narrative for this
  month."
---

# Month End Prep

## Quick start

Connect your bookkeeping ledger and at least one payment processor, then say "let's
close the month" (which runs this skill through `/close-month`) or "just reconcile, no
packet" (which runs it alone). Claude walks you through the checklist, pausing for your
input at each gate.

Any connected ledger runs the close. Each has a reference file for its reads and
its "needs attention" signal: [reference/quickbooks-reconcile.md](reference/quickbooks-reconcile.md),
[reference/xero-reconcile.md](reference/xero-reconcile.md),
[reference/zoho-books-reconcile.md](reference/zoho-books-reconcile.md); NetSuite and MYOB
are in [reference/v2_sources.md](reference/v2_sources.md). Ledgers are peers
(`../../shared/connector-neutrality.md`): if two are connected, ask which holds the
books being closed, read the other only for what it uniquely holds, and never sum a
figure across both.

Every amount is in the business's currency (`../../shared/currency-and-locale.md`).
The thresholds below (0.50, 0.01, 25) are in that currency.

If a connector is missing, Claude falls back to asking for a CSV export — it won't
silently skip a step.

## Workflow

Work through these steps in order. Each step has a completion state; don't advance
until the current step is settled.

### Step 1 — Agree on the target month

Ask the user which month to close. Default to the prior calendar month if they don't
specify. Confirm before pulling any data.
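
The default month is easy to get wrong in January, when the prior month belongs to the
previous year. A minimal sketch of the date range to propose; `prior_month_range` is a
hypothetical helper name, not a connector call.

```python
from datetime import date, timedelta


def prior_month_range(today: date) -> tuple[date, date]:
    """Hypothetical helper: first and last day of the month before `today`."""
    # The day before the 1st of this month is the last day of the prior month.
    last = today.replace(day=1) - timedelta(days=1)
    return last.replace(day=1), last


start, end = prior_month_range(date(2025, 1, 15))
print(start, end)  # 2024-12-01 2024-12-31
```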

### Step 2 — Pull the ledger's P&L and register

Fetch:
- Profit & Loss report for the target month (revenue, COGS, gross margin, operating
  expenses, net income)
- The register, as the ledger's reference file defines it. QuickBooks: the
  transaction list, every income and expense line. Xero: bills, invoices, and the
  bank-transaction queue, with that scope stated in the packet. Zoho Books: invoices,
  expenses, and purchase orders, with the P&L itself coming from an export because the
  connector has no report endpoint.

Flag immediately, using the ledger's own "needs attention" signal:
- **QuickBooks** — uncategorized lines ("Uncategorized," blank, "Ask My Accountant")
  and its Needs Review flag
- **Xero** — bank lines still unreconciled at month end
- **Zoho Books** — the `uncategorized_transactions` count on each bank account

Present the count ("14 transactions need attention") and list them for the user to
resolve in the ledger before proceeding. Don't advance with open items unless the
user explicitly says "skip for now."
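
One way to turn the three signals into a single count is sketched here. The function
name and the `category`, `needs_review`, and `reconciled` keys are assumptions for
illustration; the real field names live in each ledger's reference file. Only
`uncategorized_transactions` comes from the list of signals.

```python
def needs_attention_count(ledger: str, records: list[dict]) -> int:
    """Hypothetical helper: count open items using the ledger's own signal."""
    if ledger == "quickbooks":
        # Records are transaction lines; `category` and `needs_review` are assumed keys.
        open_labels = {"", "uncategorized", "ask my accountant"}
        return sum(
            1
            for r in records
            if (r.get("category") or "").strip().lower() in open_labels
            or r.get("needs_review", False)
        )
    if ledger == "xero":
        # Records are bank lines; `reconciled` is an assumed key.
        return sum(1 for r in records if not r["reconciled"])
    if ledger == "zoho_books":
        # Records are bank accounts, each carrying its own count.
        return sum(r["uncategorized_transactions"] for r in records)
    # Fail loudly rather than report a false zero for an unmapped ledger.
    raise ValueError(f"no attention signal mapped for {ledger}")


lines = [
    {"category": "Rent"},
    {"category": None},
    {"category": "Ask My Accountant"},
    {"category": "Meals", "needs_review": True},
]
print(needs_attention_count("quickbooks", lines))  # 3
```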

See [reference/quickbooks-reconcile.md](reference/quickbooks-reconcile.md),
[reference/xero-reconcile.md](reference/xero-reconcile.md), and
[reference/zoho-books-reconcile.md](reference/zoho-books-reconcile.md) for field
mappings and API notes.

### Step 3 — Pull payment processor settlements

Fetch settlement reports from PayPal, Square, Stripe, or Shopify — whichever are
connected — for the same calendar month.

**Check the bank feed first.** When a processor pays out through a bank feed, the
payout is already a ledger line and the question is whether it has been matched.
Find unreconciled bank lines naming a processor and list them per processor as the
action items before doing any CSV match. This applies to any ledger that carries a
bank feed with a reconciled state — the usual case in Xero, and QuickBooks bank-feed
lines when the connector exposes them. MYOB holds no bank side, and Zoho Books exposes
balances but no bank-transaction list, so a MYOB or Zoho Books close goes straight to
the CSV match below.
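
A sketch of the bank-feed pass, assuming each bank line has hypothetical `description`
and `reconciled` keys and that the processor's name appears as a word in the
description.

```python
import re
from collections import defaultdict

PROCESSORS = ("paypal", "square", "stripe", "shopify")


def unreconciled_payouts(bank_lines: list[dict]) -> dict[str, list[dict]]:
    """Hypothetical helper: group unreconciled bank lines by the processor they name."""
    found = defaultdict(list)
    for line in bank_lines:
        if line["reconciled"]:  # assumed key
            continue
        # Compare whole words so "Squarespace" is not read as "Square".
        words = set(re.findall(r"[a-z]+", line["description"].lower()))
        for name in PROCESSORS:
            if name in words:
                found[name].append(line)
                break
    return dict(found)


feed = [
    {"description": "STRIPE TRANSFER", "reconciled": False},
    {"description": "PAYPAL TRANSFER", "reconciled": True},
    {"description": "Squarespace subscription", "reconciled": False},
]
print(list(unreconciled_payouts(feed)))  # ['stripe']
```

Banks may abbreviate processor names, so an empty result is not proof that every payout
is matched.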

**Compare net to net, or every line looks broken.** The ledger records the net bank
deposit; the processor's report shows the gross sale. Match those directly and every
row shows a discrepancy the exact size of the fee. Use the processor's **net payout**
(gross minus fees) — see [reference/gotchas.md](reference/gotchas.md).
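
A worked example with made-up amounts shows the effect: matching on gross leaves a gap
equal to the fee, and matching on net leaves none. It assumes a payout with no refunds
or other adjustments.

```python
from decimal import Decimal

# Illustrative figures only; assumes no refunds or adjustments in the payout.
gross = Decimal("1000.00")
fees = Decimal("29.30")
bank_deposit = Decimal("970.70")

net_payout = gross - fees

print(gross - bank_deposit)       # 29.30 (false discrepancy, exactly the fee)
print(net_payout - bank_deposit)  # 0.00
```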

Match each settlement deposit against the ledger's bank deposit line:
- **Match** (amounts agree, dates within 2 days of each other) → mark as reconciled
- **Difference < 0.50** → rounding or fee noise; note but don't flag
- **Difference ≥ 0.50** → flag with the delta amount
- **Settlement exists, no ledger deposit** → flag as "missing in the ledger"
- **Ledger deposit exists, no settlement** → flag as "deposit not in processor data"
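
The five outcomes can be sketched as follows. `Line` and `reconcile` are hypothetical
names, settlement amounts are assumed to be net payouts, and both lists are assumed to
be filtered to one processor. The closest-amount-first pairing is a choice made for
this sketch, not a rule of the skill.

```python
from dataclasses import dataclass
from datetime import date
from decimal import Decimal


@dataclass(frozen=True)
class Line:  # hypothetical record shape
    ref: str
    posted: date
    amount: Decimal  # net payout for settlements, deposit amount for the ledger


def reconcile(settlements: list[Line], deposits: list[Line]) -> list[tuple]:
    """Return (settlement ref, deposit ref, status) rows."""
    # Every pair within 2 days, smallest amount gap first, so exact matches win.
    candidates = sorted(
        (abs(d.amount - s.amount), i, j)
        for i, s in enumerate(settlements)
        for j, d in enumerate(deposits)
        if abs((d.posted - s.posted).days) <= 2
    )
    used_s, used_d, rows = set(), set(), []
    for gap, i, j in candidates:
        if i in used_s or j in used_d:
            continue  # each line is paired at most once
        used_s.add(i)
        used_d.add(j)
        if gap == 0:
            status = "reconciled"
        elif gap < Decimal("0.50"):
            status = "note: rounding or fee"
        else:
            status = f"flag: delta {deposits[j].amount - settlements[i].amount}"
        rows.append((settlements[i].ref, deposits[j].ref, status))
    rows += [(s.ref, None, "missing in the ledger")
             for i, s in enumerate(settlements) if i not in used_s]
    rows += [(None, d.ref, "deposit not in processor data")
             for j, d in enumerate(deposits) if j not in used_d]
    return rows


settlements = [
    Line("S1", date(2025, 3, 3), Decimal("970.70")),
    Line("S2", date(2025, 3, 10), Decimal("500.00")),
    Line("S3", date(2025, 3, 20), Decimal("200.00")),
]
deposits = [
    Line("D1", date(2025, 3, 4), Decimal("970.70")),
    Line("D2", date(2025, 3, 11), Decimal("497.00")),
    Line("D3", date(2025, 3, 28), Decimal("75.00")),
]
for row in reconcile(settlements, deposits):
    print(row)
```

Pairing the smallest gaps first keeps a settlement with no real deposit from claiming a
deposit that exactly matches its neighbor.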

See [reference/paypal-settlements.md](reference/paypal-settlements.md) for settlement
report field mappings (PayPal, Square, Stripe) and
[reference/v2_sources.md](reference/v2_sources.md) for Shopify.

### Step 4 — Detect suspicious duplicates

Scan the register for likely duplicate charges or deposits. Flag a pair of transactions
as a suspicious duplicate when **all three** conditions hold:
- Same amount (within 0.01)
- Same vendor or customer name
- Posted within 5 calendar days of each other

Scan what the ledger actually holds. In QuickBooks that is the transaction list,
with split rows grouped by transaction id first. In Xero a bill keyed twice makes two
unpaid documents and no bank line, so scan bills and invoices (same contact, same
total, within 5 days, both unpaid or one paid inside the window) rather than bank
lines — the mapping is in [reference/xero-reconcile.md](reference/xero-reconcile.md).
Zoho Books is the same shape: scan invoices and expenses as documents
([reference/zoho-books-reconcile.md](reference/zoho-books-reconcile.md)).
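
Grouping matters because two equal splits of one QuickBooks transaction share a vendor,
date, and amount, so they would otherwise look like a duplicate. A minimal sketch,
grouping on QuickBooks' `TxnID`, with hypothetical `name` and `amount` keys:

```python
from decimal import Decimal


def collapse_splits(rows: list[dict]) -> list[dict]:
    """Hypothetical helper: one record per transaction id, split amounts summed."""
    merged = {}
    for row in rows:
        # The first row seen supplies the other fields; the amount accumulates from zero.
        txn = merged.setdefault(row["TxnID"], {**row, "amount": Decimal("0")})
        txn["amount"] += row["amount"]
    return list(merged.values())


rows = [
    {"TxnID": "T1", "name": "Acme", "amount": Decimal("50.00")},
    {"TxnID": "T1", "name": "Acme", "amount": Decimal("50.00")},
    {"TxnID": "T2", "name": "Acme", "amount": Decimal("80.00")},
]
for txn in collapse_splits(rows):
    print(txn["TxnID"], txn["amount"])  # T1 100.00, then T2 80.00
```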

Present flagged pairs to the user. They decide whether each is legitimate (e.g., a
recurring weekly subscription) or a real duplicate to void.

**The 5-day window is a filter, not a guarantee.** It catches the same charge keyed
twice without drowning the owner in recurring weekly bills, but a real double payment
three weeks apart slips through. Say what was scanned ("repeats within 5 days"), and
widen the window for a vendor they're suspicious about rather than calling it clean.
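
A sketch of the three-way test with a per-vendor override for the window. The function
name, the `wider` parameter, and the `id`, `name`, `posted`, and `amount` keys are
assumptions, as is the case-insensitive name comparison.

```python
from datetime import date
from decimal import Decimal
from itertools import combinations


def suspicious_pairs(txns, window_days=5, wider=None):
    """Hypothetical helper: id pairs with the same name and amount, posted close together."""
    # `wider` maps a vendor name to a longer window, in days.
    wider = {name.casefold(): days for name, days in (wider or {}).items()}
    pairs = []
    for a, b in combinations(txns, 2):
        name = a["name"].strip().casefold()
        if name != b["name"].strip().casefold():
            continue
        if abs(a["amount"] - b["amount"]) > Decimal("0.01"):
            continue
        if abs((a["posted"] - b["posted"]).days) <= wider.get(name, window_days):
            pairs.append((a["id"], b["id"]))
    return pairs


txns = [
    {"id": "A", "name": "Acme", "posted": date(2025, 3, 1), "amount": Decimal("120.00")},
    {"id": "B", "name": "ACME", "posted": date(2025, 3, 4), "amount": Decimal("120.00")},
    {"id": "C", "name": "Acme", "posted": date(2025, 3, 22), "amount": Decimal("120.00")},
]
print(suspicious_pairs(txns))  # [('A', 'B')]
print(suspicious_pairs(txns, wider={"Acme": 31}))  # also catches the payment on the 22nd
```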

See [reference/gotchas.md](reference/gotchas.md) for common false-positive patterns
and how to distinguish them.

### Step 5 — Receipts check

Check the ledger first: an attachment on the transaction counts as a receipt on file
(`AttachmentCount` in QuickBooks; `has_attachments` in Xero, returned only with
`include_line_items=true`; `has_attachment` on Zoho Books invoices and expenses). Then,
if the Desktop connector is available, scan the receipts folder (ask the user for the
path; default `~/Documents/Receipts`) for the target month.

For each expense transaction above 25 with no attached document:
- Check for a matching receipt file (match by amount ± 0.50 and date within 3 days)
- **Matched** → note as "receipt on file"
- **Not matched** → flag as "missing receipt"

List missing receipts. The user can supply the file or mark as "receipt not required"
(e.g., a recurring auto-pay with no receipt).
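
The check can be sketched as below, assuming each ledger's attachment field has been
normalized to a hypothetical `attached` flag and that an amount and date have already
been read from each receipt file. Letting a file cover only one expense is an added
assumption.

```python
from datetime import date
from decimal import Decimal


def receipt_status(expenses: list[dict], receipts: list[dict]) -> dict[str, str]:
    """Hypothetical helper: map expense id to its receipt status."""
    unused = list(receipts)
    status = {}
    for e in expenses:
        if e["attached"]:  # assumed key; the ledger attachment counts first
            status[e["id"]] = "receipt on file"
            continue
        if e["amount"] <= 25:
            continue  # at or under the threshold: not checked
        match = next(
            (r for r in unused
             if abs(r["amount"] - e["amount"]) <= Decimal("0.50")
             and abs((r["date"] - e["date"]).days) <= 3),
            None,
        )
        if match is None:
            status[e["id"]] = "missing receipt"
        else:
            unused.remove(match)  # assumption: one file covers one expense
            status[e["id"]] = "receipt on file"
    return status


expenses = [
    {"id": "E1", "amount": Decimal("60.00"), "date": date(2025, 3, 5), "attached": False},
    {"id": "E2", "amount": Decimal("60.00"), "date": date(2025, 3, 6), "attached": False},
    {"id": "E3", "amount": Decimal("12.00"), "date": date(2025, 3, 7), "attached": False},
]
receipts = [{"amount": Decimal("59.75"), "date": date(2025, 3, 4)}]
print(receipt_status(expenses, receipts))
# {'E1': 'receipt on file', 'E2': 'missing receipt'}
```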

If the Desktop connector is not available, ask the user to confirm which expenses they
have receipts for; don't silently skip this step.

### Step 5a — Payroll cross-check

Runs only when a payroll connector is connected (Gusto or QuickBooks Payroll — peers,
whichever is connected). Otherwise skip it and say the packet carries no Payroll sheet.

Pull what was actually paid in the month, totals only:

- **Gusto** — `list_payrolls` with `include=totals`, keeping the payrolls whose
  `check_date` falls in the target month. From each `totals`: `gross_pay`,
  `employer_taxes`, `employee_taxes`, `net_pay`. Then `list_contractor_payments` for
  the same date range with `group_by_date=true`, taking `total.wages` and
  `total.reimbursements`. Contractor totals cover US contractors only — say so in the
  packet footnote.
- **QuickBooks Payroll** — `qbo_payroll_get_company_last_payroll_run` for the most
  recent run; earlier runs in the month come from the payroll summary export.
  (Confirm before the first close.)

Cross-check against the ledger: net pay plus employer taxes plus contractor wages should
appear as the month's payroll expense lines. A difference above 0.50 is a reconciliation
item — usually a run posted to the wrong month, or a payroll journal not yet posted.
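
A sketch of the cross-check on month totals, reusing the Gusto field names listed in
this step. The expected figure is `net_pay` plus `employer_taxes` plus contractor
wages. `payroll_check` and the amounts are hypothetical.

```python
from datetime import date
from decimal import Decimal


def payroll_check(payrolls, contractor_wages, ledger_expense, year, month):
    """Hypothetical helper: compare month totals with the ledger's payroll expense."""
    # Keep only runs whose check_date falls in the target month.
    runs = [p for p in payrolls
            if (p["check_date"].year, p["check_date"].month) == (year, month)]
    # Net pay plus employer taxes plus contractor wages.
    expected = contractor_wages + sum(
        (p["totals"]["net_pay"] + p["totals"]["employer_taxes"] for p in runs),
        Decimal("0"),
    )
    delta = ledger_expense - expected
    status = "difference" if abs(delta) > Decimal("0.50") else "matched"
    # Totals and a run count only; no per-person data.
    return {"runs": len(runs), "expected": expected, "delta": delta, "status": status}


totals = {"net_pay": Decimal("5000.00"), "employer_taxes": Decimal("400.00")}
payrolls = [
    {"check_date": date(2025, 3, 14), "totals": totals},
    {"check_date": date(2025, 3, 28), "totals": totals},
    {"check_date": date(2025, 4, 11), "totals": totals},
]
# The ledger is short by one run's journal.
result = payroll_check(payrolls, Decimal("1200.00"), Decimal("6600.00"), 2025, 3)
print(result["runs"], result["delta"], result["status"])  # 2 -5400.00 difference
```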

**Totals only, never people.** The packet carries the month's totals and the count of
runs. No employee name, rate, or per-person amount leaves the connector — that is
payroll data, and `payroll-prep` is where it belongs. See
[reference/v2_sources.md](reference/v2_sources.md) for the field mapping.

### Step 6 — Owner sign-off gate

Present a summary before going further:

```
Needs attention (uncategorized or unreconciled):  X of Y resolved
Settlement discrepancies:                         X flagged, Y resolved
Suspicious duplicates:                            X flagged, Y cleared
Missing receipts:                                 X outstanding
Payroll cross-check:                              matched / X difference / no payroll connector
```

Ask: "Ready to write the P&L summary and export the close packet?"

**Do not proceed to Steps 7–8 without explicit confirmation.**
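
Combined with the approval gates, the rule has two parts: the owner has said yes, and
every flag is resolved, acknowledged, or explicitly skipped. A minimal sketch; the
function name and state labels are hypothetical.

```python
# Hypothetical state labels for flags the owner has dealt with.
SETTLED = {"resolved", "acknowledged", "skipped"}


def may_export(flag_states: list[str], owner_confirmed: bool) -> bool:
    """True only with explicit confirmation and no untouched flags."""
    return owner_confirmed and all(state in SETTLED for state in flag_states)


print(may_export(["resolved", "skipped"], owner_confirmed=True))  # True
print(may_export(["resolved", "open"], owner_confirmed=True))     # False
```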

### Step 7 — Write the P&L narrative

Write a plain-English summary of the month — the kind an owner would share with their
spouse or accountant, not a CFO memo. Aim for 150–250 words.

Structure:
1. **Headline** — one sentence: "March came in at AUD 12,400 net, up 6% from February." Currency code, never a bare symbol.
2. **Revenue** — what drove the number; name products, services, or customers if
   the data shows concentration.
3. **Gross margin** — whether it held, rose, or compressed, and the main reason why.
4. **Key expenses** — any line that moved more than 10% MoM or is outside the normal
   range; one sentence each.
5. **Bottom line** — net income vs. prior month; ask if they have a target to compare.
6. **Watch list** — 1–3 things to monitor next month.

Avoid jargon; define anything that isn't plain English ("MoM" = month over month).
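
The 10% test for key expenses can be sketched as below. `big_movers` and the figures are
hypothetical, and treating a line with no prior-month amount as "new" is an assumption,
since a percentage change from zero is undefined.

```python
from decimal import Decimal


def big_movers(current, prior, threshold=Decimal("0.10")):
    """Hypothetical helper: expense lines that moved more than `threshold` MoM."""
    movers = {}
    for line in sorted(current.keys() | prior.keys()):
        now = current.get(line, Decimal("0"))
        before = prior.get(line, Decimal("0"))
        if before == 0:
            if now != 0:
                movers[line] = None  # assumption: report as new, with no percentage
            continue
        change = (now - before) / abs(before)
        if abs(change) > threshold:
            movers[line] = change
    return movers


february = {"Rent": Decimal("2000"), "Ads": Decimal("500")}
march = {"Rent": Decimal("2000"), "Ads": Decimal("650"), "Software": Decimal("90")}
for line, change in big_movers(march, february).items():
    print(line, "new" if change is None else f"{change:+.0%}")
```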

See [reference/examples/pl-narrative.md](reference/examples/pl-narrative.md) for a
worked example.

### Step 8 — Export the close packet

Produce two files:

**`close-packet-[YYYY-MM].xlsx`** — three sheets, four when a payroll connector is connected:
- `P&L` — the ledger's P&L data, formatted
- `Reconciliation` — matched and flagged transactions side by side
- `Action Items` — any outstanding flags (uncategorized, missing receipts, etc.)
- `Payroll` — the Step 5a totals beside the ledger's payroll expense, with the delta

**`close-packet-[YYYY-MM]-summary.pdf`** — one page:
- Month and business name at the top
- Key figures (revenue, gross margin %, net income)
- The P&L narrative from Step 7
- Count of open action items, if any

Save both to the Desktop (or a path the user specifies). Confirm the file locations.
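
A sketch of the file names and sheet list implied by these rules. `packet_plan` is a
hypothetical helper that only plans the output; it writes nothing.

```python
from pathlib import Path


def packet_plan(year: int, month: int, payroll_connected: bool, out_dir: Path) -> dict:
    """Hypothetical helper: output paths and sheet names for the close packet."""
    stem = f"close-packet-{year:04d}-{month:02d}"
    sheets = ["P&L", "Reconciliation", "Action Items"]
    if payroll_connected:
        sheets.append("Payroll")  # fourth sheet only when Step 5a ran
    return {
        "xlsx": out_dir / f"{stem}.xlsx",
        "pdf": out_dir / f"{stem}-summary.pdf",
        "sheets": sheets,
    }


plan = packet_plan(2025, 3, payroll_connected=False, out_dir=Path("Desktop"))
print(plan["xlsx"].name)  # close-packet-2025-03.xlsx
print(plan["pdf"].name)   # close-packet-2025-03-summary.pdf
```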

See [reference/close-packet-format.md](reference/close-packet-format.md) for column
specs and PDF layout details.

Also deliver the close as a page, per the owner's stored output preference —
never default to a markdown file. Check the `## Business context` block's
`Output preference` (shared style guide rule, `../../shared/artifact-style.md`):

- **Visual artifact (the default):** render the close as an HTML page in the
  house style — additive to the chat summary and the files, never a
  replacement. Revenue, gross margin percent, and net income are stat tiles
  with their month-over-month change as context lines; the reconciliation
  results are a table with tabular-nums amounts; each flag carries a status
  pill — good for reconciled, warn for missing receipts and uncategorized
  items, critical for unresolved settlement gaps and duplicates; the P&L
  narrative and the open-items checklist each get a panel.
- **docx / md / notion / canva preference:** deliver the same content in that
  form — a DOCX or markdown file, a Notion page created via the connector
  (named destination, never overwriting), or a Canva Doc created via the Canva
  connector (a new design each run, named with the date; tables become
  lists); fall back to the visual artifact if Notion or Canva is not
  connected — and say that is why. The packet xlsx and PDF keep their
  formats.
- **Best for skill:** use the visual artifact — the close is reviewed on
  screen before the packet goes to the accountant.

### Step 9 — After the close

Say in one line what closed and what is still open. Then offer the single most
relevant next step, plus at most two others nearby:

- "Cash forecast" runs `cash-flow-snapshot` off the freshly closed numbers.
- "Build me a report" runs `report-builder` to publish and distribute the packet.
- "Taxes" runs `/tax-prep` when quarter or year end is near — offered only when the
  business context says Country is US, since that chain's tax math is US federal.

Max three offers. Never repeat an offer the owner declined this session.

## Approval gates

- **Never run reconciliation on a month that has been filed.** Confirm the books are
  still open before pulling data.
- **Never void or modify a ledger transaction directly.** Surface flags; the owner
  makes changes in the ledger.
- **Always pause at Step 6** before producing outputs. Unresolved flags must be
  acknowledged or explicitly skipped.
- **Never reproduce per-person pay, SSNs, or bank numbers** in the close packet
  beyond the journal totals (`../../shared/personal-data.md`).

## Graceful degradation

| Missing connector | Fallback |
|---|---|
| QuickBooks | Ask for **two separate exports** — the Profit & Loss report, and the Transaction Detail by Account report. One file will not carry both; asking for "a QB export" gets you one of them and a second round trip |
| Xero | Ask for **two exports** — the Profit and Loss report, and the Account Transactions report with all accounts selected — plus the unreconciled line count from the bank reconciliation screen, which no export carries |
| NetSuite or MYOB | Ask for the P&L and the transaction detail for the month as two exports; MYOB holds no bank balances, so the bank side comes from a statement |
| Zoho Books | Even when connected, ask for the **Profit and Loss** export (no report endpoint) and a **bank statement** (no bank-transaction feed); the register and the uncategorized count come from the connector. If not connected, also ask for the Account Transactions export |
| Payment processor | Ask for a settlement CSV from the processor's website. It must include the fee column, not just the gross amount, or the net-to-net match in Step 3 can't be done |
| Payment processor connected but returns zero payouts for the period | Treat as a data gap, not a clean zero. Say the connector returned nothing for the month, ask for the same settlement CSV (fee column included), and name the gap in the report rather than reconciling against an empty set |
| Payroll connector (Gusto, QuickBooks Payroll) | Skip Step 5a. The packet has no Payroll sheet and the summary says "no payroll connector"; the ledger's payroll expense lines still appear in the P&L unchecked |
| Desktop (receipts) | Ask the user to confirm receipt status for each flagged expense |

## More sources

Read `reference/v2_sources.md` for the mapping:

- **Shopify**: settlement reconciliation as a first-class leg. Orders, payouts, and fees each land differently, which makes Shopify a common source of unexplained gaps
- **NetSuite**: a ledger of record, common at the larger end of the segment; reports and SuiteQL supply the P&L and register
- **Xero**: a ledger of record with its own register shape (bills, invoices, bank queue) and its own attention signal (unreconciled bank lines); mapped in `reference/xero-reconcile.md`
- **MYOB**: P&L and AR/AP balances; no bank balances, so the bank side of the close comes from a statement
- **Zoho Books**: a ledger of record with a document register (invoices, expenses, purchase orders), bank balances with an uncategorized count as the attention signal, and no report or bank-feed endpoints, so the P&L and the payout match come from exports; mapped in `reference/zoho-books-reconcile.md`
- **Ramp, Expensify**: card and expense detail, which closes the gap between what was spent and what was coded
- **Gusto, QuickBooks Payroll**: payroll actually run (gross pay, employer taxes, net pay, and contractor payments as month totals), so Step 5a reconciles the ledger's payroll expense against what was paid rather than what was planned. Totals only; no per-person data enters the packet

Same close sequence, same packet. More sources reconciled.

**QuickBooks summary fields lie.** Read `../../shared/quickbooks-report-traps.md` before quoting any total from a QuickBooks summary object: the AP aging summary nets vendor credits into its buckets and can show a negative overdue figure, and the P&L summary can report expenses as zero against real rows. Total the rows, or use the detail call.
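
A sketch of both traps with made-up amounts. The helper names are hypothetical, and it assumes detail rows arrive as signed amounts, with bills positive and vendor credits negative.

```python
from decimal import Decimal


def total_from_rows(rows, summary_total):
    """Hypothetical helper: total the rows and report whether the summary disagrees."""
    row_total = sum(rows, Decimal("0"))
    return row_total, row_total != summary_total


def split_overdue(rows):
    """Hypothetical helper: keep overdue bills and vendor credits apart."""
    # Assumption: bills are positive, vendor credits are negative.
    bills = sum((r for r in rows if r > 0), Decimal("0"))
    credits = sum((r for r in rows if r < 0), Decimal("0"))
    return bills, credits


# A P&L summary reporting zero expenses against real rows.
total, disagrees = total_from_rows([Decimal("2000"), Decimal("650")], Decimal("0"))
print(total, disagrees)  # 2650 True

# Netted together, these rows would show an overdue figure of -200.
bills, credits = split_overdue([Decimal("300"), Decimal("-500")])
print(bills, credits)  # 300 -500
```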

## Reference files

- [reference/quickbooks-reconcile.md](reference/quickbooks-reconcile.md) — QB field
  mappings, API pagination, common data issues
- [reference/xero-reconcile.md](reference/xero-reconcile.md) — Xero register
  definition, unreconciled-line signal, document-level duplicate scan, attachments
- [reference/zoho-books-reconcile.md](reference/zoho-books-reconcile.md) — Zoho Books
  register definition, uncategorized-count signal, what needs an export
- [reference/paypal-settlements.md](reference/paypal-settlements.md) — settlement
  report structure for PayPal, Square, and Stripe
- [reference/close-packet-format.md](reference/close-packet-format.md) — xlsx column
  specs, PDF layout, file naming convention
- [reference/gotchas.md](reference/gotchas.md) — duplicate false positives, split
  transactions, partial-month edge cases
- [reference/examples/pl-narrative.md](reference/examples/pl-narrative.md) — worked
  P&L narrative example

## Using a tool that isn't listed

The connectors named in this skill are the tested paths, not a wall. If the owner wants this flow to use a tool that isn't connected or listed, offer `build-connector` — it checks the connector directory first and connects through Zapier otherwise, never hand-building against a raw API. Once the connection exists, the tool joins this skill like any other optional connector, under the same approval gates.
