# Close Packet Format Reference

The close packet is two files: an xlsx workbook and a one-page PDF summary.

## File naming

```
close-packet-2024-03.xlsx
close-packet-2024-03-summary.pdf
```

Use ISO 8601 year-month (`YYYY-MM`) in the filename. Default save location is the
Desktop; use the user's preferred path if specified.
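
A minimal sketch of the naming rule, assuming the Desktop lives at `~/Desktop`.
The helper name `packet_paths` is hypothetical.

```python
from datetime import date
from pathlib import Path


def packet_paths(month, folder=None):
    """Hypothetical helper: return (xlsx_path, pdf_path) for the month's packet."""
    # Assumption: the Desktop is ~/Desktop; a user-supplied folder overrides it.
    base = Path(folder) if folder else Path.home() / "Desktop"
    stem = f"close-packet-{month:%Y-%m}"  # ISO 8601 year-month, zero-padded
    return base / f"{stem}.xlsx", base / f"{stem}-summary.pdf"


xlsx_path, pdf_path = packet_paths(date(2024, 3, 1), folder="out")
print(xlsx_path.name)  # close-packet-2024-03.xlsx
print(pdf_path.name)   # close-packet-2024-03-summary.pdf
```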

---

## xlsx workbook (three sheets, or four with payroll)

### Sheet 1: P&L

A formatted copy of the ledger's P&L for the target month. Two-column layout:
**Category** and **Amount**.

Required rows (in order):
1. Revenue subtotal
2. COGS subtotal
3. **Gross Profit** (bold)
4. **Gross Margin %** (bold, formatted as %)
5. Operating expenses by category (each on its own row)
6. Total Operating Expenses
7. **Net Income** (bold)

Add a third, month-over-month (MoM) comparison column if prior-month data is
available. Format amounts as currency using the business's ISO code, never a bare
symbol: `"AUD "#,##0.00`, `"GBP "#,##0.00`, `"USD "#,##0.00` (see
`../../../shared/currency-and-locale.md`). Show negative values in red.
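
A minimal sketch of the row order and the currency format string. It assumes COGS
and expenses arrive as positive amounts and that there are no non-operating lines,
so Net Income is Gross Profit minus Total Operating Expenses. The function names
and sample figures are hypothetical.

```python
from decimal import Decimal


def currency_format(code):
    """Hypothetical helper: Excel number format with an ISO code, negatives in red."""
    positive = f'"{code} "#,##0.00'
    # The section after the semicolon applies to negative numbers.
    return f"{positive};[Red]-{positive}"


def pnl_rows(revenue, cogs, opex):
    """Hypothetical helper: return (category, amount, bold) rows in sheet order."""
    gross = revenue - cogs  # assumption: cogs is a positive amount
    margin = gross / revenue if revenue else None  # blank when there is no revenue
    total_opex = sum(opex.values(), Decimal("0"))
    rows = [
        ("Revenue", revenue, False),
        ("COGS", cogs, False),
        ("Gross Profit", gross, True),
        ("Gross Margin %", margin, True),
    ]
    rows += [(name, amount, False) for name, amount in opex.items()]
    rows += [
        ("Total Operating Expenses", total_opex, False),
        # Assumption: no other income, interest, or tax lines below operating expenses.
        ("Net Income", gross - total_opex, True),
    ]
    return rows


# Made-up sample figures.
rows = pnl_rows(
    Decimal("50000.00"),
    Decimal("20000.00"),
    {"Rent": Decimal("3000.00"), "Wages": Decimal("12000.00")},
)
print(currency_format("AUD"))  # "AUD "#,##0.00;[Red]-"AUD "#,##0.00
print(rows[-1][1])             # 15000.00
```

With `xlsxwriter`, the format string can be passed as
`workbook.add_format({"num_format": ...})`. Because the sheet is a copy of the
ledger's P&L, the ledger's own totals take precedence over recomputed ones.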

### Sheet 2: Reconciliation

Side-by-side comparison of ledger deposits vs. processor settlements.

Columns:

| Column | Source |
|---|---|
| Date (Ledger) | Ledger deposit date |
| Amount (Ledger) | Ledger deposit amount |
| Processor | PayPal / Shopify / Square / Stripe |
| Date (Processor) | Processor arrival date |
| Amount (Processor) | Processor net payout |
| Delta | Ledger amount minus processor amount |
| Status | RECONCILED / MISSING_IN_LEDGER / UNMATCHED_DEPOSIT / DATE_MISMATCH / UNRECONCILED_IN_LEDGER |

`UNRECONCILED_IN_LEDGER` is the bank-feed case: the payout appears as a ledger line
but has not yet been matched to a document (the usual pattern in Xero).

Color-code the Status column:
- RECONCILED → green fill
- DATE_MISMATCH or UNRECONCILED_IN_LEDGER → yellow fill
- MISSING_IN_LEDGER or UNMATCHED_DEPOSIT → red fill
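
A minimal sketch of building one row and choosing its Status fill, assuming the
status has already been decided during reconciliation. The hex colors, the tuple
shapes, the blank Delta for one-sided rows, and the name `recon_row` are all
assumptions.

```python
from datetime import date
from decimal import Decimal

# Assumption: any light green, yellow, and red will do; these hex values are examples.
GREEN, YELLOW, RED = "#C6EFCE", "#FFEB9C", "#FFC7CE"
STATUS_FILL = {
    "RECONCILED": GREEN,
    "DATE_MISMATCH": YELLOW,
    "UNRECONCILED_IN_LEDGER": YELLOW,
    "MISSING_IN_LEDGER": RED,
    "UNMATCHED_DEPOSIT": RED,
}


def recon_row(status, ledger=None, payout=None):
    """Hypothetical helper: return (seven cells in column order, Status fill color).

    ledger is (date, amount); payout is (processor, arrival date, net payout).
    """
    ledger_date, ledger_amount = ledger or (None, None)
    processor, arrival, net = payout or (None, None, None)
    # Assumption: Delta stays blank unless both sides of the match exist.
    delta = ledger_amount - net if ledger and payout else None
    cells = [ledger_date, ledger_amount, processor, arrival, net, delta, status]
    return cells, STATUS_FILL[status]  # an unknown status raises KeyError


# Made-up sample: same amount on both sides, different dates.
cells, fill = recon_row(
    "DATE_MISMATCH",
    ledger=(date(2024, 3, 12), Decimal("980.40")),
    payout=("Stripe", date(2024, 3, 8), Decimal("980.40")),
)
print(cells[5], fill)  # 0.00 #FFEB9C
```

In `xlsxwriter`, the fill can be applied with `workbook.add_format({"bg_color": fill})`.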

### Sheet 3: Action Items

Any open flags from the checklist. Columns:

| Column | Notes |
|---|---|
| Category | Needs Attention (uncategorized or unreconciled) / Missing Receipt / Duplicate / Reconciliation Flag |
| Date | Transaction date |
| Amount | Amount, in the business's currency |
| Vendor / Customer | Name |
| Description | What's wrong and what to do |

If there are no open items, show a single row: "No open action items — books are clean."
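
A minimal sketch of the rows for this sheet, including the empty case. It assumes
each open item is a dict keyed by column name; `action_rows` and the sample item are
hypothetical.

```python
from datetime import date
from decimal import Decimal

HEADERS = ["Category", "Date", "Amount", "Vendor / Customer", "Description"]
CLEAN_MESSAGE = "No open action items \u2014 books are clean."


def action_rows(items):
    """Hypothetical helper: one row per open item, or the single all-clear row."""
    if not items:
        return [[CLEAN_MESSAGE]]
    # Assumption: every item carries a value for every column in HEADERS.
    return [[item[column] for column in HEADERS] for item in items]


# Made-up sample item.
rows = action_rows([{
    "Category": "Missing Receipt",
    "Date": date(2024, 3, 18),
    "Amount": Decimal("142.50"),
    "Vendor / Customer": "Example Supplies",
    "Description": "No receipt attached; request a copy from the vendor.",
}])
print(rows[0][0])  # Missing Receipt
```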

### Sheet 4: Payroll (only when a payroll connector is connected)

Shows the Step 5a payroll totals beside what the ledger recorded: one row per payroll
run, plus a contractor row and a total row. Columns:

| Column | Source |
|---|---|
| Run | Check date, or "Contractors" for the contractor-payments row |
| Gross pay | Payroll connector `totals.gross_pay` |
| Employer taxes | `totals.employer_taxes` |
| Employee taxes | `totals.employee_taxes` |
| Net pay | `totals.net_pay`; contractor row uses `total.wages` |
| Ledger payroll expense | The month's payroll expense lines from the ledger, matched by date |
| Delta | Ledger payroll expense minus (net pay + employer taxes); flag when it is off by more than 0.50 in the business's currency |

Totals only. Do not put employee names or per-person amounts on this sheet; the run
count and the month totals are what an accountant needs. When Gusto supplied the
contractor row, add this footnote: "Contractor payments cover US contractors only."
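
A minimal sketch of the Delta column and the total row. A difference above 0.50 is
flagged, and the contractor row takes its Net pay from `total.wages`. The helper names
and figures are hypothetical.

```python
from decimal import Decimal

TOLERANCE = Decimal("0.50")
ZERO = Decimal("0")
AMOUNTS = ("gross", "employer", "employee", "net", "ledger")


def make_row(label, gross, employer, employee, net, ledger):
    """Hypothetical helper: one sheet row with its Delta and flag."""
    delta = ledger - (net + employer)
    return {
        "run": label, "gross": gross, "employer": employer, "employee": employee,
        "net": net, "ledger": ledger, "delta": delta,
        "flagged": abs(delta) > TOLERANCE,  # a difference above 0.50
    }


def run_row(check_date, totals, ledger):
    """Hypothetical helper: build a row from a run's `totals` object."""
    return make_row(
        check_date,
        totals["gross_pay"],
        totals["employer_taxes"],
        totals["employee_taxes"],
        totals["net_pay"],
        ledger,
    )


def total_row(rows):
    """Hypothetical helper: sum each amount column, then recompute Delta."""
    sums = {key: sum((row[key] for row in rows), ZERO) for key in AMOUNTS}
    return make_row("Total", **sums)


# Made-up sample figures.
totals = {"gross_pay": Decimal("10000.00"), "employer_taxes": Decimal("765.00"),
          "employee_taxes": Decimal("2000.00"), "net_pay": Decimal("8000.00")}
wages = Decimal("1500.00")  # stands in for `total.wages`
rows = [
    run_row("2024-03-15", totals, Decimal("10765.00")),
    # Contractor row: Net pay uses `total.wages`.
    make_row("Contractors", ZERO, ZERO, ZERO, wages, Decimal("1500.25")),
]
rows.append(total_row(rows))
print(rows[0]["delta"], rows[0]["flagged"])  # 2000.00 True
print(rows[1]["delta"], rows[1]["flagged"])  # 0.25 False
```

The Delta formula leaves out employee taxes, so a ledger that books gross pay plus
employer taxes shows a Delta equal to the amounts withheld, as in the first sample row.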

---

## PDF summary (one page)

Layout (top to bottom):

```
[Business Name]                    Close Packet — [Month Year]
────────────────────────────────────────────────────────────

KEY FIGURES
Revenue        AUD XX,XXX
Gross Margin   XX%
Net Income     AUD XX,XXX
Payroll        AUD XX,XXX (X runs)     [only when a payroll connector is connected]

P&L SUMMARY
[150–250 word plain-English narrative from Step 7]

ACTION ITEMS
X items needing attention · X missing receipts · X open flags
[or "Books are clean — no open items." if all clear]

────────────────────────────────────────────────────────────
Prepared [Date] · Powered by Claude
```

Use a clean sans-serif font (Helvetica or equivalent). No logo required. Keep
margins ≥ 0.75 in on all sides so it prints cleanly. The currency code in the key
figures is the business's own (`AUD` above is an example).
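
A minimal sketch of filling in the variable parts of the layout. It assumes key
figures are rounded to whole currency units and that words are counted by splitting
on whitespace. The function names and figures are hypothetical.

```python
from decimal import Decimal


def key_figure_lines(code, revenue, margin, net_income, payroll=None):
    """Hypothetical helper: KEY FIGURES lines, labels padded to 15 characters."""
    # Assumption: whole currency units and a whole-number percentage.
    lines = [
        f"{'Revenue':<15}{code} {revenue:,.0f}",
        f"{'Gross Margin':<15}{margin:.0%}",
        f"{'Net Income':<15}{code} {net_income:,.0f}",
    ]
    if payroll is not None:  # only when a payroll connector is connected
        total, runs = payroll
        lines.append(f"{'Payroll':<15}{code} {total:,.0f} ({runs} runs)")
    return lines


def action_line(attention, receipts, flags):
    """Hypothetical helper: the ACTION ITEMS line, or the all-clear message."""
    if not (attention or receipts or flags):
        return "Books are clean \u2014 no open items."
    return (f"{attention} items needing attention \u00b7 "
            f"{receipts} missing receipts \u00b7 {flags} open flags")


def narrative_fits(text):
    """Hypothetical helper: True when the narrative is 150 to 250 words long."""
    return 150 <= len(text.split()) <= 250


# Made-up sample figures, no payroll connector.
lines = key_figure_lines("AUD", Decimal("50000"), Decimal("0.6"), Decimal("15000"))
print(lines[0])  # Revenue        AUD 50,000
print(lines[1])  # Gross Margin   60%
```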

**Generating the PDF:** Use the `xlsxwriter` or `reportlab` Python library if running
a script, or instruct Claude to render the content and export via the Desktop
connector's print-to-PDF capability. The user can also print the PDF from the xlsx
P&L sheet if a script isn't available.
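
A minimal sketch of the `reportlab` route, covering the body sections only (no header
or footer rule). A4 paper, the `(heading, lines)` input shape, and both function
names are assumptions.

```python
from xml.sax.saxutils import escape

MARGIN_PT = 0.75 * 72  # 0.75 in, expressed in PDF points


def story_text(sections):
    """Hypothetical helper: flatten (heading, lines) pairs into (style, text) pairs."""
    pairs = []
    for heading, lines in sections:
        # Paragraph parses its text as markup, so "&" in "P&L" must be escaped.
        pairs.append(("Heading2", escape(heading)))
        pairs.extend(("BodyText", escape(line)) for line in lines)
    return pairs


def write_summary_pdf(path, sections):
    """Hypothetical helper: write the summary and reject output longer than a page."""
    # Imported here so a missing library fails only this step, not the whole script.
    from reportlab.lib.pagesizes import A4  # assumption: use `letter` where preferred
    from reportlab.lib.styles import getSampleStyleSheet
    from reportlab.platypus import Paragraph, SimpleDocTemplate

    styles = getSampleStyleSheet()  # the sample styles default to Helvetica
    doc = SimpleDocTemplate(
        str(path), pagesize=A4,
        leftMargin=MARGIN_PT, rightMargin=MARGIN_PT,
        topMargin=MARGIN_PT, bottomMargin=MARGIN_PT,
    )
    doc.build([Paragraph(text, styles[style]) for style, text in story_text(sections)])
    if doc.page > 1:
        raise ValueError(f"summary ran to {doc.page} pages; expected one")


# Made-up sample content.
sections = [("P&L SUMMARY", ["Revenue rose while costs held steady."])]
print(story_text(sections)[0])  # ('Heading2', 'P&amp;L SUMMARY')
```

Call it as `write_summary_pdf("close-packet-2024-03-summary.pdf", sections)`. The page
check runs after the file is written, so an overlong draft is still on disk to review.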
