# P&L Narrative — Worked Example

## Scenario

**Business:** Cascade Candle Co., a small direct-to-consumer (DTC) candle maker
that sells primarily through Shopify and occasionally at local markets.

**Month:** March 2024

**Key figures:**
- Revenue: USD 18,400 (Feb: USD 15,200) → +21% MoM
- COGS: USD 7,360 (Feb: USD 5,776) → gross margin 60% (Feb: 62%)
- Net income: USD 4,150 (Feb: USD 3,100) → +34% MoM
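
The percentages in this list follow from two formulas: month-over-month change
and gross margin. The minimal sketch below recomputes them from the dollar
figures, one way to check the numbers before they go into a narrative. The
function names and dictionary keys are illustrative assumptions.

```python
# Illustrative helpers; the names are hypothetical, not from any accounting tool.
def mom_change(current: float, prior: float) -> float:
    """Month-over-month change as a fraction of the prior month."""
    return (current - prior) / prior


def gross_margin(revenue: float, cogs: float) -> float:
    """Share of revenue left after cost of goods sold."""
    return (revenue - cogs) / revenue


# Figures from the scenario, in USD.
feb = {"revenue": 15_200, "cogs": 5_776, "net": 3_100}
mar = {"revenue": 18_400, "cogs": 7_360, "net": 4_150}

print(f"Revenue MoM: {mom_change(mar['revenue'], feb['revenue']):+.0%}")   # +21%
print(f"March margin: {gross_margin(mar['revenue'], mar['cogs']):.0%}")    # 60%
print(f"Feb margin: {gross_margin(feb['revenue'], feb['cogs']):.0%}")      # 62%
print(f"Net income MoM: {mom_change(mar['net'], feb['net']):+.0%}")        # +34%
```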

**Drivers:**
- Spring Collection launched March 8, with a strong first two weeks
- Beeswax costs rose ~8% MoM after a switch to a new supplier
- Shopify fees higher due to volume; otherwise expenses flat

---

## Example narrative

> **March came in at USD 4,150 net — your best month yet, up 34% from February.**
>
> Revenue hit USD 18,400, driven almost entirely by the Spring Collection launch on
> March 8. The Lavender + Sage three-pack was your top seller, accounting for
> roughly a third of units sold. Sales slowed in the last week of the month as
> the launch buzz faded. That's normal, but watch whether it carries into April.
>
> Gross margin dipped slightly to 60% (from 62% in February). The culprit is
> beeswax: your new supplier is running about 8% higher than your previous one.
> At current volume that's roughly USD 200/month — not alarming, but worth a
> conversation with them or a price comparison before next order.
>
> Expenses were otherwise flat. Shopify fees ticked up proportionally with
> sales, which is expected.
>
> **Watch list for April:** (1) Whether the post-launch slowdown stabilizes or
> continues. (2) Beeswax pricing: lock in a rate if you can. (3) You're holding
> USD 2,800 in deposits on the Petal & Bloom wholesale order, which hasn't
> shipped yet. Those deposits aren't revenue until delivery.
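
The third watch-list item rests on how a customer deposit is booked. Below is a
minimal double-entry sketch, assuming accrual-basis books and revenue recognized
on delivery. The account names and the `post` helper are hypothetical.

```python
from collections import defaultdict

# Hypothetical ledger: debits are positive, credits are negative.
ledger: defaultdict[str, int] = defaultdict(int)


def post(debit: str, credit: str, amount: int) -> None:
    """Record one balanced journal entry (illustrative helper)."""
    ledger[debit] += amount
    ledger[credit] -= amount


# Deposit received: cash goes up, offset by a liability rather than revenue.
post(debit="cash", credit="customer_deposits", amount=2_800)
revenue_before_delivery = -ledger["sales_revenue"]

# Delivery (assumed recognition point): the liability moves to revenue.
post(debit="customer_deposits", credit="sales_revenue", amount=2_800)
revenue_after_delivery = -ledger["sales_revenue"]

print(revenue_before_delivery, revenue_after_delivery)  # 0 2800
```

Cash rises when the deposit arrives, but the P&L does not move until the second
entry is posted. That gap is why the bank balance alone can overstate the month.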

---

## What makes this narrative work

- Opens with the headline number, not a preamble
- Names a specific product ("Lavender + Sage three-pack"), not just "top sellers"
- Explains the margin compression in concrete dollars, not just percentages
- Watch list is specific and actionable, not generic ("keep an eye on expenses")
- Flags the deposit that isn't revenue yet, a common blind spot for small businesses
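
One way to turn the margin compression into dollars is to ask what March COGS
would have been at February's COGS-to-revenue ratio. This sketch does that and
compares the gap with the narrative's rough USD 200 beeswax estimate. Using
February as the baseline is an assumption, and the variable names are
illustrative.

```python
# Figures from the scenario, in USD.
feb_revenue, feb_cogs = 15_200, 5_776
mar_revenue, mar_cogs = 18_400, 7_360

# Assumption: February's COGS ratio is the baseline for "no margin change".
cogs_at_feb_ratio = mar_revenue * feb_cogs / feb_revenue
margin_dip_usd = mar_cogs - cogs_at_feb_ratio

# The narrative's rough monthly estimate of the extra beeswax cost.
beeswax_extra_usd = 200
beeswax_share = beeswax_extra_usd / margin_dip_usd
unexplained_usd = margin_dip_usd - beeswax_extra_usd

print(f"Margin dip: USD {margin_dip_usd:,.0f}")     # Margin dip: USD 368
print(f"Beeswax share: {beeswax_share:.0%}")        # Beeswax share: 54%
print(f"Unexplained: USD {unexplained_usd:,.0f}")   # Unexplained: USD 168
```

On these figures, beeswax covers a little over half of the dip. The remaining
USD 168 or so would be worth tracing in the COGS detail before the narrative
goes out.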
