# Gotchas

Common mistakes and edge cases in month-end close. Each entry has the pattern,
the reason it matters, and a Bad / Good example.

---

## Gotcha: Flagging split transactions as duplicates

**Why it matters:** A single purchase split across multiple GL categories appears
as multiple rows in a QuickBooks export: same vendor, same date, different amounts.
Flagging these rows as duplicates sends the owner on a wild goose chase.

### ✗ Bad

> Flagged as duplicate: Office Depot USD 47.50 on March 12 and Office Depot USD 62.50
> on March 12 — same vendor, same date.

Both rows share the same `TxnID` — they're splits of a USD 110 purchase across
"Office Supplies" and "Equipment."

### ✓ Good

Before flagging duplicates, group rows by the ledger's transaction ID (`TxnID` in
QuickBooks) and compare only transactions with distinct IDs. Splits of the same
transaction are never duplicates. In Xero, a split is one document whose
`line_item_cardinality` is above 1: compare documents, never lines.
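
A minimal sketch of grouping before comparing, using the Office Depot split.
`TxnID` is the QuickBooks field named above; `EntityRef.name`, `TxnDate`, and
`Amount` are the transaction register fields, and the match rule (same vendor,
total within 0.01, within 5 calendar days) is the Step 4 rule. The sample IDs
and the function name are for illustration.

```python
from collections import defaultdict
from datetime import date
from decimal import Decimal
from itertools import combinations


def duplicate_candidates(rows):
    """Hypothetical helper: return pairs of distinct TxnIDs that look duplicated."""
    totals = defaultdict(Decimal)  # TxnID -> sum of its split rows
    header = {}                    # TxnID -> (vendor, date)
    for row in rows:
        # Register fields: EntityRef.name, TxnDate, Amount.
        totals[row["TxnID"]] += Decimal(row["Amount"])
        header[row["TxnID"]] = (row["EntityRef.name"], row["TxnDate"])

    # Match rule: same vendor, total within 0.01, within 5 calendar days.
    return [
        (a, b)
        for a, b in combinations(totals, 2)
        if header[a][0] == header[b][0]
        and abs(totals[a] - totals[b]) <= Decimal("0.01")
        and abs((header[a][1] - header[b][1]).days) <= 5
    ]


# Two splits of one purchase (the ID "T1" is hypothetical).
split_rows = [
    {"TxnID": "T1", "EntityRef.name": "Office Depot",
     "TxnDate": date(2025, 3, 12), "Amount": "-47.50"},
    {"TxnID": "T1", "EntityRef.name": "Office Depot",
     "TxnDate": date(2025, 3, 12), "Amount": "-62.50"},
]
print(duplicate_candidates(split_rows))  # []
```

Summing first also catches the reverse case: a split purchase re-entered as a
single USD 110.00 row under a new ID matches on the total.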

---

## Gotcha: Scanning bank lines for duplicates in a Xero ledger

**Why it matters:** A bill entered twice in Xero sits as two unpaid documents and
produces no bank line until one is paid. A bank-side scan reports the ledger clean
while the same bill waits to be paid twice.

### ✗ Bad

> Scanned 212 bank transactions for the month. No duplicate pairs found.

The duplicate is in the bills list, not the bank feed.

### ✓ Good

For a Xero ledger, scan bills and invoices. Flag a pair with the same contact and
the same total, dated within 5 days of each other, where both are unpaid or one
was already paid inside the window. The second case is the costly one: the bill
has been paid once and is about to be paid again. Say what was scanned ("bills
and invoices, not bank lines") so the owner knows what a clean result covers.
The mapping is in [xero-reconcile.md](xero-reconcile.md).
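
A minimal sketch of the document-side scan, assuming the Xero documents are
already flattened into dicts. The keys, status labels, function name, and sample
bills are hypothetical, not Xero API names. It also assumes bills are compared
only with bills and invoices only with invoices, and that `paid_in_window` is set
upstream.

```python
from datetime import date
from decimal import Decimal
from itertools import combinations

WINDOW_DAYS = 5
# Hypothetical status labels: both unpaid, or one unpaid and one paid in window.
FLAGGABLE = ({"unpaid"}, {"unpaid", "paid_in_window"})


def scan_documents(docs):
    """Hypothetical helper: return duplicate pairs plus the scope of the scan."""
    pairs = [
        (a["id"], b["id"])
        for a, b in combinations(docs, 2)
        if a["kind"] == b["kind"]  # assumption: never pair a bill with an invoice
        and a["contact"] == b["contact"]
        and abs(a["total"] - b["total"]) <= Decimal("0.01")
        and abs((a["date"] - b["date"]).days) <= WINDOW_DAYS
        and {a["status"], b["status"]} in FLAGGABLE
    ]
    return {"scanned": "bills and invoices, not bank lines", "pairs": pairs}


# Illustrative data: one copy paid, the other still waiting.
docs = [
    {"id": "B1", "kind": "bill", "contact": "Acme", "total": Decimal("300.00"),
     "date": date(2025, 3, 10), "status": "paid_in_window"},
    {"id": "B2", "kind": "bill", "contact": "Acme", "total": Decimal("300.00"),
     "date": date(2025, 3, 13), "status": "unpaid"},
]
print(scan_documents(docs)["pairs"])  # [('B1', 'B2')]
```

Returning the scope with the pairs keeps an empty result from being reported
without saying what it covers.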

---

## Gotcha: Treating a refund as a missing settlement

**Why it matters:** A PayPal refund appears as a negative transaction in the
settlement report. If you treat it as an unmatched outflow, you'll flag a
legitimate refund as a problem.

### ✗ Bad

> Flagged: PayPal outflow of –USD 89.00 on March 18 has no matching QB deposit.
> Possible missing transaction.

The –USD 89.00 is a refund to a customer. It should match a QB credit memo, not
a deposit.

### ✓ Good

Separate inflows (positive) from outflows (negative) before reconciling. Match
negative processor amounts against QB credit memos or refund transactions, not
deposits. Flag a negative amount only if QB has no matching credit memo or refund.
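
A minimal sketch of the sign split, using the USD 89.00 refund. The function name
and inputs are hypothetical, and it assumes amount alone identifies a match; a
real pass would likely check date and customer too.

```python
from collections import Counter
from decimal import Decimal


def split_and_match(processor_amounts, qb_refund_amounts):
    """Hypothetical helper: return (inflows, unmatched outflows)."""
    amounts = [Decimal(x) for x in processor_amounts]
    inflows = [x for x in amounts if x >= 0]  # reconciled against deposits elsewhere
    outflows = [x for x in amounts if x < 0]

    # Credit memos and refunds, keyed by magnitude so their sign does not matter.
    available = Counter(abs(Decimal(x)) for x in qb_refund_amounts)
    unmatched = []
    for amount in outflows:
        # Assumption: amount alone identifies a match.
        if available[abs(amount)] > 0:
            available[abs(amount)] -= 1  # each QB entry covers one refund
        else:
            unmatched.append(amount)
    return inflows, unmatched


inflows, unmatched = split_and_match(["500.00", "-89.00"], ["89.00"])
print(unmatched)  # []
```

Consuming each QB entry once means two USD 89.00 refunds against a single credit
memo still raise one flag.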

---

## Gotcha: Comparing gross PayPal amount to net QB deposit

**Why it matters:** QuickBooks often records the net bank deposit (after PayPal
fees), but PayPal's transaction report shows the gross sale amount. Comparing
gross to net will always show a discrepancy equal to the fee.

### ✗ Bad

> Discrepancy: PayPal settlement USD 500.00, QB deposit USD 484.80 — delta USD 15.20.
> Flagged as reconciliation error.

The USD 15.20 is PayPal's processing fee (15.20 / 500.00 = 3.04%). This is
expected and correct.

### ✓ Good

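Compute the **net payout** from the PayPal settlement report
(`transaction_info.transaction_amount.value` minus the fee in
`transaction_info.fee_amount.value`) and compare that to the QB bank deposit.
Check the fee's sign first: if it is reported as a negative number, subtracting
it raises the amount instead of lowering it. If the absolute delta is below
USD 0.50 after the fee adjustment, mark as RECONCILED.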
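
A minimal sketch of the net comparison on the USD 500.00 sale. The field paths,
the USD 0.50 tolerance, and RECONCILED come from this entry; the function name
and the `FLAG` label are hypothetical. It assumes a positive sale amount and takes
the fee's magnitude, so either sign convention gives the same net.

```python
from decimal import Decimal

TOLERANCE = Decimal("0.50")


def reconcile_sale(txn, qb_deposit):
    """Hypothetical helper: compare PayPal net payout to the QB deposit."""
    info = txn["transaction_info"]
    gross = Decimal(info["transaction_amount"]["value"])
    # Assumption: this is a sale, so the fee always reduces the payout.
    fee = abs(Decimal(info["fee_amount"]["value"]))
    delta = abs(gross - fee - Decimal(qb_deposit))
    return "RECONCILED" if delta < TOLERANCE else "FLAG"  # "FLAG" is hypothetical


sale = {
    "transaction_info": {
        "transaction_amount": {"value": "500.00"},
        "fee_amount": {"value": "-15.20"},  # the PayPal fee is negative
    }
}
print(reconcile_sale(sale, "484.80"))  # RECONCILED
```

`Decimal` keeps cent amounts exact, so a delta of exactly USD 0.50 is flagged
rather than decided by float rounding.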

---

## Gotcha: Advancing past Step 6 when there are unresolved flags

**Why it matters:** The close packet is the final artifact the owner files or
shares with their accountant. Exporting it with open flags bakes errors into
the record.

### ✗ Bad

> Owner hasn't responded about the 3 uncategorized transactions. Generating
> the close packet now so they have something to look at.

### ✓ Good

Hold at the Step 6 gate until the owner acknowledges every flag, either by
resolving it ("categorize this as office supplies") or by explicitly deferring it
("mark that as 'to review later'"). Only then export. List the items the owner
deferred in the Action Items sheet; never drop them silently.
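
A minimal sketch of the gate as a check that runs before export. The function
name, flag shape, status labels (`resolved`, `deferred`), and sample flags are
assumptions for illustration.

```python
ACKNOWLEDGED = {"resolved", "deferred"}  # hypothetical status labels


def step6_gate(flags):
    """Hypothetical helper: block export, or return rows for Action Items."""
    # Any status other than an explicit acknowledgment counts as still open.
    pending = [f["item"] for f in flags if f["status"] not in ACKNOWLEDGED]
    if pending:
        raise RuntimeError(f"Hold at Step 6: {len(pending)} unacknowledged flag(s)")
    # Deferred items carry forward into the Action Items sheet.
    return [f["item"] for f in flags if f["status"] == "deferred"]


flags = [
    {"item": "uncategorized #1", "status": "resolved"},
    {"item": "uncategorized #2", "status": "deferred"},
]
print(step6_gate(flags))  # ['uncategorized #2']
```

Listing the statuses that pass, rather than the ones that block, makes an
unexpected status hold the export instead of letting it through.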
