# Payment Processor Settlements Reference

## Contents

- [PayPal](#paypal)
- [Square](#square)
- [Stripe](#stripe)
- [Reconciliation logic (all processors)](#reconciliation-logic-all-processors)

---

## PayPal

### Settlement report structure

The PayPal connector returns a **Transaction History** or **Settlement** report.
Key fields:

| Field | Notes |
|---|---|
| `transaction_info.transaction_id` | PayPal transaction ID |
| `transaction_info.transaction_initiation_date` | When the transaction occurred |
| `transaction_info.transaction_amount.value` | Gross amount (positive = money in) |
| `transaction_info.fee_amount.value` | PayPal fee (negative) |
| `transaction_info.transaction_status` | Use only `S` (Success) and `P` (Pending) |
| `payer_info.email_address` | Customer email — useful for matching |
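
A minimal sketch of how these fields combine into a net amount, assuming each record is a nested dict, amounts arrive as decimal strings, and `fee_amount` may be absent. The helper `paypal_net` and the sample values are hypothetical.

```python
from decimal import Decimal

USABLE_STATUSES = {"S", "P"}  # Success and Pending


def paypal_net(txn):
    """Hypothetical helper: gross plus fee, or None if the status is not usable."""
    info = txn["transaction_info"]
    if info["transaction_status"] not in USABLE_STATUSES:
        return None
    gross = Decimal(info["transaction_amount"]["value"])
    # Assumption: a missing fee_amount means no fee was charged.
    fee = Decimal(info.get("fee_amount", {}).get("value", "0"))
    return gross + fee  # the fee is already negative, so add it


# Hypothetical sample record
sale = {"transaction_info": {
    "transaction_status": "S",
    "transaction_amount": {"value": "100.00"},
    "fee_amount": {"value": "-3.98"},
}}
print(paypal_net(sale))  # 96.02
```

`Decimal` avoids the binary rounding error that floats introduce into cent amounts.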

**Deposit date vs. transaction date:** PayPal batches payouts, so a sale on April 28
may not deposit until May 2. When reconciling against QuickBooks (QB) bank entries,
match by **deposit date**, not transaction date.
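
A short sketch of how the date choice decides which month a sale belongs to. It assumes each row has already been given a `deposit_date`; that key, `transaction_date`, the year, and the helper `deposits_in_month` are hypothetical.

```python
from datetime import date


def deposits_in_month(rows, year, month):
    """Hypothetical helper: keep rows whose deposit (not sale) falls in the month."""
    return [
        r for r in rows
        if (r["deposit_date"].year, r["deposit_date"].month) == (year, month)
    ]


# Assumption: rows carry these normalized keys (hypothetical names).
rows = [{
    "transaction_date": date(2025, 4, 28),
    "deposit_date": date(2025, 5, 2),
}]
print(len(deposits_in_month(rows, 2025, 4)))  # 0
print(len(deposits_in_month(rows, 2025, 5)))  # 1
```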

**Refunds:** Appear as negative amounts with `transaction_type` = `T1107` or
`T1114`. They should offset the original sale — don't flag a refund as a
discrepancy against the QB register unless there's no corresponding QB credit.
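
One way to sketch this check, reading the T-code from `transaction_type` and assuming QB credits are positive `Decimal` amounts and the USD 0.50 reconciliation tolerance applies. The helper names and sample IDs are hypothetical.

```python
from decimal import Decimal

REFUND_CODES = {"T1107", "T1114"}


def refunds_missing_qb_credit(txns, qb_credits, tolerance=Decimal("0.50")):
    """Hypothetical helper: IDs of refunds that have no matching QB credit."""
    open_credits, missing = list(qb_credits), []
    for txn in txns:
        info = txn["transaction_info"]
        amount = Decimal(info["transaction_amount"]["value"])
        if info.get("transaction_type") not in REFUND_CODES or amount >= 0:
            continue  # not a refund
        match = next((c for c in open_credits if abs(c - abs(amount)) < tolerance), None)
        if match is None:
            missing.append(info["transaction_id"])
        else:
            open_credits.remove(match)  # each credit offsets only one refund
    return missing


def refund(txn_id, value):
    """Hypothetical sample-record builder."""
    return {"transaction_info": {
        "transaction_id": txn_id,
        "transaction_type": "T1107",
        "transaction_amount": {"value": value},
    }}


txns = [refund("R1", "-25.00"), refund("R2", "-40.00")]
print(refunds_missing_qb_credit(txns, [Decimal("25.00")]))  # ['R2']
```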

**Holds:** Transactions in status `F` (Funds on Hold) have not been deposited yet.
Note them separately — they'll appear in next month's settlement.
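
A minimal sketch of setting holds aside before matching. `F` (Funds on Hold) is the hold status; `split_holds` and the sample records are hypothetical.

```python
from decimal import Decimal

HOLD_STATUS = "F"  # Funds on Hold


def split_holds(txns):
    """Hypothetical helper: return (held, rest) so holds are reported on their own."""
    held, rest = [], []
    for txn in txns:
        is_held = txn["transaction_info"]["transaction_status"] == HOLD_STATUS
        (held if is_held else rest).append(txn)
    return held, rest


# Hypothetical sample records
txns = [
    {"transaction_info": {"transaction_status": "S", "transaction_amount": {"value": "80.00"}}},
    {"transaction_info": {"transaction_status": "F", "transaction_amount": {"value": "120.00"}}},
]
held, rest = split_holds(txns)
held_total = sum(Decimal(t["transaction_info"]["transaction_amount"]["value"]) for t in held)
print(len(rest), held_total)  # 1 120.00
```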

---

## Square

### Settlement report structure

Square calls these **Payouts**. Each payout covers 1–2 business days of sales.

Key fields from the Square Payouts API:

| Field | Notes |
|---|---|
| `id` | Payout ID |
| `arrived_at` | Date the funds landed in the bank account |
| `amount_money.amount` | Net payout in cents (already minus Square fees) |
| `status` | Use only `PAID` status for reconciliation |

**Fees:** Square deducts fees before the payout, so `amount_money.amount` is net.
When matching against QB, compare to the net bank deposit, not the gross sale total.
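
A sketch of turning Square payouts into net dollar deposits. It assumes USD amounts and reads the date from `arrived_at`; `square_deposits`, the output key `net_amount`, and the sample values are hypothetical.

```python
from decimal import Decimal


def square_deposits(payouts):
    """Hypothetical helper: PAID payouts as net dollar amounts with the date funds landed."""
    return [
        {
            "id": p["id"],
            "arrived_at": p["arrived_at"],
            # Cents to dollars; fees are already deducted, so subtract nothing.
            "net_amount": Decimal(p["amount_money"]["amount"]) / 100,
        }
        for p in payouts
        if p["status"] == "PAID"
    ]


# Hypothetical sample payouts
payouts = [
    {"id": "po-a", "status": "PAID", "arrived_at": "2025-05-02", "amount_money": {"amount": 48215}},
    {"id": "po-b", "status": "FAILED", "arrived_at": "2025-05-03", "amount_money": {"amount": 1000}},
]
print(square_deposits(payouts)[0]["net_amount"])  # 482.15
```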

**Same-day payouts:** If the user has Square Instant Transfer, funds may arrive on
the transaction date. Otherwise, the default is the next business day.
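
A rough sketch of the expected arrival date under each schedule, assuming business days are Monday through Friday and ignoring bank holidays and cutoff times. The helper `expected_arrival` is hypothetical.

```python
from datetime import date, timedelta


def expected_arrival(txn_date, instant):
    """Hypothetical helper: same day for Instant Transfer, else next weekday."""
    if instant:
        return txn_date
    day = txn_date + timedelta(days=1)
    # Assumption: only weekends are skipped (weekday 5 = Saturday, 6 = Sunday).
    while day.weekday() >= 5:
        day += timedelta(days=1)
    return day


friday = date(2025, 5, 2)
print(expected_arrival(friday, instant=True))   # 2025-05-02
print(expected_arrival(friday, instant=False))  # 2025-05-05
```

Under these assumptions a Friday sale lands three calendar days later, which is why matching uses the payout's arrival date rather than the sale date.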

---

## Stripe

### Settlement report structure

Stripe calls these **Payouts**. The Stripe connector returns payout objects plus
the balance transactions within each payout.

Key fields:

| Field | Notes |
|---|---|
| `id` | Payout ID |
| `arrival_date` | Unix timestamp of bank arrival date |
| `amount` | Net payout in cents (fees already deducted) |
| `status` | Use only `paid` for reconciliation |

**Stripe fees:** As with Square, Stripe deducts fees before the payout. Compare net amounts.
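
A minimal sketch of normalizing Stripe payouts for matching, assuming USD amounts and that `arrival_date` should be read in UTC. The helper `stripe_deposits`, the output key `net_amount`, and the sample values are hypothetical.

```python
from datetime import datetime, timezone
from decimal import Decimal


def stripe_deposits(payouts):
    """Hypothetical helper: paid payouts as net dollar amounts with a calendar date."""
    return [
        {
            "id": p["id"],
            # Assumption: interpret the Unix timestamp in UTC.
            "arrival_date": datetime.fromtimestamp(p["arrival_date"], tz=timezone.utc).date(),
            "net_amount": Decimal(p["amount"]) / 100,  # cents to dollars, already net
        }
        for p in payouts
        if p["status"] == "paid"
    ]


# Hypothetical sample payout
payouts = [{"id": "po-1", "status": "paid", "arrival_date": 1746144000, "amount": 125075}]
deposit = stripe_deposits(payouts)[0]
print(deposit["arrival_date"], deposit["net_amount"])  # 2025-05-02 1250.75
```

Passing an explicit time zone matters: converting a midnight UTC timestamp in a US local zone would shift the date back one day.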

**Stripe Connect / platform accounts:** If the user runs a platform on Stripe
Connect, individual transfer payouts may look unusual. Ask the user to confirm
their Stripe account type if payout patterns don't match expectations.

---

## Reconciliation logic (all processors)

Use this logic to match processor deposits against QuickBooks bank deposits:

```
for each processor deposit in target month:
    find QB deposit where:
        abs(QB.amount - processor.net_amount) < USD 0.50
        AND abs(QB.date - processor.arrival_date) <= 2 days

    if match found:
        mark as RECONCILED
    elif abs(QB.amount - processor.net_amount) < USD 0.50 (date mismatch only):
        flag as DATE_MISMATCH (usually a timing difference — low priority)
    elif processor deposit not matched at all:
        flag as MISSING_IN_QB
    elif QB deposit not matched to any processor record:
        flag as UNMATCHED_DEPOSIT (may be ACH, check, or other income)
```

**Multi-processor businesses:** Run this logic independently per processor, then
aggregate the flags. A QB deposit that doesn't match PayPal may legitimately be a
Square payout, so don't flag it as `UNMATCHED_DEPOSIT` until you've checked all
connected processors.
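
The aggregation step could be sketched as follows, assuming each per-processor run yields the set of QB deposit IDs it matched. The helper `aggregate`, the sample IDs, and the extra check for deposits claimed by more than one processor are illustrative assumptions.

```python
from collections import Counter


def aggregate(qb_ids, matched_by_processor):
    """Hypothetical helper: return (unmatched, contested) QB deposit IDs."""
    # Count how many processors claimed each QB deposit.
    claims = Counter(
        qb_id for matched in matched_by_processor.values() for qb_id in matched
    )
    unmatched = [i for i in qb_ids if claims[i] == 0]  # no processor matched it
    # Assumption: independent runs may claim the same deposit, so surface those too.
    contested = [i for i in qb_ids if claims[i] > 1]
    return unmatched, contested


# Hypothetical IDs: QB-2 misses PayPal but matches Square, so it is not flagged.
qb_ids = ["QB-1", "QB-2", "QB-3"]
matches = {"paypal": {"QB-1"}, "square": {"QB-2"}, "stripe": set()}
print(aggregate(qb_ids, matches))  # (['QB-3'], [])
```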
