# QuickBooks Reconciliation Reference

## Reports to pull

### Profit & Loss (P&L)

Pull the **Profit and Loss** report via the QuickBooks connector with these settings:
- Date range: first day through last day of the target month
- Accounting method: **Accrual**, unless the user has said they use cash-basis accounting
- Include all accounts
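
The date range is easy to get wrong in February and 30-day months. This minimal sketch
derives it from the calendar; the `month_range` helper is hypothetical.

```python
import calendar
from datetime import date


def month_range(year: int, month: int) -> tuple:
    """Hypothetical helper: first and last day of a month as ISO strings."""
    # monthrange returns (weekday of the 1st, number of days in the month).
    last_day = calendar.monthrange(year, month)[1]
    return date(year, month, 1).isoformat(), date(year, month, last_day).isoformat()


print(month_range(2024, 2))  # ('2024-02-01', '2024-02-29')
```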

Key fields used downstream:

| Field | Notes |
|---|---|
| `TotalRevenue` | Top-line revenue |
| `GrossProfit` | Revenue minus COGS |
| `GrossProfitMargin` | Compute as `GrossProfit / TotalRevenue` (undefined when revenue is zero) |
| `NetIncome` | Bottom line |
| `TotalExpenses` | Operating expenses subtotal |
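
The margin is the one computed field in the table. A minimal sketch of the calculation,
assuming the report has already been flattened into a dict keyed by the field names above
(the helper name and sample figures are hypothetical):

```python
from decimal import Decimal
from typing import Optional


def gross_profit_margin(report: dict) -> Optional[Decimal]:
    """Hypothetical helper: GrossProfit / TotalRevenue, or None if revenue is zero."""
    # Assumption: the report is a flat dict; str() avoids binary float artifacts.
    revenue = Decimal(str(report["TotalRevenue"]))
    if revenue == 0:
        return None  # The ratio is undefined for a month with no revenue.
    return Decimal(str(report["GrossProfit"])) / revenue


# Illustrative figures only.
pnl = {"TotalRevenue": "20000.00", "GrossProfit": "8000.00"}
print(f"{gross_profit_margin(pnl):.1%}")  # 40.0%
```

Returning `None` rather than `0` keeps "no revenue" distinct from "zero margin".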

### Transaction Register

Pull the **Transaction List by Date** report (or an equivalent) for the target month.
This line-item detail is used to flag uncategorized transactions and detect duplicates.

Key fields:

| Field | Notes |
|---|---|
| `TxnID` | Transaction ID, shared by all rows of a split transaction |
| `TxnDate` | Transaction date (not posting date) |
| `TxnType` | Invoice, Payment, Expense, Deposit, etc. |
| `Amount` | Positive = income, negative = expense in most QB exports |
| `AccountRef.name` | The GL account category |
| `EntityRef.name` | Vendor or customer name |
| `Memo` | Free-text description |
| `AttachmentCount` | > 0 means a receipt is attached in QB |
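
To show how these fields combine, this sketch lists expenses with no receipt attached. It
takes each row as a dict and follows the negative-means-expense convention
above. The helper and rows are hypothetical.

```python
from decimal import Decimal


def expenses_without_receipts(rows: list) -> list:
    """Hypothetical helper: expense rows that have no attachment in QB."""
    return [
        row
        for row in rows
        # A negative Amount marks an expense in most QB exports.
        if Decimal(str(row["Amount"])) < 0
        # AttachmentCount > 0 means a receipt is attached in QB.
        and not row["AttachmentCount"] > 0
    ]


# Illustrative rows only.
rows = [
    {"Memo": "Toner", "Amount": "-85.00", "AttachmentCount": 0},
    {"Memo": "Rent", "Amount": "-1500.00", "AttachmentCount": 1},
    {"Memo": "Client payment", "Amount": "900.00", "AttachmentCount": 0},
]
print([r["Memo"] for r in expenses_without_receipts(rows)])  # ['Toner']
```

Check the sign convention on a known expense first, since not every export uses it.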

## Identifying uncategorized transactions

Flag a transaction as uncategorized if `AccountRef.name` is any of:
- "Uncategorized Income"
- "Uncategorized Expense"
- "Uncategorized Asset"
- blank / null
- "Ask My Accountant" (QB's built-in "I don't know" category)
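
The rule above can be sketched as a single predicate. It assumes `AccountRef` arrives as a
nested dict that may be missing; the `is_uncategorized` name and the case-insensitive,
whitespace-trimmed comparison are illustrative choices.

```python
UNCATEGORIZED_ACCOUNTS = {
    "uncategorized income",
    "uncategorized expense",
    "uncategorized asset",
    "ask my accountant",
}


def is_uncategorized(row: dict) -> bool:
    """Hypothetical helper: True if the row's account is blank or a catch-all."""
    # Assumption: AccountRef is a nested dict; treat missing or null values as blank.
    name = (row.get("AccountRef") or {}).get("name") or ""
    name = name.strip().lower()
    return name == "" or name in UNCATEGORIZED_ACCOUNTS


print(is_uncategorized({"AccountRef": {"name": "Ask My Accountant"}}))  # True
print(is_uncategorized({"AccountRef": {"name": "Office Supplies"}}))  # False
```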

## Pagination

The QB API returns at most 1,000 rows per request. For businesses with high
transaction volumes, paginate with the `startPosition` and `maxResults` parameters.
Request 500-row batches to stay safely under the limit, and stop once a batch comes
back with fewer rows than requested.
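
A minimal sketch of the paging loop, assuming `startPosition` is 1-based. `fetch_page` is
a hypothetical stand-in for the connector call, not a real QuickBooks function, and the
in-memory ledger exists only to make the example runnable.

```python
from typing import Callable, Iterator

PAGE_SIZE = 500  # Half of the 1,000-row limit.


def fetch_all(fetch_page: Callable, page_size: int = PAGE_SIZE) -> Iterator[dict]:
    """Hypothetical helper: yield every row, one page at a time."""
    start = 1  # Assumption: startPosition is 1-based.
    while True:
        page = fetch_page(startPosition=start, maxResults=page_size)
        yield from page
        if len(page) < page_size:
            return  # A short or empty page means there is nothing left to fetch.
        start += page_size


# Hypothetical stand-in for the connector, backed by an in-memory list.
LEDGER = [{"TxnID": str(i)} for i in range(1200)]


def fake_fetch_page(startPosition: int, maxResults: int) -> list:
    offset = startPosition - 1
    return LEDGER[offset:offset + maxResults]


print(len(list(fetch_all(fake_fetch_page))))  # 1200
```

When the row count is an exact multiple of the page size, the loop makes one extra request
that returns an empty page.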

## Common data issues

**Split transactions** — a single purchase split across multiple categories appears as
multiple rows with the same date and vendor but different amounts. These are NOT
duplicates. Before flagging duplicates, group rows by `TxnID` — rows sharing an ID
are splits of one transaction.
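
One way to apply this is to collapse splits first and compare whole transactions second.
Treating "same date, vendor, and total" as a duplicate candidate is an assumption made for
this sketch, and the helper name and rows are hypothetical.

```python
from collections import defaultdict
from decimal import Decimal


def duplicate_candidates(rows: list) -> list:
    """Hypothetical helper: lists of TxnIDs that look like duplicates of each other."""
    # Step 1: collapse split rows into one record per TxnID.
    txns = {}
    for row in rows:
        txn = txns.setdefault(row["TxnID"], {
            "date": row["TxnDate"],
            "vendor": (row.get("EntityRef") or {}).get("name"),
            "total": Decimal("0"),
        })
        txn["total"] += Decimal(str(row["Amount"]))

    # Step 2: assumption, same date + vendor + total marks a candidate duplicate.
    groups = defaultdict(list)
    for txn_id, txn in txns.items():
        groups[(txn["date"], txn["vendor"], txn["total"])].append(txn_id)
    return [ids for ids in groups.values() if len(ids) > 1]


# Illustrative rows: 101 is a split purchase, 102 re-enters it as a single line.
vendor = {"name": "Acme Supply"}
rows = [
    {"TxnID": "101", "TxnDate": "2024-03-05", "EntityRef": vendor, "Amount": "-60.00"},
    {"TxnID": "101", "TxnDate": "2024-03-05", "EntityRef": vendor, "Amount": "-40.00"},
    {"TxnID": "102", "TxnDate": "2024-03-05", "EntityRef": vendor, "Amount": "-100.00"},
    {"TxnID": "103", "TxnDate": "2024-03-09", "EntityRef": vendor, "Amount": "-100.00"},
]
print(duplicate_candidates(rows))  # [['101', '102']]
```

Comparing totals also catches a purchase entered once as a split and once as a single line,
which a row-by-row comparison would miss.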

**Bank feeds vs. manual entries:** bank-feed transactions have `PrivateNote` set to
"bank feed" or similar, while manual entries often lack a memo. Neither signals a
problem on its own, but knowing the source helps explain why a transaction might lack
a receipt.
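
A rough sketch of labeling the likely source for context. Because the exact note text
varies, the substring match is an assumption, and the helper name and labels are
hypothetical.

```python
def likely_source(row: dict) -> str:
    """Hypothetical helper: best-guess origin of a row, for context only."""
    # Assumption: bank-feed rows mention "bank feed" somewhere in PrivateNote.
    if "bank feed" in (row.get("PrivateNote") or "").lower():
        return "bank feed"
    # A blank memo only suggests a manual entry; it does not prove one.
    if not (row.get("Memo") or "").strip():
        return "possibly manual"
    return "unknown"


print(likely_source({"PrivateNote": "Bank Feed", "Memo": "Fuel"}))  # bank feed
```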

**PayPal transactions already in QB:** if the user has PayPal-QB auto-sync enabled,
PayPal transactions already appear in the register. Don't double-count them during
reconciliation (Step 3). Before matching, check whether the QB deposit lines have
"PayPal" in the account name or memo.
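
That check can be sketched as a partition of the deposit lines. The case-insensitive
substring match and nested `AccountRef` dict are assumptions; the helper name and rows are
hypothetical.

```python
def partition_deposits(rows: list) -> tuple:
    """Hypothetical helper: split deposits into (mentions PayPal, everything else)."""
    paypal, other = [], []
    for row in rows:
        if row.get("TxnType") != "Deposit":
            continue  # Only deposit lines are relevant to this check.
        # Assumption: synced lines mention PayPal in the account name or memo.
        account = (row.get("AccountRef") or {}).get("name") or ""
        text = f"{account} {row.get('Memo') or ''}".lower()
        (paypal if "paypal" in text else other).append(row)
    return paypal, other


# Illustrative rows only.
rows = [
    {"TxnType": "Deposit", "AccountRef": {"name": "PayPal Bank"}, "Memo": ""},
    {"TxnType": "Deposit", "AccountRef": {"name": "Checking"}, "Memo": "PAYPAL TRANSFER"},
    {"TxnType": "Deposit", "AccountRef": {"name": "Checking"}, "Memo": "Check deposit"},
    {"TxnType": "Expense", "AccountRef": {"name": "PayPal Fees"}, "Memo": ""},
]
paypal, other = partition_deposits(rows)
print(len(paypal), len(other))  # 2 1
```

Deposits in the first list are likely already counted in the register.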

**Retainer / deposit transactions:** a customer deposit is not revenue until the
work is delivered. The distinction matters less if the user is on cash-basis
accounting, but still flag any large Deposit-type transaction without a matching
Invoice so the user is aware of it.
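
A minimal sketch of that flag. Neither "large" nor "matching" is defined here, so the
1,000 threshold and the same-customer, same-amount match are assumptions to adjust per
business; the helper name and rows are hypothetical.

```python
from decimal import Decimal

LARGE_DEPOSIT = Decimal("1000")  # Assumption: illustrative cutoff for "large".


def unmatched_large_deposits(rows: list, threshold: Decimal = LARGE_DEPOSIT) -> list:
    """Hypothetical helper: large deposits with no invoice for the same customer and amount."""
    def key(row: dict) -> tuple:
        # Assumption: a match means identical customer name and amount.
        return (row.get("EntityRef") or {}).get("name"), Decimal(str(row["Amount"]))

    invoiced = {key(row) for row in rows if row["TxnType"] == "Invoice"}
    return [
        row
        for row in rows
        if row["TxnType"] == "Deposit"
        and Decimal(str(row["Amount"])) >= threshold
        and key(row) not in invoiced
    ]


# Illustrative rows only.
rows = [
    {"TxnType": "Invoice", "EntityRef": {"name": "Client A"}, "Amount": "2500.00"},
    {"TxnType": "Deposit", "EntityRef": {"name": "Client A"}, "Amount": "2500.00"},
    {"TxnType": "Deposit", "EntityRef": {"name": "Client B"}, "Amount": "5000.00"},
    {"TxnType": "Deposit", "EntityRef": {"name": "Client C"}, "Amount": "200.00"},
]
print([r["EntityRef"]["name"] for r in unmatched_large_deposits(rows)])  # ['Client B']
```

An exact-amount match also flags partial payments and deposits against a prior month's
invoice, so treat the output as a review list rather than a list of errors.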
