# More sources

More systems reconciled. Same close sequence, same packet.

---

## Ledger — whichever is connected

Ledgers are peers (`../../../shared/connector-neutrality.md`). Whichever is connected runs the close.

| Source | What it supplies |
|---|---|
| MYOB | P&L, AR and AP balances, sales totals. No bank balances: the bank side comes from a statement upload |
| NetSuite | P&L and register via reports and SuiteQL. Common at the larger end of the segment |
| QuickBooks | P&L and transaction list; mapped in [quickbooks-reconcile.md](quickbooks-reconcile.md) |
| Xero | P&L, bills, invoices, bank-transaction queue; mapped in [xero-reconcile.md](xero-reconcile.md) |
| Zoho Books | Invoices, expenses, purchase orders, customer payments, bank and cash balances with an uncategorised count per account. No bill object, no bank-transaction feed, no report endpoints: the P&L and the bank statement come as exports; mapped in [zoho-books-reconcile.md](zoho-books-reconcile.md) |

**Two ledgers connected: read both, total from one.** Ask which holds the books being closed and name it in the packet as the source of record. Read the other for anything it uniquely holds (a bank feed the first one lacks, a bill register), but every total, and the reconciliation itself, runs against the named ledger. Never reconcile against both, and never sum a figure across the two: that double-counts.
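
A minimal sketch of "read both, total from one", assuming each ledger has already been read into a plain mapping of dataset name to amounts. The function name, that shape, and the figures are hypothetical, not any connector's API.

```python
from decimal import Decimal


def close_inputs(ledgers, source_of_record):
    """Total the named ledger; keep the other's unique datasets as reference.

    Assumption: `ledgers` is {ledger name: {dataset name: [Decimal, ...]}}.
    """
    if source_of_record not in ledgers:
        raise ValueError("name the ledger that holds the books being closed")
    books = ledgers[source_of_record]

    # Totals read the source of record and nothing else.
    totals = {name: sum(amounts, Decimal("0")) for name, amounts in books.items()}

    # Datasets only another ledger holds are carried along, unsummed.
    reference = {}
    for ledger, datasets in ledgers.items():
        if ledger == source_of_record:
            continue
        for name, amounts in datasets.items():
            if name not in books:
                reference[(ledger, name)] = amounts
    return totals, reference


# Hypothetical data: both ledgers hold the invoices, only Xero holds bills.
ledgers = {
    "Zoho Books": {"invoices": [Decimal("1200"), Decimal("800")]},
    "Xero": {"invoices": [Decimal("1200"), Decimal("800")], "bills": [Decimal("450")]},
}
totals, reference = close_inputs(ledgers, "Zoho Books")
```

The invoices are totaled once, from the named ledger. The bills stay in `reference`, tagged with the ledger they came from.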

---

## Shopify settlement reconciliation

A first-class leg, and a common source of unexplained gaps.

The trap: an order, its payout, and its fees all land on different dates and in different amounts. Gross order value will never tie to a net payout, and the difference is not an error.

Pull three things separately:

- **Orders** — gross, by date
- **Payouts** — net, by settlement date
- **Fees and refunds** — the difference between the two

Then reconcile payouts to the bank, and orders to revenue. Those are two different reconciliations, and conflating them produces a phantom discrepancy every month.
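
A minimal sketch of the two legs kept apart, assuming the month's amounts are already pulled and the ledger books Shopify revenue gross. The function, its arguments, and the individual amounts are hypothetical.

```python
from decimal import Decimal


def reconcile_shopify(orders, payouts, bank_deposits, ledger_revenue):
    """Run the two legs separately. Assumption: revenue is booked gross."""
    gross = sum(orders, Decimal("0"))
    net = sum(payouts, Decimal("0"))
    return {
        # Leg 1: net payouts against what reached the bank.
        "payout_to_bank": net - sum(bank_deposits, Decimal("0")),
        # Leg 2: gross orders against ledger revenue.
        "orders_to_revenue": gross - ledger_revenue,
        # Not a discrepancy: the gap that fees and refunds should explain.
        "gross_minus_net": gross - net,
    }


# Hypothetical amounts.
result = reconcile_shopify(
    orders=[Decimal("20000"), Decimal("18400")],
    payouts=[Decimal("19000"), Decimal("17910")],
    bank_deposits=[Decimal("19000"), Decimal("17910")],
    ledger_revenue=Decimal("38400"),
)
```

A clean month shows zero on both legs and a non-zero `gross_minus_net`. That figure equals fees and refunds only when every order settled inside the month; orders paid out after month-end sit in it too.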

If the payout read fails (the connector's scopes exclude Shopify Payments), the orders-to-revenue leg still runs; the payout-to-bank leg takes the payout report the owner exports from Shopify, or is listed as not reconciled this month. Say which.

```
Shopify: USD 38,400 in orders, USD 36,910 paid out, USD 1,490 in fees and refunds.
Payouts tie to the bank. Fees are coded to merchant fees.
```
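
The fallback for a failed payout read can be sketched as three outcomes, each with a note for the packet. `PayoutReadError`, the reader callable, and the note wording are assumptions for illustration; the real connector may signal a missing scope differently.

```python
class PayoutReadError(Exception):
    """Hypothetical: raised when the scopes exclude Shopify Payments."""


def payout_leg(read_payouts, exported_report=None):
    """Return (payouts, packet note); the note always names the path taken."""
    try:
        return read_payouts(), "Payouts read from the Shopify connector."
    except PayoutReadError:
        if exported_report is not None:
            return exported_report, "Payouts taken from the owner's exported report."
        # No data: report the leg as skipped rather than estimating it.
        return None, "Payout-to-bank not reconciled this month."


def missing_scope():
    """Stand-in for a connector read that fails."""
    raise PayoutReadError


payouts, note = payout_leg(missing_scope)
```

Returning the note with the data makes it hard to use a fallback without saying so.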

---

## Ramp and Expensify

Card spend and expense detail. These close the gap between what was actually spent and what has been coded.

Pull outstanding transactions and unsubmitted or unapproved expenses, and flag anything uncoded as an open item in the close packet rather than letting it disappear:

```
Open items:
  USD 4,180 in Ramp card spend, 23 transactions, not yet coded
  USD 610 in Expensify reports submitted but not approved
```

An owner who closes the month without seeing those items closes on a wrong number.
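
One way to build those two open-item lines, as a sketch. The keys `amount`, `account_code`, and `state`, and the state value `"submitted"`, are assumed names, not Ramp or Expensify fields.

```python
from decimal import Decimal


def open_items(ramp_txns, expensify_reports):
    """Summarize uncoded card spend and unapproved reports as packet lines."""
    # Assumption: an empty or missing account_code means "not yet coded".
    uncoded = [t["amount"] for t in ramp_txns if not t.get("account_code")]
    # Assumption: "submitted" means sent for approval but not yet approved.
    pending = [r["amount"] for r in expensify_reports if r["state"] == "submitted"]

    lines = []
    if uncoded:
        lines.append(
            f"USD {sum(uncoded):,} in Ramp card spend, "
            f"{len(uncoded)} transactions, not yet coded"
        )
    if pending:
        lines.append(
            f"USD {sum(pending):,} in Expensify reports submitted but not approved"
        )
    return lines


# Hypothetical data.
lines = open_items(
    [
        {"amount": Decimal("1250"), "account_code": None},
        {"amount": Decimal("300")},
        {"amount": Decimal("75"), "account_code": "6100"},
    ],
    [
        {"amount": Decimal("210"), "state": "submitted"},
        {"amount": Decimal("90"), "state": "approved"},
    ],
)
```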

Two things to keep in mind while pulling them:

- **Expensify is read-only search.** It reports expenses, reports, receipts, and approval states; it changes nothing. The has-receipt filter is what surfaces the substantiation gap — "USD 2,140 across 17 expenses with no receipt attached" is a close-packet line an accountant will actually use.
- **Ramp can write, and the close is not where it writes.** Approving a bill or marking it ready to sync belongs to `ap-processor` behind its own payment gate. Here, Ramp is read-only: card spend, bill status, and account balances. Reimbursements can appear in both Ramp and Expensify; count them once.
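
Counting reimbursements once needs a rule for what makes two records the same. This sketch assumes a match on date, merchant, and amount; that key and the field names are hypothetical, and a shared ID would be a better key if the two systems carry one.

```python
from collections import Counter
from decimal import Decimal


def reimbursement_total(ramp, expensify):
    """Total reimbursements across both systems, counting overlaps once."""
    def keys(rows):
        # Assumption: (date, merchant, amount) identifies a reimbursement.
        return Counter((r["date"], r["merchant"], r["amount"]) for r in rows)

    # Counter union keeps the larger count per key, so a record in both
    # systems counts once while two identical expenses in one system stay two.
    merged = keys(ramp) | keys(expensify)
    return sum((amount * n for (_, _, amount), n in merged.items()), Decimal("0"))


# Hypothetical data: the taxi appears in both systems.
taxi = {"date": "2025-03-04", "merchant": "Taxi", "amount": Decimal("40")}
hotel = {"date": "2025-03-05", "merchant": "Hotel", "amount": Decimal("220")}
total = reimbursement_total([taxi], [taxi, hotel])
```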

---

## Payroll — whichever is connected

Gusto and QuickBooks Payroll are peers. Step 5a reads the month's totals from
whichever is connected and checks them against the ledger's payroll expense.

**Gusto.** Two reads:

| Read | Parameters | Fields used |
|---|---|---|
| `list_payrolls` | `include=totals`; filter on `check_date` within the month (the list may also carry `pay_period.start_date` / `end_date`) | `totals.gross_pay`, `totals.employer_taxes`, `totals.employee_taxes`, `totals.net_pay`, `check_date` |
| `list_contractor_payments` | `start_date`, `end_date` = first and last day of the month; `group_by_date=true` | `total.wages`, `total.reimbursements` |

Keep only processed payrolls; an unprocessed run in the list is a plan, not a
payment, and belongs to `payroll-prep`. Contractor payments cover US
contractors only. Say so in the footnote when the row is non-zero, and when the
business pays international contractors, say those payments are not included.
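
A minimal sketch of the `list_payrolls` filter. `check_date` and the four
`totals` fields come from the table above; the figures are sample data. The
input is the processed payrolls only, with `check_date` already parsed to a
`date`.

```python
from datetime import date
from decimal import Decimal

FIELDS = ("gross_pay", "employer_taxes", "employee_taxes", "net_pay")


def month_payroll_totals(processed_payrolls, year, month):
    """Sum processed runs whose check date falls inside the month."""
    sums = dict.fromkeys(FIELDS, Decimal("0"))
    runs = 0
    for p in processed_payrolls:
        check = p["check_date"]
        # Skip other months.
        if (check.year, check.month) != (year, month):
            continue
        runs += 1
        for field in FIELDS:
            # str() first so a float amount converts from its printed value.
            sums[field] += Decimal(str(p["totals"][field]))
    return runs, sums


# Hypothetical data: only the first run qualifies for March.
t = {"gross_pay": "5000.00", "employer_taxes": "400.00",
     "employee_taxes": "900.00", "net_pay": "4100.00"}
payrolls = [
    {"check_date": date(2025, 3, 14), "totals": t},
    {"check_date": date(2025, 4, 11), "totals": t},
]
runs, sums = month_payroll_totals(payrolls, 2025, 3)
```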

**QuickBooks Payroll.** `qbo_payroll_get_company_last_payroll_run` returns the
most recent run with its totals; runs earlier in the month are in the payroll
summary export. Confirm the field names before the first close.

**The cross-check.** Net pay + employer taxes + contractor wages, compared to
the ledger's payroll expense lines for the month:

```
Payroll (Gusto): 2 runs, GBP 18,420 gross, GBP 1,660 employer taxes,
GBP 14,210 net. Contractors: GBP 2,400.
Ledger payroll expense: GBP 18,270. Delta GBP 150 — the 28 Mar run posted to April.
```
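
The same arithmetic as a sketch. The function name and the figures are for
illustration.

```python
from decimal import Decimal


def payroll_cross_check(net_pay, employer_taxes, contractor_wages, ledger_lines):
    """Return (expected, booked, delta) for the month's payroll."""
    expected = net_pay + employer_taxes + contractor_wages
    booked = sum(ledger_lines, Decimal("0"))
    # Delta is ledger minus expected: a negative delta means the ledger is short.
    return expected, booked, booked - expected


# Hypothetical figures.
expected, booked, delta = payroll_cross_check(
    net_pay=Decimal("8200"),
    employer_taxes=Decimal("800"),
    contractor_wages=Decimal("1000"),
    ledger_lines=[Decimal("8900"), Decimal("1000")],
)
```

Net pay excludes employee taxes and deductions. A ledger that books wages at
gross will sit higher by the amounts withheld, so check that before treating a
positive delta as a posting error.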

**What never enters the packet:** employee names, rates, hours, deductions,
home addresses, or any per-person amount. The connector returns them; the
close does not need them and does not reproduce them.
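
One way to enforce that is an allowlist: copy the run-level fields and nothing
else. A sketch using the `list_payrolls` fields named above.

```python
ALLOWED_TOTALS = ("gross_pay", "employer_taxes", "employee_taxes", "net_pay")


def packet_row(payroll):
    """Build a new row from allowlisted, run-level fields only."""
    row = {field: payroll["totals"][field] for field in ALLOWED_TOTALS}
    row["check_date"] = payroll["check_date"]
    return row


# Hypothetical response: any other key it carries is never copied.
row = packet_row({
    "check_date": "2025-03-14",
    "totals": {"gross_pay": "5000.00", "employer_taxes": "400.00",
               "employee_taxes": "900.00", "net_pay": "4100.00"},
})
```

A blocklist would leak any personal field added to the response later; an
allowlist ignores it by default.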

---

## What doesn't change

- The reconcile sequence, the P&L narrative, and the close packet format
- Duplicate detection and split-transaction handling
- The CSV and statement-upload path, which still produces a full close
- Never invent a number. An unavailable source is named as unavailable in the packet

---

## Naming the sources in the packet

The close packet gets forwarded to accountants and lenders. It has to say what it was built from and what wasn't available:

```
Reconciled: Xero (ledger: bills, invoices, and bank transactions), Shopify
(settlements), PayPal, Ramp (cards).
Not available: Stripe — auth expired Jul 24. Stripe activity is not included
in this close.
```

Name the ledger and, where its register was assembled from parts, say which parts.

The "Not available" line protects the owner. A close packet that silently omits a processor is worse than one that names the omission.
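
A minimal sketch of a source note that cannot drop a source silently. It assumes a list of the sources the business is known to use; the function, its arguments, and the exact wording are hypothetical.

```python
def source_note(expected, reconciled, unavailable):
    """Build the note. Assumed shapes: {name: detail} and {name: reason}."""
    # Every expected source must be reconciled or declared unavailable.
    missing = [s for s in expected if s not in reconciled and s not in unavailable]
    if missing:
        raise ValueError("unaccounted sources: " + ", ".join(missing))

    # An empty detail string prints the name alone.
    parts = [f"{n} ({d})" if d else n for n, d in reconciled.items()]
    lines = ["Reconciled: " + ", ".join(parts) + "."]
    for name, reason in unavailable.items():
        lines.append(
            f"Not available: {name} ({reason}). "
            f"{name} activity is not included in this close."
        )
    return "\n".join(lines)


note = source_note(
    expected=["Xero", "PayPal", "Stripe"],
    reconciled={"Xero": "ledger: bills, invoices, and bank transactions", "PayPal": ""},
    unavailable={"Stripe": "auth expired Jul 24"},
)
```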
