# Xero — Reconciliation Reference

Sibling of [quickbooks-reconcile.md](quickbooks-reconcile.md). Same close
sequence, same packet; the reads and the "needs attention" signal differ
because Xero's data model does.

**Tool names below come from the Xero connector's published surface.
Confirm each against the connected server before the first live close.**

---

## Reports to pull

### Profit & Loss

Call `get_profit_and_loss` for the target month, first to last day. Use accrual
basis unless the owner runs cash-basis books. Downstream fields match the
QuickBooks path: total revenue, gross profit, net income, total operating
expenses.
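
A minimal sketch of the date range, since a hard-coded month end silently drops
days. `month_bounds` is a hypothetical helper; how the two dates are passed to
`get_profit_and_loss` depends on the connected server and is not shown.

```python
import calendar
from datetime import date


def month_bounds(year: int, month: int) -> tuple[date, date]:
    """Hypothetical helper: first and last day of the target month."""
    # monthrange returns (weekday of day 1, number of days in the month).
    last_day = calendar.monthrange(year, month)[1]
    return date(year, month, 1), date(year, month, last_day)


start, end = month_bounds(2024, 2)
print(start.isoformat(), end.isoformat())  # 2024-02-01 2024-02-29
```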

### The register — what "every line item" means in Xero

Xero has no single read that returns the month's transaction register. The
register for the close is assembled from three separate reads:

| Part | Tool | What it holds |
|---|---|---|
| Bills | `get_bills` with `include_line_items=true` | Supplier invoices, paid and unpaid |
| Invoices | `get_invoices` with `include_line_items=true` | Customer invoices, paid and unpaid |
| Bank queue | `get_bank_account_transactions` | Bank-feed lines, reconciled and unreconciled |

`get_bank_account_transactions` is not the monthly register on its own; the
tool's own description says not to treat it that way. Bills and invoices carry
the account-coded detail; the bank queue shows what has and has not been
matched.

**State the scope in the packet.** The "Reconciled" line reads: *"Xero
(ledger: bills, invoices, and bank transactions for the month)."* An
accountant reading the packet needs to know the register was assembled from
documents plus bank lines, not exported as one report.

Key fields:

| Field | Notes |
|---|---|
| `date` | Document or bank line date |
| `status` | `AUTHORISED` (approved, unpaid), `PAID`, `DRAFT`, `VOIDED`. Drafts are excluded from the close |
| `contact.name` | Supplier or customer |
| `total` | Document total; compare to bank line amount when matching |
| `account_code` | GL account on each line item |
| `line_item_cardinality` | Number of lines on the document. Above 1 means a split |
| `has_attachments` | Present only when `include_line_items=true` |
| `is_reconciled` (bank line) | Whether the bank-feed line has been matched to a document |
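
Putting the three parts together might look like the sketch below, assuming
each read has already been collected into a list of dicts keyed by the fields
above. `assemble_register`, its output keys, and the sample rows are
hypothetical.

```python
SCOPE = "Xero (ledger: bills, invoices, and bank transactions for the month)."


def assemble_register(bills: list[dict], invoices: list[dict],
                      bank_lines: list[dict]) -> dict:
    """Hypothetical helper: combine the three reads into one register."""

    def without_drafts(docs: list[dict]) -> list[dict]:
        # Drafts are excluded from the close; every other status is kept.
        return [d for d in docs if d["status"] != "DRAFT"]

    return {
        "scope": SCOPE,  # text for the packet's "Reconciled" line
        "bills": without_drafts(bills),
        "invoices": without_drafts(invoices),
        "bank_lines": list(bank_lines),  # reconciled and unreconciled alike
    }


# Illustrative rows only.
register = assemble_register(
    bills=[{"status": "AUTHORISED"}, {"status": "DRAFT"}],
    invoices=[{"status": "PAID"}],
    bank_lines=[{"is_reconciled": False}],
)
print(len(register["bills"]))  # 1
```

The parts stay separate rather than merging into one list, because a paid bill
and its bank line describe the same money and would otherwise count twice.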

---

## The "needs attention" signal: unreconciled bank lines, not uncategorized

Xero requires an account code when a bank line is reconciled, so the
QuickBooks categories ("Uncategorized Expense," "Ask My Accountant") do not
arise. The equivalent signal is **bank lines still unreconciled at month end**:
money that moved but has not been matched to a bill, invoice, or spend/receive
transaction.

Step 2 for a Xero ledger reports:

```
Unreconciled bank lines:   14 lines, AUD 6,240 across 2 accounts
```

and lists those lines for the owner to reconcile in Xero before the close
advances.
The Step 6 summary block's "Needs attention" row carries this count.

Do not present an unreconciled line as an error. It is work not yet done,
and the owner may have a reason (a payout not yet split, a supplier bill not
yet entered). Name it, count it, and let them decide.

---

## Duplicate detection: scan documents, not bank lines

A bill entered twice in Xero sits as two `AUTHORISED` documents and produces
**no bank line until one of them is paid**. A bank-side duplicate scan cannot
see it. For a Xero ledger, Step 4 therefore scans bills and invoices instead.

Flag a pair as a suspected duplicate when all four hold:

- Same `contact.name`
- Same `total` (within 0.01 in the base currency)
- Dated within 5 calendar days of each other
- Both unpaid (`AUTHORISED`), or one unpaid and one paid within the window

Present pairs to the owner exactly as the QuickBooks path does. Recurring
weekly bills from the same supplier are the usual false positive.

**Splits are one document.** A bill with several line items is one document
with `line_item_cardinality` above 1. The QuickBooks rule "group by `TxnID`
before comparing" maps to "compare documents, never lines" here. Two lines on
one bill are never a duplicate pair.
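
The four tests can be sketched as follows. The function names and the labels
`A`, `B`, `C` are hypothetical. The sketch assumes dates are already parsed, and
it reads the payment date from `fully_paid_on_date`; where the connector does
not expose that field, read the date from the bill's payments instead.

```python
from datetime import date
from decimal import Decimal
from itertools import combinations


def is_suspected_duplicate(a: dict, b: dict) -> bool:
    """Hypothetical helper: True when all four conditions hold."""
    first, second = sorted((a, b), key=lambda d: d["status"])
    return (
        a["contact"]["name"] == b["contact"]["name"]
        and abs(Decimal(a["total"]) - Decimal(b["total"])) <= Decimal("0.01")
        and abs((a["date"] - b["date"]).days) <= 5
        # Both unpaid, or one unpaid and one paid within the window.
        and first["status"] == "AUTHORISED"
        and (
            second["status"] == "AUTHORISED"
            or (
                second["status"] == "PAID"
                and abs((second["fully_paid_on_date"] - first["date"]).days) <= 5
            )
        )
    )


def suspected_pairs(documents: dict[str, dict]) -> list[tuple[str, str]]:
    """Compare whole documents, never line items."""
    return [
        (label_a, label_b)
        for (label_a, a), (label_b, b) in combinations(documents.items(), 2)
        if is_suspected_duplicate(a, b)
    ]


# Illustrative bills only; C is 7 days after A and 6 after B, so out of range.
supplier = {"name": "Example Supplier"}
bills = {
    "A": {"contact": supplier, "total": "220.00",
          "date": date(2025, 3, 3), "status": "AUTHORISED"},
    "B": {"contact": supplier, "total": "220.01",
          "date": date(2025, 3, 4), "status": "PAID",
          "fully_paid_on_date": date(2025, 3, 5)},
    "C": {"contact": supplier, "total": "220.00",
          "date": date(2025, 3, 10), "status": "AUTHORISED"},
}
print(suspected_pairs(bills))  # [('A', 'B')]
```

Calling it once for bills and once for invoices keeps a contact who is both
supplier and customer from pairing a bill with an invoice. `Decimal` keeps the
0.01 boundary exact.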

---

## Receipts: check the document first, then the folder

Xero stores attachments on the bill or invoice. Before scanning a receipts
folder (Step 5), read `has_attachments` on each expense document above the
attention threshold. The field is returned only when `include_line_items=true`
is passed to `get_bills` and `get_invoices`; without that parameter it is
absent and every document looks as if it has no receipt.

- `has_attachments = true` → "receipt on file (Xero)"
- `false` → fall back to the folder scan, then to asking the owner

Payments coded straight from the bank feed with no bill behind them
(spend-money transactions) have no bill or invoice to carry `has_attachments`.
Treat those like a QuickBooks expense with no attachment.
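
A sketch of the lookup order for a bill or invoice. `receipt_status`, the
`in_folder` callback standing in for the folder scan, and every label except
"receipt on file (Xero)" and "receipt on file" are hypothetical.

```python
from decimal import Decimal
from typing import Callable


def receipt_status(doc: dict, threshold: Decimal,
                   in_folder: Callable[[dict], bool]) -> str:
    """Hypothetical helper: document first, then folder, then the owner."""
    if abs(Decimal(doc["total"])) <= threshold:
        return "at or below threshold"
    if "has_attachments" not in doc:
        # Absent is not the same as false: the read omitted the parameter.
        raise ValueError("re-read with include_line_items=true")
    if doc["has_attachments"]:
        return "receipt on file (Xero)"
    if in_folder(doc):  # assumed stand-in for the Step 5 folder scan
        return "receipt on file"
    return "ask the owner"


# Illustrative document only.
bill = {"total": "180.00", "has_attachments": True}
print(receipt_status(bill, Decimal("25"), in_folder=lambda d: False))
# receipt on file (Xero)
```

Raising on a missing field turns the "everything lacks a receipt" failure into
a visible one instead of a long, wrong list of questions for the owner.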

---

## Processor settlements: the payout is already a ledger line

Businesses on Xero commonly receive Square, Stripe, and PayPal payouts through a
bank feed. The payout is therefore already in the ledger as a bank line, and
the reconciliation question is whether that line has been matched, not
whether a ledger line exists.

Step 3 for a Xero ledger:

1. Among the unreconciled bank transactions, find lines whose payee or
   reference names a processor (Square, Stripe, PayPal, Shopify Payments).
2. List them per processor as the action items: *"Stripe: 4 payouts,
   AUD 3,180, unreconciled."*
3. Match reconciled processor lines to the processor's settlement report
   net-to-net as usual, for fee verification. Use the settlement CSV path
   when a processor's payouts have no bank feed or when the owner wants fees
   checked.

A processor payout with no bank line at all (feed not set up, or a bank account
kept manually) falls back to the CSV match in
[paypal-settlements.md](paypal-settlements.md).

---

## Country, currency, and financial year

`get_organisation_info` returns the organisation's base currency and country;
`get_organisation_financial_year` returns the year end. Read them once at
the start of the close if the business context does not already carry them,
and use them for:

- Every amount in the packet (`AUD 12,400`, never `$`)
- The 0.50 / 0.01 / 25 thresholds, which are in the base currency
- Whether Step 9 offers `/tax-prep` at all (US only)

The governing rule is in `../../../shared/currency-and-locale.md`.
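
A sketch of "read once, reuse everywhere." The two callbacks stand in for the
tool calls; the context keys `base_currency`, `country`, and `year_end` and
whole-unit rounding are the sketch's own. The business context holds the
country as a two-letter code.

```python
from decimal import Decimal
from typing import Callable


def ensure_locale(context: dict, read_org_info: Callable[[], tuple[str, str]],
                  read_year_end: Callable[[], str]) -> dict:
    """Hypothetical helper: call Xero only for what the context lacks."""
    if "base_currency" not in context or "country" not in context:
        currency, country = read_org_info()  # stands in for get_organisation_info
        context.setdefault("base_currency", currency)
        context.setdefault("country", country)
    if "year_end" not in context:
        # Stands in for get_organisation_financial_year.
        context["year_end"] = read_year_end()
    return context


def format_amount(amount: Decimal, context: dict) -> str:
    """Currency code prefix, never a symbol; rounds to whole units."""
    return f"{context['base_currency']} {amount:,.0f}"


def offers_tax_prep(context: dict) -> bool:
    """Step 9 gate: US only. The context holds a two-letter country code."""
    return context["country"] == "US"


# Illustrative values only.
ctx = ensure_locale(
    {},
    read_org_info=lambda: ("AUD", "AU"),
    read_year_end=lambda: "30 June",
)
print(format_amount(Decimal("12400"), ctx), offers_tax_prep(ctx))
# AUD 12,400 False
```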

---

## Graceful degradation — Xero not connected or not authorised

Take this path only when no Xero entry works. If `small-business:xero` is
unauthorised but the owner's own Xero entry is live, Xero counts as connected:
call the owner's entry instead
(`../../../shared/connector-neutrality.md`, "One connector, two registrations").

Ask for **two exports** from Xero: the **Profit and Loss** report for the
month, and the **Account Transactions** report with all accounts selected for
the same period. Neither contains the other. The Account Transactions
report is the register; unreconciled lines do not appear in it, so ask the
owner for the unreconciled count from the bank reconciliation screen as a
third item, or say in the packet that it was not available.
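
The decision reduces to a small check, sketched here under the assumption that
each registered Xero entry has already been probed to a working / not-working
flag. `choose_source` and the entry name `owner-xero` are hypothetical.

```python
FALLBACK_REQUESTS = [
    "Profit and Loss report for the month",
    "Account Transactions report, all accounts, same period",
    "Unreconciled count from the bank reconciliation screen",
]


def choose_source(entries: dict[str, bool]) -> tuple[str, list[str]]:
    """Hypothetical helper: entries maps entry name to "does it work"."""
    working = [name for name, works in entries.items() if works]
    if working:
        # Any live entry means Xero is connected; no exports are needed.
        return "live", working
    return "exports", FALLBACK_REQUESTS


# "owner-xero" is a made-up name for the owner's own registration.
print(choose_source({"small-business:xero": False, "owner-xero": True}))
# ('live', ['owner-xero'])
```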

---

## Pagination and limits

Each read returns one page of results. Request the month once per bank account
and once per document type, then page each request until the response says
there is no more.
Do not stop at the first page and call the register complete.
