# Zoho Books — Reconciliation Reference

Sibling of [quickbooks-reconcile.md](quickbooks-reconcile.md) and
[xero-reconcile.md](xero-reconcile.md). Same close sequence, same packet;
the reads and the "needs attention" signal differ because the connector
exposes different data.

Every call takes `organization_id`; get it once from
`list_organizations` (or `get_organization`, which also returns the locale
fields) and reuse it.

---

## What the connector holds, and what it does not

| Holds | Does not hold |
|---|---|
| Invoices, estimates, sales orders, customer payments | Bills, vendor payments |
| Expenses, purchase orders | Bank transactions or a bank feed |
| Bank and cash accounts with balances and an uncategorised count | Journals |
| Contacts (customers and vendors, with a 1099 flag) | Any report: P&L, cash flow, aging |
| Chart of accounts with balances (`list_chart_of_accounts` with `showbalance`) | |
| Organisation record: country, currency, fiscal year start | |

State these gaps in the packet: an accountant needs to know which parts came from
the connector and which from an export.

---

## Reports to pull

### Profit & Loss — from an export

There is no P&L endpoint. Ask for the **Profit and Loss** export (Reports →
Profit and Loss → Export, target month) before Step 2 runs, even when Zoho
Books is connected. Say why in one line: *"Zoho Books doesn't expose
reports through the connector, so I need the P&L export; everything else I
can read directly."*

When the owner cannot export, use a stand-in: invoiced revenue from
`list_invoices` (`date_start`/`date_end`, `response_option=3` for the summed
`total`) minus recorded expenses from `list_expenses` for the same range.
Label it *"invoiced minus recorded, not a P&L"* everywhere it appears.
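
A minimal sketch of the stand-in, assuming every `total` is already in the
base currency. It sums the listed documents instead of using
`response_option=3`, because whether that summed `total` leaves out `draft`
and `void` invoices is not confirmed here. `stand_in` and the sample amounts
are illustrative.

```python
from decimal import Decimal

EXCLUDED = {"draft", "void"}
LABEL = "invoiced minus recorded, not a P&L"


def _sum_totals(documents: list) -> Decimal:
    # Decimal via str avoids float rounding; draft and void are skipped.
    return sum(
        (Decimal(str(d["total"])) for d in documents
         if d.get("status") not in EXCLUDED),
        Decimal("0"),
    )


def stand_in(invoices: list, expenses: list) -> str:
    """Hypothetical helper: the figure always travels with its label."""
    # Assumption: all totals are in the base currency.
    net = _sum_totals(invoices) - _sum_totals(expenses)
    return f"{net:.2f} ({LABEL})"


invoices = [
    {"total": 1200.00, "status": "paid"},
    {"total": 300.50, "status": "unpaid"},
    {"total": 999.00, "status": "draft"},
]
expenses = [{"total": 450.25}]
print(stand_in(invoices, expenses))
# 1050.25 (invoiced minus recorded, not a P&L)
```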

### The register — three document lists

| Part | Tool | What it holds |
|---|---|---|
| Invoices | `list_invoices` with `date_start` / `date_end`, `per_page` up to 200 | Customer invoices, all statuses; `status` filter for `paid`, `unpaid`, `overdue`, `draft`, `void` |
| Expenses | `list_expenses` with `date_start` / `date_end` | Money spent, coded to an `account_name`, with `vendor_name` and `status` |
| Purchase orders | `list_purchase_orders` for the month | Open commitments to vendors |

Exclude `draft` and `void` documents from the close. Page until
`page_context.has_more_page` is false; a single page is not the month.

Key fields:

| Field | Notes |
|---|---|
| `date`, `due_date` | Document dates |
| `status`, `current_sub_status` | `overdue` carries `due_days` as text ("Overdue by 323 days") |
| `customer_name` / `vendor_name` | Counterparty |
| `total`, `balance` | Document total and what is still unpaid |
| `has_attachment` | Receipt or document attached |
| `reminders_sent`, `last_reminder_sent_date` | Invoice chase history |
| `currency_code`, `exchange_rate` | Per document; `bcy_*` fields are base currency |
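
One of these fields needs normalising before it can be compared. A minimal
sketch, using the `due_days` wording shown in the table. The helper name is
hypothetical.

```python
import re
from typing import Optional


def days_overdue(doc: dict) -> Optional[int]:
    """Days overdue as a number; None when the text cannot be parsed."""
    if doc.get("status") != "overdue":
        return 0
    # Text like "Overdue by 323 days".
    match = re.search(r"(\d+)\s+day", doc.get("due_days", ""))
    return int(match.group(1)) if match else None
```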

---

## The "needs attention" signal: uncategorised transactions per account

`list_bank_accounts` (`filter_by=Status.Active`) returns each bank and cash
account with `current_balance`, `bank_balance`, and
`uncategorized_transactions`. That count is the attention signal — bank-feed
lines the owner has not yet coded.

Step 2 for a Zoho Books ledger reports:

```
Uncategorised bank transactions:   9 across 2 accounts (Operating 7, Savings 2)
```
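
A minimal sketch that builds this line from the account list, passed in as a
dict of account name to account record. `attention_line` is a hypothetical
helper.

```python
def attention_line(accounts: dict) -> str:
    """Total the uncategorised counts and name the accounts that hold them."""
    prefix = "Uncategorised bank transactions:   "
    flagged = [
        (name, a["uncategorized_transactions"])
        for name, a in accounts.items()
        if a["uncategorized_transactions"] > 0
    ]
    if not flagged:
        return prefix + "0"
    total = sum(count for _, count in flagged)
    noun = "account" if len(flagged) == 1 else "accounts"
    detail = ", ".join(f"{name} {count}" for name, count in flagged)
    return f"{prefix}{total} across {len(flagged)} {noun} ({detail})"
```

Accounts with a zero count are left out so the line names only where the
work is.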

The lines themselves cannot be listed through the connector. Tell the owner
the count per account, and that the lines need categorising in Zoho Books
(Banking → account → Uncategorized) before the close advances. The Step 6
summary block's "Needs attention" row carries this count.

`Undeposited Funds` is a cash account in this list, not a bank. A large
balance there at month end means customer payments received and not yet
deposited — name it as an open item, not as cash on hand.

---

## Duplicate detection: scan documents

Same rule as Xero: a document keyed twice is two documents. Step 4 scans
invoices and expenses separately and flags a pair when all of these hold:

- Same `customer_name` (invoices) or `vendor_name` (expenses)
- Same `total` (within 0.01 in the base currency)
- Dated within 5 calendar days of each other
- Both unpaid, or one paid inside the window

Recurring expenses (`recurring_expense_id` set) and invoices created from a
recurring invoice (`recurring_invoice_id` set) are the usual false positives;
show the id so the owner sees why.

---

## Receipts: check the document, then the folder

`has_attachment` on invoices and expenses says whether a file is attached.
For any document above the attention threshold, read that field first:

- `true` → "receipt on file (Zoho Books)"
- `false` → fall back to the folder scan, then to asking the owner
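
The fallback order can be sketched as follows. `in_folder` is a hypothetical
callback standing in for the folder scan, the threshold is passed in by the
caller, and the two fallback messages are placeholder wording.

```python
from decimal import Decimal
from typing import Callable, Optional


def receipt_status(doc: dict, threshold: Decimal,
                   in_folder: Callable[[dict], bool]) -> Optional[str]:
    """Check the document, then the folder, then the owner."""
    if Decimal(str(doc["total"])) <= threshold:
        return None  # not above the attention threshold: no check
    if doc.get("has_attachment"):
        return "receipt on file (Zoho Books)"
    if in_folder(doc):  # hypothetical folder scan
        return "receipt on file (folder)"  # placeholder wording
    return "ask the owner"  # placeholder wording
```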

---

## Processor settlements: no bank feed, so the CSV match runs

The connector has no bank-transaction list, so a payout cannot be found as a
ledger line. Step 3 for a Zoho Books ledger goes straight to the CSV match in
[paypal-settlements.md](paypal-settlements.md): the processor's settlement
report against the **bank statement** the owner uploads. Ask for the
statement in the same breath as the P&L export.

Two things the connector does supply for this leg:

- `list_customer_payments` for the month — payments recorded against
  invoices, with `payment_mode` and `reference_number`. A processor payout
  that was recorded as a customer payment shows here.
- Invoices carry `payment_options.payment_gateways` — which gateways (Stripe,
  PayPal) the invoice was set up to accept. That tells you which processor's
  settlement to expect for it.
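
A minimal sketch of both reads. It assumes that the owner typed the payout's
reference into `reference_number`, which is not guaranteed. Both helper names
are hypothetical.

```python
def expected_processors(invoices: list) -> list:
    """Gateways the month's invoices were set up to accept."""
    gateways = []
    for invoice in invoices:
        options = invoice.get("payment_options") or {}
        for gateway in options.get("payment_gateways") or []:
            if gateway not in gateways:
                gateways.append(gateway)
    return gateways


def payments_for_payout(payments: list, payout_reference: str) -> list:
    """Customer payments whose reference equals the payout's reference."""
    # Assumption: the payout reference was recorded in reference_number.
    wanted = payout_reference.strip().lower()
    return [
        p for p in payments
        if (p.get("reference_number") or "").strip().lower() == wanted
    ]
```

An empty match is not proof the payout is missing; the bank statement match
still decides that.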

---

## Country, currency, and financial year

`get_organization` returns `country_code`, `currency_code`, and
`fiscal_year_start_month`, a zero-based month index (`0` = January). The year
end is the last day of the month before the start month: `0` gives
31 December, `3` (April) gives 31 March. Read these fields at the
start of the close if the business context does not carry them, and use them
for every amount, the thresholds, and whether Step 9 offers `/tax-prep`. The
rule is `../../../shared/currency-and-locale.md`.
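
The zero-based index is easy to get wrong by one. A minimal sketch, assuming
the financial year starts on the first day of the indexed month;
`fiscal_year_end` is a hypothetical helper.

```python
from datetime import date, timedelta


def fiscal_year_end(start_index: int, on: date) -> date:
    """Last day of the financial year that contains the given date."""
    start_month = start_index + 1  # 0 = January, so shift to 1-12
    # Assumption: the year starts on day 1 of start_month.
    start_year = on.year if on.month >= start_month else on.year - 1
    # The day before the next financial year begins.
    return date(start_year + 1, start_month, 1) - timedelta(days=1)


print(fiscal_year_end(0, date(2024, 6, 15)))  # 2024-12-31
print(fiscal_year_end(3, date(2024, 6, 15)))  # 2025-03-31
```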

---

## Graceful degradation — Zoho Books not connected

Take this path only when no Zoho Books entry works. If
`small-business:zoho-books` is unauthorized but the owner's own Zoho Books
entry is live, Zoho Books counts as connected: call the owner's entry
instead (`../../../shared/connector-neutrality.md`, "One
connector, two registrations").

Ask for **three exports**: the **Profit and Loss** report, the **Account
Transactions** report (all accounts, the month), and the **bank statement**.
The uncategorised count comes from the Banking screen; ask for it as a fourth
item or say in the packet that it was not available.
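
A minimal sketch of what to ask for on each path. `entries` is a hypothetical
map of registration name to whether that entry works; the item names follow
this document.

```python
def items_to_request(entries: dict) -> list:
    """What to ask the owner for, given which Zoho Books entries work."""
    # entries is hypothetical: {registration name: works (bool)}.
    if any(entries.values()):
        # Connected: reports and the bank feed are still out of reach.
        return ["Profit and Loss", "bank statement"]
    return [
        "Profit and Loss",
        "Account Transactions",
        "bank statement",
        "uncategorised count (Banking screen)",
    ]
```

One working entry is enough to stay on the connected path.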

---

## Pagination and limits

`per_page` goes to 200 on invoices; the default is 10. Set it explicitly, and
keep paging while `page_context.has_more_page` is true. Sums come cheaper
from `response_option=3` (count and
totals only) than from listing every document.
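
A rough sketch of the cost difference between page sizes, at one call per
page. `calls_needed` is a hypothetical helper and 450 invoices is an
illustrative count.

```python
import math

MAX_PER_PAGE = 200  # invoice limit; the default is 10


def calls_needed(count: int, per_page: int = 10) -> int:
    """Estimate connector calls for a month with the given invoice count."""
    # Even an empty month costs one call.
    return max(1, math.ceil(count / min(per_page, MAX_PER_PAGE)))


print(calls_needed(450))                    # 45
print(calls_needed(450, per_page=200))      # 3
```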
