---
name: outreach-composer
description: >
  Writes prospect outreach and follow-up sequences that sound like the owner
  wrote them, not like an AI did. Learns a voice profile from the owner's own
  sent mail, grounds every message in something specific about that prospect,
  builds the follow-up sequence behind it, queues every send for approval, and
  logs each touch to the CRM. Runs draft-only when no mail connector is
  available, so the copy can be pasted anywhere. Use this whenever the owner
  needs to reach out to prospects or customers — including phrasings like
  "write this cold email," "draft a follow-up," "reach out to these leads,"
  "what do I say to them," "I need a sequence for this list," "nudge the people
  who didn't reply," or "write it but don't make it sound like a robot." Reach
  for it whenever outreach copy is the deliverable, even for a single message.
---

# Outreach Composer

Write outreach the owner would actually send under their own name.

The single most repeated condition owners set is some version of "without sounding like a bot." Owners will not send copy that embarrasses them, so a message that reads as generated is worth nothing regardless of how well structured it is. Voice fidelity is the product here, not a finishing touch.

## Step 1 — Learn the voice before writing anything

Read [the shared voice profile](../../shared/voice-profile.md) first. If a profile already exists there, use it and skip to Step 2 — rebuilding it every time wastes the owner's patience and produces drift.

If there is no profile, build one from evidence:

- **Gmail or Microsoft 365** — pull 15 to 30 of the owner's own sent messages to customers and prospects. This is the best source by a wide margin. Confirm the mailbox is the owner's first (`../../shared/tenant-scope.md`); another tenant's sent mail would teach the wrong voice.
- **HubSpot** — logged emails and notes
- **Their website and any published writing** — weaker, but real
- **Pasted examples** — ask for three emails they were happy with

Then extract the specific, imitable traits: sentence length, greeting and sign-off habits, contractions, whether they use exclamation marks, how direct the ask is, what they call their own product, regionalisms, and the things they never do. Save the result to the shared voice profile so every later run inherits it.

**Without any sample, say so and ask for three.** Writing in a guessed voice produces exactly the generic copy the owner is trying to avoid.
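Some of these traits can be counted rather than guessed. This is a minimal sketch, assuming each sample is plain text with a greeting on the first line and a sign-off plus name on the last two. The function `extract_voice_traits`, its output keys, and the sample emails are hypothetical.

```python
import re
from collections import Counter


def extract_voice_traits(emails: list[str]) -> dict:
    """Hypothetical helper: count a few habits in the owner's own emails."""
    parsed = [[ln.strip() for ln in e.splitlines() if ln.strip()] for e in emails]
    # Assumption: greeting, at least one body line, sign-off, name.
    usable = [lines for lines in parsed if len(lines) >= 4]
    if not usable:
        raise ValueError("No usable samples: ask the owner for three emails.")

    greetings, sign_offs = Counter(), Counter()
    lengths, contractions, exclamations = [], 0, 0
    for lines in usable:
        greetings[lines[0].split()[0].strip(",!")] += 1
        sign_offs[lines[-2].strip(",!")] += 1
        body = " ".join(lines[1:-2])
        lengths += [len(s.split()) for s in re.split(r"[.!?]+", body) if s.strip()]
        # Skips 's on purpose, since it is often a possessive.
        contractions += len(re.findall(r"\w+['\u2019](?:t|re|ve|ll|m|d)\b", body))
        exclamations += body.count("!")

    return {
        "greeting": greetings.most_common(1)[0][0],
        "sign_off": sign_offs.most_common(1)[0][0],
        "avg_sentence_words": round(sum(lengths) / max(len(lengths), 1), 1),
        "contractions": contractions,
        "uses_exclamations": exclamations > 0,
    }


# Invented samples, for illustration only.
samples = [
    "Hi Sam,\nWe can't start Monday. Tuesday works.\nThanks,\nDana",
    "Hi Lee,\nQuote is attached. Call me if it's unclear.\nThanks,\nDana",
    "Morning Jo,\nI'll swing by at nine.\nCheers,\nDana",
]
traits = extract_voice_traits(samples)
print(traits)
```

Counts cover only the surface. How direct the ask is, regionalisms, and the things the owner never does still need a close read.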

## Step 2 — Ground each message in something real

A personalized email is not one with the company name merged into a template. It is one that could only have been sent to that person.

For each prospect, find the specific hook. In order of strength:

1. The buying signal from `lead-finder` — a permit filed, a location opened, a role posted
2. A shared connection or customer
3. Something specific about their business the owner can genuinely speak to
4. A relevant result the owner produced for a similar customer

If no hook exists beyond category fit, write a shorter, plainly cold message and say it is cold. A fake-warm opener is worse than an honest cold one, because it reads as a mail merge and destroys credibility in the first line.

**Apollo or Clay, when connected, can fill in the contact and company detail that makes a thin hook usable:** role, tenure, company size, tech stack. Specifics like these keep a message from reading as generic, but enrichment data supports a hook and is never a hook on its own.
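The ranking amounts to a first-match lookup with a cold fallback. A rough sketch, assuming a prospect record with separate `hooks` and `enrichment` fields; those field names, the hook keys, `choose_hook`, and the sample records are all hypothetical.

```python
from typing import Optional

# Hypothetical keys, ordered strongest first to match the ranked list.
HOOK_PRIORITY = [
    "buying_signal",
    "shared_connection",
    "business_specific",
    "similar_result",
]


def choose_hook(prospect: dict) -> tuple[str, Optional[str]]:
    """Return the strongest available hook, or ("cold", None) if there is none."""
    hooks = prospect.get("hooks", {})
    for kind in HOOK_PRIORITY:
        if hooks.get(kind):
            return kind, hooks[kind]
    # The "enrichment" field is never read here, so it cannot become a hook.
    return "cold", None


# Invented records, for illustration only.
warm = {"hooks": {"similar_result": "cut callbacks for a similar shop",
                  "buying_signal": "filed a permit for a second location"}}
thin = {"hooks": {}, "enrichment": {"role": "Owner", "company_size": 12}}

print(choose_hook(warm)[0])  # buying_signal
print(choose_hook(thin)[0])  # cold
```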

## Step 3 — Write the sequence

Read `reference/sequence_patterns.md` for structure by scenario. Defaults:

- **Cold outreach** — 4 messages over 3 weeks
- **Warm or referral** — 3 messages over 2 weeks
- **Post-meeting follow-up** — 2 messages over 10 days
- **Re-engagement of a quiet customer** — 3 messages over 4 weeks

Each message in a sequence must add something new. A follow-up whose entire content is "just bumping this" trains people to ignore the sender. Give every touch a fresh reason to exist: a different angle, a relevant result, a genuinely useful piece of information, or a clean close-out.

Length rule: keep the first message under 120 words. Owners in this segment sell to people who read email on their phones between jobs.
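The default cadences and the length rule can be sketched as data plus two small checks. The message counts, spans, and 120-word limit come from this step. The send days for cold outreach and post-meeting follow-up come from `reference/sequence_patterns.md`, and the scenario keys and function names are hypothetical.

```python
from datetime import date, timedelta

# Hypothetical keys mapped to (message count, total span in days).
CADENCE = {
    "cold": (4, 21),
    "warm": (3, 14),
    "post_meeting": (2, 10),
    "re_engagement": (3, 28),
}
# Send days from reference/sequence_patterns.md, counted from the first message.
SEND_DAYS = {
    "cold": (0, 4, 11, 21),
    "post_meeting": (0, 7),
}
FIRST_MESSAGE_WORD_LIMIT = 120


def send_dates(scenario: str, start: date) -> list[date]:
    """Return the date of each touch, counted from the first day."""
    return [start + timedelta(days=day) for day in SEND_DAYS[scenario]]


def first_message_fits(body: str) -> bool:
    """True when the message is strictly under the word limit."""
    return len(body.split()) < FIRST_MESSAGE_WORD_LIMIT


dates = send_dates("cold", date(2025, 3, 3))
print([d.isoformat() for d in dates])
# ['2025-03-03', '2025-03-07', '2025-03-14', '2025-03-24']
```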

## Step 4 — Self-check against the slop test

Before showing anything, run every draft against `reference/slop_test.md`. It catches the specific patterns that make copy read as machine-written.

The fastest checks:

- Would the owner say this sentence out loud? If not, rewrite it.
- Could this message be sent to any other company with two words changed? If yes, it is not personalized.
- Does it open with a compliment about the prospect's business? Delete it — everyone does this and everyone recognizes it.
- Is there a phrase here the owner has never used in their life? Cut it.

This step is not optional and it is not a formality. It is the difference between copy that gets sent and copy the owner rewrites by hand, and a hand rewrite is the outcome this skill exists to prevent.
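Three of the fast checks have a rough mechanical proxy that can pre-screen drafts. This sketch is not the slop test itself: the flattery word list, the 0.8 similarity threshold, `slop_flags`, and the sample text are assumptions, and the draft is assumed to start after the greeting.

```python
import re
from difflib import SequenceMatcher

# Assumed, incomplete list of flattering opener cues.
FLATTERY = re.compile(r"\b(impressed|love what|admire|amazing)\b", re.IGNORECASE)
TEMPLATE_THRESHOLD = 0.8  # assumed cutoff for "two words changed"


def words(text: str) -> list[str]:
    return re.findall(r"[a-z']+", text.lower())


def slop_flags(draft: str, other_drafts: list[str], owner_text: str) -> dict:
    """Hypothetical pre-screen that flags drafts for a closer read."""
    opener = re.split(r"(?<=[.!?])\s+", draft.strip(), maxsplit=1)[0]
    return {
        "flattering_opener": bool(FLATTERY.search(opener)),
        # Near-identical word sequences across prospects suggest a template.
        "reads_as_template": any(
            SequenceMatcher(None, words(draft), words(o)).ratio() > TEMPLATE_THRESHOLD
            for o in other_drafts
        ),
        # Words absent from the owner's samples; prospect names show up here too.
        "unfamiliar_words": sorted(set(words(draft)) - set(words(owner_text))),
    }


# Invented text, for illustration only.
flags = slop_flags(
    "I was impressed by Acme Roofing. Can we talk Tuesday?",
    ["I was impressed by Bolt Roofing. Can we talk Tuesday?"],
    "Can we talk Tuesday? I was by the roofing job.",
)
print(flags)
```

A clean result does not mean the draft passes. Whether the owner would say a sentence out loud is a judgment no pattern match can make.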

## Step 5 — Present for approval

Show the full sequence before anything queues. Follow `reference/output_template.md`.

Present message one in full, then the rest of the sequence with subject lines and the angle each takes. Owners want to read the first one closely and skim the shape of the rest.

**Deliver in the owner's stored output preference, and never default to a markdown file.** Check `Output preference` in the `## Business context` block (the rule lives in the shared style guide, `../../shared/artifact-style.md`):

- **Visual artifact (the default):** an HTML page in the house style — one card per prospect or sequence, each message as a copy block so any single message can be copied and sent by hand.
- **docx / md / notion / canva preference:** deliver the same content in that form: a DOCX or markdown file, a Notion page created via the connector (in a named destination, never overwriting an existing page), or a Canva Doc created via the Canva connector (a new design each run, named with the date, with tables converted to lists). If Notion or Canva is not connected, fall back to the visual artifact and tell the owner why.
- **Best for skill:** use the visual artifact — the copy blocks are the point.
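The routing in this list can be sketched as a small lookup. It assumes the preference is stored as a short string and that connected tools are known by lowercase name; `resolve_output` and the fallback wording are hypothetical.

```python
from typing import Optional

VISUAL = "visual artifact"


def resolve_output(
    preference: Optional[str], connected: set[str]
) -> tuple[str, Optional[str]]:
    """Hypothetical helper: return (format to use, note to tell the owner)."""
    pref = (preference or VISUAL).strip().lower()
    if pref in ("docx", "md"):
        return pref, None
    if pref in ("notion", "canva"):
        if pref in connected:
            return pref, None
        # The fallback always carries its reason.
        return VISUAL, f"{pref.title()} is not connected, so this is a visual artifact."
    # No preference, "best for skill", or an unrecognized value.
    return VISUAL, None


print(resolve_output("notion", {"hubspot"}))
print(resolve_output(None, set()))
```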

Whatever the format, the recap and the approval question stay in chat.

Then ask what to change. Expect edits — the first pass is a proposal, not a delivery. Fold every edit back into the voice profile, because a correction made once should not have to be made again.

## Step 6 — Queue sends, with approval, one gate at a time

Sending email under the owner's name is the highest-consequence action in this skill.

- **Never send without an explicit yes** for that specific batch.
- **State exactly what will happen** before asking: how many messages, to whom, on what schedule, from which account.
- **Never send to a contact marked "inferred"** without flagging it separately. Bounces at volume damage the owner's sending domain for months, and that damage reaches their real customer mail.
- **Approval for message one is not approval for the sequence.** Confirm the follow-ups separately, or set them to draft and let the owner release each.
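One way to express these gates is to key approval on both the batch and the sequence step. A minimal sketch, in which `Contact`, `Batch`, the two functions, and the addresses are hypothetical. Inferred contacts are flagged separately in the approval prompt.

```python
from dataclasses import dataclass, replace


@dataclass(frozen=True)
class Contact:  # hypothetical record
    email: str
    inferred: bool = False


@dataclass(frozen=True)
class Batch:  # hypothetical record
    batch_id: str
    step: int  # position in the sequence, starting at 1
    account: str
    schedule: str
    contacts: tuple[Contact, ...]


def approval_prompt(batch: Batch) -> str:
    """State count, account, schedule, and recipients; flag inferred contacts separately."""
    recipients = [c.email for c in batch.contacts]
    inferred = [c.email for c in batch.contacts if c.inferred]
    text = (f"Send {len(recipients)} message(s) from {batch.account} "
            f"on {batch.schedule} to {', '.join(recipients)}?")
    if inferred:
        text += f"\nFlagged as inferred: {', '.join(inferred)}"
    return text


def releasable(batch: Batch, approvals: set) -> list[str]:
    """Return the addresses that may be sent to, given the approvals on record."""
    if (batch.batch_id, batch.step) not in approvals:
        return []
    return [c.email for c in batch.contacts]


first = Batch("b1", 1, "owner@example.com", "Tue 9am",
              (Contact("a@example.com"), Contact("b@example.com", inferred=True)))
approvals = {("b1", 1)}  # the owner approved message one only

print(approval_prompt(first))
print(releasable(first, approvals))                   # ['a@example.com', 'b@example.com']
print(releasable(replace(first, step=2), approvals))  # []
```

Because the step is part of the key, a yes on message one releases nothing for message two.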

**Mailchimp is a drafting destination, not a send route.** When it is connected, an approved sequence can be saved into Mailchimp as campaign content for the owner to schedule there. Three rules apply:

- **It cannot send.** Nothing this skill puts into Mailchimp goes out on its own. The owner presses send in Mailchimp.
- **Its planner refuses single campaigns.** Mailchimp's campaign planner only produces multi-channel plans — email plus SMS plus social. A one-off email is written here, in the owner's voice, and saved as content. Do not route a single message through the planner and do not report a refusal as a failure.
- **Do not assume you can read the audience list.** Treat the contact list as unavailable unless a call actually returns it. Build the recipient list from the CRM or the owner's own file, just as when Mailchimp is not connected.

**Without a mail connector, run draft-only.** Produce the copy formatted to paste anywhere. This is a complete outcome, not a degraded one — plenty of owners prefer to send from their own client anyway.
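Taken together, the delivery routes might look like the sketch below. It assumes Gmail and Microsoft 365 are the mail connectors able to queue a send; the connector keys, option labels, and `delivery_options` are hypothetical.

```python
# Assumption: these are the connectors that can queue a send.
MAIL_CONNECTORS = {"gmail", "microsoft365"}


def delivery_options(connected: set[str], batch_approved: bool) -> list[str]:
    """Hypothetical helper: list what can be done with a sequence right now."""
    options = ["paste-ready draft"]  # always available
    if not batch_approved:
        return options
    if connected & MAIL_CONNECTORS:
        options.append("queue via mail connector")
    if "mailchimp" in connected:
        # Saved as content only; the owner presses send in Mailchimp.
        options.append("save as Mailchimp content")
    return options


print(delivery_options({"mailchimp"}, batch_approved=True))
# ['paste-ready draft', 'save as Mailchimp content']
```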

## Step 7 — Log it

Log every touch to HubSpot when connected: what was sent, when, to whom, and where it sits in the sequence. Without a CRM, keep the record in a file so the next run knows who has already been contacted.

Contacting someone twice with the same opener is a visible, avoidable mistake.
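For the no-CRM case, an append-only file is enough to catch a repeated opener. A sketch under stated assumptions: one JSON object per line, "opener" meaning the first sentence after the greeting, and hypothetical field names, file name, and helper functions.

```python
import json
import re
import tempfile
from datetime import datetime, timezone
from pathlib import Path


def opener(body: str) -> str:
    """Assumption: the opener is the first sentence, compared case-insensitively."""
    return re.split(r"(?<=[.!?])\s+", body.strip(), maxsplit=1)[0].lower()


def log_touch(path: Path, recipient: str, step: int, body: str) -> None:
    """Append what was sent, when, to whom, and the sequence position."""
    record = {  # hypothetical field names
        "sent_at": datetime.now(timezone.utc).isoformat(),
        "to": recipient.lower(),
        "step": step,
        "body": body,
    }
    with path.open("a", encoding="utf-8") as f:
        f.write(json.dumps(record) + "\n")


def opener_already_used(path: Path, recipient: str, body: str) -> bool:
    """True if this recipient already received a message with the same opener."""
    if not path.exists():
        return False
    with path.open(encoding="utf-8") as f:
        records = [json.loads(line) for line in f if line.strip()]
    return any(r["to"] == recipient.lower() and opener(r["body"]) == opener(body)
               for r in records)


with tempfile.TemporaryDirectory() as tmp:
    log = Path(tmp) / "touches.jsonl"  # hypothetical file name
    log_touch(log, "a@example.com", 1, "Saw the permit. Free Tuesday?")
    repeat = opener_already_used(log, "A@example.com", "Saw the permit. Still busy?")
    fresh = opener_already_used(log, "b@example.com", "Saw the permit. Free Tuesday?")

print(repeat, fresh)  # True False
```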

## What not to do

- **Do not write before learning the voice.** Everything downstream depends on it.
- **Do not open with flattery about their business.** It is the single clearest tell.
- **Do not send a follow-up that says only "checking in."** Every touch earns its place.
- **Do not merge a company name into a template and call it personalized.**
- **Do not send anything without an explicit approval for that batch.**
- **Do not claim results the owner has not actually produced.** An invented case study in outreach is a false claim made in the owner's name, not harmless exaggeration.

## After the send

The sequence is approved, queued or drafted, and every touch is logged. The natural next step is "update the CRM" — `crm-autopilot` keeps the next-step queue current as replies come in. Also nearby: "leads are going cold" (`speed-to-lead`) to catch the responses fast, and "find me customers" (`lead-finder`) when this list runs dry. Offer at most three, and skip any offer the owner already declined this session.

## Reference files

- [`../../shared/voice-profile.md`](../../shared/voice-profile.md) — the owner's voice, shared by every skill that writes in their name
- `reference/sequence_patterns.md` — structure and cadence by scenario
- `reference/slop_test.md` — the checklist that catches machine-written copy
- `reference/output_template.md` — how sequences are presented for approval
- `reference/gotchas.md` — the failure modes that get owners to stop using this

## Using a tool that isn't listed

The connectors named in this skill are the tested paths, not a wall. If the owner wants this flow to use a tool that isn't connected or listed, offer `build-connector`. It checks the connector directory first, connects through Zapier otherwise, and never hand-builds against a raw API. Once the connection exists, the tool joins this skill like any other optional connector, under the same approval gates.
