# Gotchas

The failure modes that get an owner to stop using this skill after one bad draft.

---

## Gotcha: writing before learning the voice

**Why it matters:** The first draft is where trust is won or lost. A generically competent email confirms the owner's fear that this will sound like a bot, and they go back to writing by hand.

### Bad

```
Owner: "Write these 12 prospects an intro email."
Claude: [writes a well-structured, entirely generic email]
```

### Good

```
Claude: [reads the shared voice profile — empty]
        "Before I write anything, I want to sound like you. Can I read your
        last 20 sent emails to customers? Or paste me three you were happy with."
```

One extra step, and every draft afterward inherits the owner's voice.
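
One way to enforce the order is a gate that runs before any drafting. This is a minimal sketch: `VoiceProfile`, `next_step`, and the step names are hypothetical, and the threshold of three samples is an assumption borrowed from the "three you were happy with" ask.

```python
from dataclasses import dataclass, field

MIN_SAMPLES = 3  # Assumption: three emails is enough to start drafting.


@dataclass
class VoiceProfile:
    """Hypothetical shape for the shared voice profile."""
    samples: list[str] = field(default_factory=list)


def next_step(profile: VoiceProfile) -> str:
    """Hypothetical gate: ask for samples until there are enough to draft from."""
    if len(profile.samples) < MIN_SAMPLES:
        return "ask_for_samples"
    return "draft"
```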

---

## Gotcha: a contact with a phone number and no email

**Why it matters:** Drafting an email for a contact who has no email address produces a message that can never be sent, and inventing or pattern-guessing an address for them is how a sending domain gets flagged.

### Bad

```
Owner: "Write all 12."
Claude: [drafts 12 emails, including 3 for contacts who have only a phone number]
```

### Good

```
3 of these have a phone number and no email. I'm not drafting email for
them. Two options:

  · A call script: same opener, same reason for reaching out, written to be said aloud
  · Send them back to lead-finder to look for an address first

Which?
```

Never draft an email for a contact with no email address, and never guess one to make the batch look complete.
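
The rule amounts to sorting the batch before drafting. A minimal sketch follows, with `Contact`, `route`, and the bucket names as hypothetical stand-ins. Sending a contact with neither email nor phone straight to lead-finder is an assumption.

```python
from dataclasses import dataclass
from typing import Optional


@dataclass(frozen=True)
class Contact:
    """Hypothetical contact record."""
    name: str
    email: Optional[str] = None
    phone: Optional[str] = None


def route(contacts: list[Contact]) -> dict[str, list[Contact]]:
    """Sort contacts by what can be done with them. Never fills in an address."""
    routes: dict[str, list[Contact]] = {
        "draft_email": [],
        "ask_owner": [],
        "lead_finder": [],
    }
    for contact in contacts:
        if contact.email:
            routes["draft_email"].append(contact)
        elif contact.phone:
            # Phone only: the owner picks a call script or a lead-finder lookup.
            routes["ask_owner"].append(contact)
        else:
            # Assumption: with nothing to call or email, look for an address.
            routes["lead_finder"].append(contact)
    return routes
```

The record is frozen on purpose, so no later step can quietly write a guessed address into it.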

---

## Gotcha: the compliment opener

**Why it matters:** "I've been following your work and I'm impressed by what you're building" is the most recognizable line in cold email. Everyone sends it, so it signals mass send in the first sentence, and nothing after it gets read.

### Bad

```
I came across Ridgeline Property Group and was really impressed by the
portfolio you've built.
```

### Good

```
Saw you filed for the Kellogg Street building. Congratulations.
```

A fact beats a compliment. It also proves someone actually looked.

---

## Gotcha: the empty follow-up

**Why it matters:** "Just bumping this to the top of your inbox" says the sender has nothing to add but wants attention anyway. It converts poorly and it costs goodwill.

### Bad

```
Subject: Re: Kellogg Street
Hi Dana — just following up on my note below. Let me know your thoughts!
```

### Good

```
Subject: Re: Kellogg Street
Hi Dana — one thing I should've mentioned. Corwin & Bay went from 9 separate
contracts to 1 last year, came out 14% cheaper. Same setup as yours.
Thanks, Ray
```

Every follow-up adds something new, or it does not get sent.
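
If each planned message is tagged with the fact it adds, empty ones can be dropped mechanically. This is a rough sketch: the `Touch` record, its `new_fact` field, and `worth_sending` are all hypothetical, and matching facts by normalized text is an assumption that will miss rephrased repeats.

```python
from dataclasses import dataclass


@dataclass(frozen=True)
class Touch:
    """Hypothetical planned message and the one new fact it carries."""
    body: str
    new_fact: str = ""


def worth_sending(touches: list[Touch]) -> list[Touch]:
    """Keep only messages that add a fact not already used in the sequence."""
    seen: set[str] = set()
    kept: list[Touch] = []
    for touch in touches:
        # Assumption: the same text, ignoring case and padding, is the same fact.
        fact = touch.new_fact.strip().casefold()
        if fact and fact not in seen:
            seen.add(fact)
            kept.append(touch)
    return kept
```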

---

## Gotcha: merge-field personalization

**Why it matters:** Recipients recognize a template instantly. A message that could go to any company with two words changed is not personalized, and calling it personalized is worse than sending it plain.

### Bad

```
Hi {{first_name}}, I noticed {{company}} is doing great work in the
{{industry}} space.
```

### Good

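Each message opens with that company's own trigger: the specific event that prompted the outreach, like a building filing. Twelve prospects means twelve different first lines. If a prospect has no trigger, that message is shorter and does not pretend to be anything but cold.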
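
The "two words changed" test can be approximated by masking names and looking for openers that collapse into the same line. A minimal sketch, assuming each draft is an opener paired with the names it mentions; `template_key` and `flag_templated` are hypothetical helpers.

```python
import re
from collections import Counter

# Matches an unfilled merge field such as {{first_name}}.
MERGE_FIELD = re.compile(r"\{\{\s*\w+\s*\}\}")


def template_key(opener: str, names: list[str]) -> str:
    """Hypothetical helper: mask names so filled-in templates look identical."""
    for name in names:
        opener = opener.replace(name, "<name>")
    return opener.casefold()


def flag_templated(drafts: list[tuple[str, list[str]]]) -> list[int]:
    """Return indexes of openers that are unfilled or shared across the batch."""
    # Assumption: each draft is (first line, person and company names in it).
    keys = [template_key(opener, names) for opener, names in drafts]
    counts = Counter(keys)
    return [
        i
        for i, (opener, _) in enumerate(drafts)
        if MERGE_FIELD.search(opener) or counts[keys[i]] > 1
    ]
```

A clean result only shows the openers differ. It does not show that any of them cites a real trigger.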

---

## Gotcha: sending without explicit approval

**Why it matters:** Email goes out under the owner's name to real customers and prospects. There is no undo. A wrong send can cost a relationship the owner has spent years on.

### Bad

Queue the sequence because the owner said "yes, looks good" about message one.

### Good

Approval is per batch and per stage. State what will happen, wait for a yes:

```
4 messages to Dana Whitfield over 21 days, from ray@okonkwomechanical.com.
Queue it?
```

Approving message one is not approving messages two through four.
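
One way to keep a narrow yes from stretching is to record exactly what was approved. In this sketch, `ApprovalLog` and its methods are hypothetical, and treating each message number as a stage is an assumption.

```python
class ApprovalLog:
    """Hypothetical record of explicit approvals, keyed by batch and stage."""

    def __init__(self) -> None:
        self._approved: set[tuple[str, int]] = set()

    def approve(self, batch: str, stages: set[int]) -> None:
        """Record a yes for exactly the stages the owner was shown."""
        self._approved.update((batch, stage) for stage in stages)

    def can_queue(self, batch: str, stages: set[int]) -> bool:
        """Allow queueing only when every requested stage has its own yes."""
        # Assumption: stage numbers are message numbers within the sequence.
        return bool(stages) and all(
            (batch, stage) in self._approved for stage in stages
        )
```

A yes to message one records stage 1 only, so a request to queue stages 1 through 4 is refused until the owner has approved all four.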

---

## Gotcha: sending to inferred addresses at volume

**Why it matters:** This is the most damaging failure here, and the owner has no way to see it coming. Bounces at volume get the sending domain flagged. That degrades delivery of their real customer email for months, and nobody connects it back to an outreach batch from July.

### Bad

Send to all 12, including the 3 pattern-guessed addresses.

### Good

```
⚠ 3 of 12 contacts are inferred, not verified. Recommend confirming those
first — bounces at volume hurt your sending domain for months, including your
customer mail.

Approve all 12, or just the 9 verified?
```

Give the owner the real choice. They cannot be expected to know the risk.
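
Building the question from the data keeps the warning from being skipped. A minimal sketch, assuming each address carries a verified flag; `approval_prompt` is a hypothetical name and the wording is shortened.

```python
def approval_prompt(verified_by_address: dict[str, bool]) -> str:
    """Hypothetical helper: warn whenever a batch holds inferred addresses."""
    # Assumption: True means verified, False means pattern-guessed.
    total = len(verified_by_address)
    verified = sum(verified_by_address.values())
    inferred = total - verified
    if inferred == 0:
        return f"All {total} addresses are verified. Approve?"
    return (
        f"{inferred} of {total} addresses are inferred, not verified. "
        "Recommend confirming those first.\n"
        f"Approve all {total}, or just the {verified} verified?"
    )
```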

---

## Gotcha: a follow-up landing after a reply

**Why it matters:** Nothing says "automated" more clearly than a "just following up" arriving two days after the recipient already answered.

### Bad

Sequence runs on schedule regardless of replies.

### Good

Any reply stops the sequence. An out-of-office counts too, and holds it until the notice expires. Hand the thread to the owner.
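
Run before every scheduled send, the check might look like this sketch. `Reply`, `sequence_state`, and the state names are hypothetical. Two behaviors are assumptions: the sequence resumes once an out-of-office expires, and an out-of-office with no end date is treated as a full stop.

```python
from dataclasses import dataclass
from datetime import date
from typing import Optional


@dataclass(frozen=True)
class Reply:
    """Hypothetical inbound message on the thread."""
    out_of_office: bool = False
    away_until: Optional[date] = None  # Last day away, when the notice gives one.


def sequence_state(replies: list[Reply], today: date) -> str:
    """Return "stopped", "held", or "running" for the next scheduled send."""
    state = "running"
    for reply in replies:
        # A human reply ends the sequence. Assumption: so does an undated notice.
        if not reply.out_of_office or reply.away_until is None:
            return "stopped"
        # Assumption: a dated notice holds the sequence through its last day only.
        if today <= reply.away_until:
            state = "held"
    return state
```

Checking at send time matters more than checking at queue time, because the reply arrives in between.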

---

## Gotcha: an invented result

**Why it matters:** "We helped a similar company cut costs 30%" in an email the owner sends under their own name is a claim they will have to defend on the call. If it is not true, that is a real problem, not a stylistic one.

### Bad

```
We've helped dozens of property managers reduce HVAC spend by up to 30%.
```

Where did 30% come from? Nowhere.

### Good

```
Corwin & Bay went from 9 separate contracts to 1 last year, came out 14%
cheaper.
```

Pull the number from actual customer data, or leave the claim out. If the owner has no comparable result to cite, say what they do instead of inventing evidence.
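
Deriving the figure from records, and returning nothing when there are none, leaves no room to invent one. A minimal sketch: `savings_claim` is a hypothetical helper, and it assumes before and after costs are stored as whole cents.

```python
from typing import Optional


def savings_claim(
    customer: str, before_cents: Optional[int], after_cents: Optional[int]
) -> Optional[str]:
    """Hypothetical helper: build a savings claim from records, or return None."""
    # Assumption: costs are integer cents, and None means no record exists.
    if before_cents is None or after_cents is None or before_cents <= 0:
        return None
    # Floor division rounds down, so the claim never overstates the saving.
    percent = (before_cents - after_cents) * 100 // before_cents
    if percent <= 0:
        return None
    return f"{customer} came out {percent}% cheaper."
```

A `None` result means the draft goes out without a number.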

---

## Gotcha: making the same correction twice

**Why it matters:** An owner who has to strike "just following up" out of every batch concludes the skill is not learning and goes back to writing by hand.

### Bad

Apply the edit to this draft and move on.

### Good

Apply it, write it into the shared voice profile, and say so:

```
Cut it, and noted it in your voice profile so it won't come back.
```
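
A correction only sticks if it is saved and later drafts are checked against it. The sketch here works on the shared voice profile, `shared/voice-profile.md`, and its `Never uses:` list; the four function names are hypothetical.

```python
from pathlib import Path


def load_profile(path: Path) -> list[str]:
    """Read the profile file as lines; a missing file means empty."""
    if not path.exists():
        return []
    return path.read_text(encoding="utf-8").splitlines()


def never_uses(lines: list[str]) -> range | None:
    """Hypothetical helper: find the indented lines under "Never uses:"."""
    starts = [
        i
        for i, line in enumerate(lines)
        if line.startswith("## Voice profile — ") and "<owner name>" not in line
    ]
    if not starts:
        return None
    for i in range(starts[0], len(lines)):
        if lines[i].strip() == "Never uses:":
            end = i + 1
            while end < len(lines) and lines[end].startswith("  ") and lines[end].strip():
                end += 1
            return range(i + 1, end)
    return None


def record_correction(path: Path, phrase: str) -> None:
    """Hypothetical helper: save a struck phrase so later batches avoid it."""
    lines = load_profile(path)
    span = never_uses(lines)
    if span is None:
        raise ValueError("No profile built yet.")
    banned = [lines[i].strip().casefold() for i in span]
    normalized = phrase.strip().casefold()
    if normalized and normalized not in banned:
        lines.insert(span.stop, f"  {normalized}")
        path.write_text("\n".join(lines) + "\n", encoding="utf-8")


def violations(path: Path, draft: str) -> list[str]:
    """Hypothetical helper: list the banned phrases that appear in a draft."""
    text = draft.casefold()
    lines = load_profile(path)
    banned = [lines[i].strip().casefold() for i in never_uses(lines) or []]
    return [p for p in banned if p in text]
```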
