# Output Template

Present the sequence for approval before anything is queued. The owner reads message 1 closely and skims the rest, so show message 1 in full and summarize the others in a table.

---

## Structure

```
## Outreach — <who it's for>

Voice: <one line on what was matched, or that a profile was just built>
Hook:  <the specific thing this is grounded in, and its source>

### Message 1 — sends immediately

Subject: <subject>

<full message body>

### The rest of the sequence

| # | Day | Subject | Angle |
|---|---|---|---|
| 2 | +4 | <subject> | <one line> |
| 3 | +11 | <subject> | <one line> |
| 4 | +21 | <subject> | <one line> |

<Full text of messages 2–4 available on request — say the word.>

### Before this sends

<count> messages to <recipient(s)>, from <account>, over <n> days.
<Any contact-confidence warnings.>

Want changes, or should I queue it?
```

---

## Worked example

```
## Outreach — Ridgeline Property Group (Dana Whitfield)

Voice: Matched to your profile — short sentences, "Straight answer," "Thanks, Ray."
Hook:  Permit filed for the Kellogg Street building, Mar 14 (county records).

### Message 1 — sends immediately

Subject: Kellogg Street

Hi Dana,

Saw you filed for the Kellogg Street building. Congratulations.

Straight answer on why I'm writing: we cover six other property managers in
the area on single service plans across all their buildings. Usually works out
cheaper than per-building contracts.

Worth 10 minutes Thursday?

Thanks, Ray

### The rest of the sequence

| # | Day | Subject | Angle |
|---|---|---|---|
| 2 | +4 | Re: Kellogg Street | Corwin & Bay went from 9 contracts to 1, saved 14% |
| 3 | +11 | Heads up on the code change | New commercial refrigerant rule, Jan deadline — useful either way |
| 4 | +21 | Last one from me | Clean close-out, door left open |

Full text of messages 2–4 available on request — say the word.

### Before this sends

4 messages to Dana Whitfield (dana.whitfield@ridgelinepg.com — verified),
from ray@okonkwomechanical.com, over 21 days.

Want changes, or should I queue it?
```

---

## For a batch

When the sequence goes to a list rather than one prospect, show one fully worked example and the personalization plan:

```
## Outreach — 12 prospects from the July list

Voice: Matched to your profile.
Structure: same 4-message sequence for all 12.
Personalization: each message 1 opens with that company's own trigger —
no shared opener, no merge-field templating.

### Fully worked example — Ridgeline Property Group

<message 1 in full>

### How the other 11 open

| Company | Message 1 opens with |
|---|---|
| Corwin & Bay | Facilities Manager posting, Apr 2 |
| Fairmount Commercial | Second location opened in February |
| Alder Ridge | No trigger found — honest cold intro, shorter |
| ... | |

### Before this sends

48 messages to 12 contacts over 21 days, from ray@okonkwomechanical.com.

⚠ 3 of 12 contacts are inferred, not verified: Corwin & Bay, Delta Park, Sunfield.
  Recommend confirming those addresses first — bounces at volume hurt your
  sending domain for months, including your customer mail.

Approve all 12, approve the 9 verified only, or make changes?
```

**Always separate verified contacts from inferred ones in the approval.** This gives the owner a real choice instead of an all-or-nothing one, and it surfaces a domain-reputation risk they cannot be expected to know about.
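
The counts in a batch approval have to agree with each other (12 contacts × 4 messages = 48 sends; 12 − 3 inferred = 9 verified). A minimal sketch of deriving them from one contact list, assuming each contact carries a simple verified flag. `Contact` and `approval_lines` are hypothetical names, not part of the skill.

```python
from dataclasses import dataclass


@dataclass(frozen=True)
class Contact:
    """Hypothetical record: one prospect and whether the address is verified."""
    company: str
    verified: bool


def approval_lines(contacts, messages_each, days, sender):
    """Hypothetical helper: build the count, warning, and question lines."""
    total = len(contacts)
    inferred = [c.company for c in contacts if not c.verified]
    verified_count = total - len(inferred)

    # Total sends = contacts x messages in the sequence.
    lines = [
        f"{total * messages_each} messages to {total} contacts "
        f"over {days} days, from {sender}."
    ]

    # Name every inferred contact so the owner knows which ones to confirm.
    if inferred:
        names = ", ".join(inferred)
        lines.append(
            f"⚠ {len(inferred)} of {total} contacts are inferred, "
            f"not verified: {names}."
        )

    # Offer the verified-only option only when the list is actually mixed.
    # Otherwise use the closing question from the template above.
    if inferred and verified_count:
        lines.append(
            f"Approve all {total}, approve the {verified_count} "
            f"verified only, or make changes?"
        )
    else:
        lines.append("Want changes, or should I queue it?")
    return lines
```

Because every number comes from the same list, the send total, the warning, and the verified-only option cannot drift apart when a contact is added or confirmed.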

---

## Draft-only mode

With no mail connector, the deliverable is copy formatted to paste. Say so without apology:

```
No mail connector, so these are drafts to paste into your own email. Send order
and timing are noted on each — I'll track what went out if you tell me.
```

Give each message a plain header with its send day so the owner can work the sequence manually.
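
A minimal sketch of turning the +4, +11, and +21 offsets into dated headers, assuming the offsets are calendar days counted from message 1 (which matches the "over 21 days" total in the worked example). `draft_headers` and the header layout are hypothetical, not a format the skill prescribes.

```python
from datetime import date, timedelta

# Offsets from the sequence table; message 1 is day 0.
# Assumption: calendar days from message 1, with no weekend adjustment.
OFFSETS = (0, 4, 11, 21)


def draft_headers(start, subjects, offsets=OFFSETS):
    """Hypothetical helper: return one plain header line per message."""
    if len(subjects) != len(offsets):
        raise ValueError("need exactly one offset per message")
    headers = []
    for number, (subject, offset) in enumerate(zip(subjects, offsets), start=1):
        send_on = start + timedelta(days=offset)
        # Hypothetical layout: message number, offset, date, subject.
        headers.append(
            f"Message {number} | Day +{offset} | "
            f"{send_on.isoformat()} | Subject: {subject}"
        )
    return headers


# Subjects from the worked example; the start date is made up for illustration.
headers = draft_headers(
    date(2025, 3, 17),
    [
        "Kellogg Street",
        "Re: Kellogg Street",
        "Heads up on the code change",
        "Last one from me",
    ],
)
```

Showing the date next to the offset saves the owner from counting days by hand.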

---

## After edits

Fold every correction into `../../../shared/voice-profile.md`, then confirm in one line:

```
Updated. Cut "just following up" from message 2 and noted it in your voice
profile so it won't come back.
```

That last clause shows the owner that the skill is learning from corrections rather than needing the same fix every week.
