# Sequence Patterns

Structure and cadence by scenario. The rule underneath all of them: every message adds something new. A touch whose only content is "checking in" teaches the recipient to ignore the sender.

---

## Cold outreach — 4 messages, 3 weeks

| # | Day | Angle | Ceiling |
|---|---|---|---|
| 1 | 0 | The trigger. Why them, why now, one small ask | 120 words |
| 2 | +4 | A comparable result — a similar customer, a specific number | 60 words |
| 3 | +11 | Something genuinely useful, asking nothing | 80 words |
| 4 | +21 | Clean close-out. Say you'll stop, leave the door open | 40 words |

Message 3 is the one most owners skip and the one that most often works. Send something the prospect can use whether or not they ever buy: a relevant code or regulation change, a seasonal warning, a benchmark. It gives something and asks for nothing, which is exactly why it gets read.

Message 4 matters too. A clean "I'll leave it here, reach out anytime" gets more replies than any of the middle touches, because it removes the pressure.
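
The cadence table can be turned into concrete dates. This is a minimal sketch, assuming the Day column counts calendar days from message 1 (which fits +21 landing at the 3-week mark). The names `COLD_OUTREACH` and `build_schedule` are hypothetical.

```python
from datetime import date, timedelta

# (day offset, word ceiling) pairs copied from the cold outreach table.
COLD_OUTREACH = [(0, 120), (4, 60), (11, 80), (21, 40)]


def build_schedule(start, steps):
    """Hypothetical helper: return (message number, send date, ceiling) rows."""
    # Assumption: offsets are calendar days counted from message 1,
    # not from the previous message.
    return [
        (number, start + timedelta(days=offset), ceiling)
        for number, (offset, ceiling) in enumerate(steps, start=1)
    ]


for number, send_on, ceiling in build_schedule(date(2024, 4, 2), COLD_OUTREACH):
    print(number, send_on.isoformat(), ceiling)
# 1 2024-04-02 120
# 2 2024-04-06 60
# 3 2024-04-13 80
# 4 2024-04-23 40
```

The same helper works for the other sequences by swapping in their offsets and ceilings. A Tuesday start like this one puts messages 2 and 3 on Saturdays, so treat each date as the earliest send date and check it against the sending windows.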

---

## Warm or referral — 3 messages, 2 weeks

| # | Day | Angle | Ceiling |
|---|---|---|---|
| 1 | 0 | Lead with the connection by name. Ask directly | 150 words |
| 2 | +5 | Add the specific relevance to their situation | 70 words |
| 3 | +14 | Close out, and mention you'll tell the referrer you tried | 50 words |

**Name the referrer in the first line.** Burying it in paragraph two wastes the only real advantage this sequence has.

Confirm the referrer is happy to be named before sending. Using someone's name without asking can cost the owner a relationship worth more than the deal.
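
Both referral rules, plus the 150-word ceiling, can be checked before message 1 goes out. A minimal sketch, assuming the draft is passed in without its greeting line and that words are counted by whitespace. `referral_problems`, its parameters, and the name Dana are hypothetical.

```python
def referral_problems(draft, referrer, consent_confirmed, ceiling=150):
    """Hypothetical pre-send check: return a list of problems, empty if clean."""
    problems = []
    if not consent_confirmed:
        problems.append("referrer has not agreed to be named")

    # Assumption: the greeting is stripped, so the first non-blank line
    # is the opening line the prospect reads.
    lines = [line for line in draft.splitlines() if line.strip()]
    first_line = lines[0] if lines else ""
    if referrer.lower() not in first_line.lower():
        problems.append("referrer is not named in the first line")

    # Assumption: a whitespace split is close enough for a word count.
    if len(draft.split()) > ceiling:
        problems.append("over the word ceiling")
    return problems


draft = "Dana suggested I get in touch.\n\nCould we talk for ten minutes?"
print(referral_problems(draft, "Dana", consent_confirmed=False))
# ['referrer has not agreed to be named']
```

Consent comes in as an explicit flag because nothing in the draft can prove it. Only the owner can confirm it.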

---

## Post-meeting follow-up — 2 messages, 10 days

| # | Day | Angle | Ceiling |
|---|---|---|---|
| 1 | 0 (same day) | What was agreed, what happens next, who does what | 100 words |
| 2 | +7 | The specific next step, if nothing has moved | 50 words |

Sending the same day matters more than polish here. A short, accurate recap sent within hours beats a careful one sent days later.

If a proposal was promised, this sequence hands off to `proposal-builder` rather than trying to cover it.

---

## Re-engagement of a quiet customer — 3 messages, 4 weeks

| # | Day | Angle | Ceiling |
|---|---|---|---|
| 1 | 0 | Acknowledge the gap honestly. No pitch | 90 words |
| 2 | +10 | What has changed since — new service, new hours, new capability | 80 words |
| 3 | +28 | A specific, time-bound reason to come back | 70 words |

The first message must not sell. A customer who went quiet often did so for a reason, and a pitch confirms they were right to. Ask what happened, and mean it.

If they answer with a complaint, stop the sequence and hand off to `review-reputation` or `ticket-deflector`. Continuing to sell over a complaint is how a quiet customer becomes a bad public review.

---

## Universal rules

**Stop the sequence on any reply.** An out-of-office counts too: pause until it expires. A follow-up that lands after someone has already answered is the clearest possible sign of automation.

**Never send the same contact two messages within 48 hours.**

**Match the prospect's medium.** If they replied by text, the follow-up is a text.

**Vary the subject lines.** Four messages with the same subject stack into one thread that reads as nagging. Each subject should reflect that message's angle.

**Ceilings are ceilings, not targets.** A 40-word message that says the thing outperforms a 118-word one that circles it.
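
Most of these rules can run as a gate before each send. This is a minimal sketch. `Contact`, its fields, and `blockers` are hypothetical names, and matching the medium is left out because it decides how to send, not whether to send.

```python
from dataclasses import dataclass, field
from datetime import datetime, timedelta
from typing import Optional

MIN_GAP = timedelta(hours=48)


@dataclass
class Contact:
    """Hypothetical per-contact state."""
    replied: bool = False  # any reply other than an out-of-office
    out_of_office_until: Optional[datetime] = None
    last_sent: Optional[datetime] = None
    used_subjects: set = field(default_factory=set)  # stored lowercase


def blockers(contact, subject, body, ceiling, now):
    """Hypothetical gate: return every rule the send would break."""
    found = []
    if contact.replied:
        found.append("replied")
    if contact.out_of_office_until and now < contact.out_of_office_until:
        found.append("out of office")
    if contact.last_sent and now - contact.last_sent < MIN_GAP:
        found.append("within 48 hours")
    if subject.strip().lower() in contact.used_subjects:
        found.append("repeated subject")
    # Assumption: a whitespace split is close enough for a word count.
    if len(body.split()) > ceiling:
        found.append("over ceiling")
    return found


contact = Contact(last_sent=datetime(2024, 4, 2, 9), used_subjects={"quick question"})
print(blockers(contact, "Quick question", "Short note.", 60, datetime(2024, 4, 3, 9)))
# ['within 48 hours', 'repeated subject']
```

Returning every blocker instead of the first one lets the draft and the timing be fixed in a single pass.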

---

## Sending windows

Send when the recipient reads, not when it is convenient to queue.

| Audience | Best window |
|---|---|
| Trades and field services | 6–8 am, or after 5 pm |
| Office and professional services | 8–10 am Tue–Thu |
| Retail and hospitality | Mid-morning; avoid weekends entirely |
| Healthcare practices | Early morning, before the clinic opens |

Avoid Monday morning and Friday afternoon for every audience. Messages sent then go unread.
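
One way to apply the windows is to roll a planned send time forward until it fits. A minimal sketch for the office window (8–10 am Tue–Thu), with times already in the recipient's local time. The function names and audience key are hypothetical.

```python
from datetime import datetime, timedelta


def in_window(audience, when):
    """Hypothetical check: is `when` (recipient local time) a good send time?"""
    weekday, hour = when.weekday(), when.hour  # Monday is 0
    if audience == "office":
        # Tue-Thu already avoids Monday morning and Friday afternoon.
        return weekday in (1, 2, 3) and 8 <= hour < 10
    raise ValueError(f"unknown audience: {audience}")


def next_send_time(audience, earliest):
    """Hypothetical helper: step to the top of each hour until one fits."""
    candidate = earliest
    while not in_window(audience, candidate):
        top_of_hour = candidate.replace(minute=0, second=0, microsecond=0)
        candidate = top_of_hour + timedelta(hours=1)
    return candidate


# A Saturday send to an office rolls to Tuesday morning.
print(next_send_time("office", datetime(2024, 4, 6, 9)))
# 2024-04-09 08:00:00
```

Rolling a send forward shortens the gap to the next message, so recheck the 48-hour rule afterward.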

---

## When to stop entirely

- They replied: stop, and hand off to the owner
- They asked to be removed: stop permanently and record it
- The email hard-bounced: stop, and mark the contact as bad so no other skill retries it
- Four touches with no engagement: stop. A fifth does not convert; it only annoys

Record every stop reason. The next run needs it, because restarting outreach to someone the owner has already burned does more damage than staying silent.
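
The stop conditions and the record they leave can be sketched as follows, assuming a removal request outranks an ordinary reply and that removals and hard bounces are never overwritten. `StopReason`, both functions, the in-memory log, and the address are hypothetical; a real run would need to persist the log.

```python
from enum import Enum


class StopReason(Enum):
    """Hypothetical labels for the four stop conditions."""
    OPTED_OUT = "opted_out"
    HARD_BOUNCE = "hard_bounce"
    REPLIED = "replied"
    NO_ENGAGEMENT = "no_engagement"


# Assumption: these two reasons are final and must survive later runs.
PERMANENT = {StopReason.OPTED_OUT, StopReason.HARD_BOUNCE}


def stop_reason(touches, replied=False, opted_out=False, hard_bounced=False):
    """Hypothetical helper: return the reason to stop, or None to continue."""
    # Assumption: a removal request is also a reply, so check it first.
    if opted_out:
        return StopReason.OPTED_OUT
    if hard_bounced:
        return StopReason.HARD_BOUNCE
    if replied:
        return StopReason.REPLIED
    if touches >= 4:
        return StopReason.NO_ENGAGEMENT
    return None


def record_stop(log, contact, reason):
    """Hypothetical helper: store the reason unless a permanent one exists."""
    if log.get(contact) not in PERMANENT:
        log[contact] = reason


stop_log = {}
record_stop(stop_log, "pat@example.com", stop_reason(2, replied=True, opted_out=True))
record_stop(stop_log, "pat@example.com", StopReason.REPLIED)  # ignored
print(stop_log["pat@example.com"].value)
# opted_out
```

Checking the removal request first keeps "please take me off your list" from being filed as an ordinary reply that a later run might reopen.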
