# The Slop Test

Run every draft through these checks before showing it to the owner. They target the specific patterns that make copy read as machine-written, and owners recognize those patterns instantly because their own inboxes are full of them.

---

## The four fast checks

**1. Would the owner say this sentence out loud?**

Read it aloud in their voice. If it sounds like a brochure, rewrite it. A sentence nobody would ever say in conversation is the most common tell there is.

**2. Could this go to a different company with two words changed?**

If yes, it is a template with a merge field, not personalization. The prospect has received forty of these this month.

**3. Does it open with a compliment about their business?**

Delete it. "I've been following your work and I'm impressed by what you're building" is the single most recognizable opener in cold email. Everyone uses it, so it signals mass send.

**4. Is there a phrase here the owner has never used?**

Check against the never-uses list in the shared voice profile. One foreign phrase undoes an otherwise good message.

---

## Banned openers

These read as generated regardless of what follows.

- "I hope this email finds you well"
- "I hope you're doing well"
- "I wanted to reach out"
- "I came across your company and"
- "I've been following your work"
- "Quick question for you"
- "I'll keep this brief"
- "I know you're busy, so"

**What to open with instead:** the specific reason you are writing. The permit filing. The mutual customer. The thing that happened.

```
Bad:  I hope this finds you well. I wanted to reach out because I came across
      Ridgeline and was impressed by your portfolio.

Good: Saw you filed for the Kellogg Street building. Congratulations.
```
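
The banned-opener list can be turned into a quick mechanical pre-check. This is a minimal sketch, assuming a plain-text draft with blank lines between paragraphs and an optional one-line greeting. The function name `banned_openers` and the greeting pattern are hypothetical, not part of any existing tool.

```python
import re

BANNED_OPENERS = [
    "I hope this email finds you well",
    "I hope you're doing well",
    "I wanted to reach out",
    "I came across your company and",
    "I've been following your work",
    "Quick question for you",
    "I'll keep this brief",
    "I know you're busy, so",
]

# Assumption: a greeting is a single line such as "Hi Dana,".
GREETING = re.compile(r"^(hi|hello|hey|dear)\b.*,$", re.IGNORECASE)


def banned_openers(draft: str) -> list[str]:
    """Hypothetical helper: list banned openers in the first real paragraph."""
    # Normalize curly apostrophes so "you're" matches either way.
    text = draft.replace("\u2019", "'").strip()
    paragraphs = [p.strip() for p in re.split(r"\n\s*\n", text) if p.strip()]
    if paragraphs and GREETING.match(paragraphs[0]):
        paragraphs = paragraphs[1:]
    if not paragraphs:
        return []
    # Collapse line wraps so a phrase split across lines still matches.
    opening = " ".join(paragraphs[0].split()).lower()
    return [p for p in BANNED_OPENERS if p.lower() in opening]
```

Exact matching misses variants. On the bad example above it catches "I wanted to reach out" but not "I hope this finds you well," so an empty result does not replace reading the opener.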

---

## Banned filler

Phrases that occupy space without carrying meaning.

| Cut | Because |
|---|---|
| "reach out" / "circle back" / "touch base" | Corporate register almost no owner actually uses |
| "leverage" / "utilize" / "solutions" | Nobody says these out loud |
| "at your earliest convenience" | Say "when you get a chance" |
| "I'd love to" | Usually means "I want to" — say that |
| "excited to" | Manufactured enthusiasm reads as fake |
| "synergy" / "align" / "unlock" | Instantly recognizable as generated |
| "just following up" / "just bumping this" | Says the follow-up has no content |
| "let me know if you have any questions" | Filler closer; use a real ask |

---

## Structural tells

**Three neat parallel bullets.** Real people write one thing, or a messy list. Perfectly balanced trios are a generation artifact.

**A sentence that restates the previous one.** Generated copy pads. Owners do not.

**Every paragraph the same length.** Real writing is lumpy.

**Em dashes everywhere.** Owners use commas and periods. A message with three em dashes was not written by a contractor between jobs.

**A closing that summarizes what was just said.** In a 90-word email, this is filler by definition.
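
Three of these tells can be approximated by counting. This is a rough sketch, assuming the input is the message body without greeting or sign-off. The name `structural_tells` and the 20% threshold for "same length" are assumptions made for illustration; the three-dash cutoff comes from the rule above.

```python
import re


def structural_tells(body: str) -> list[str]:
    """Hypothetical helper: flag the countable structural tells."""
    tells = []
    if body.count("\u2014") >= 3:  # U+2014 is the em dash
        tells.append("em dashes")

    blocks = [b for b in re.split(r"\n\s*\n", body.strip()) if b.strip()]

    # Flags any block with exactly three bullets; it cannot judge parallelism.
    for block in blocks:
        bullets = [ln for ln in block.splitlines() if re.match(r"\s*[-*] ", ln)]
        if len(bullets) == 3:
            tells.append("three bullets")
            break

    # Assumption: paragraphs are "the same length" when the shortest is
    # within 20% of the longest, by word count.
    lengths = [len(b.split()) for b in blocks]
    if len(lengths) >= 3 and max(lengths) - min(lengths) <= 0.2 * max(lengths):
        tells.append("uniform paragraphs")
    return tells
```

Restated sentences and summary closings depend on meaning, so they still need a read.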

---

## The ask

Every message needs exactly one, and it should be small.

```
Bad:  Let me know if you'd like to explore how we might be able to help
      with your facilities needs.

Good: Worth a 10-minute call Thursday?
```

A vague ask gets a vague non-response. A specific small ask gets a yes or a no, and both are useful.

---

## Length

| Message | Ceiling |
|---|---|
| Cold, first touch | 120 words |
| Follow-up | 60 words |
| Warm or referral | 150 words |
| Post-meeting | 100 words |

When a draft is over the ceiling, cut whole sentences rather than tightening the wording. The opener, the credentials paragraph, and the closing summary go first, because none of them earns its space.
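
The ceilings reduce to a lookup and a word count. A minimal sketch, assuming words are split on whitespace and the greeting and sign-off count toward the total; the dictionary keys and the name `words_over` are hypothetical.

```python
# Keys are hypothetical labels for the rows of the table above.
CEILINGS = {
    "cold": 120,
    "follow_up": 60,
    "warm": 150,
    "post_meeting": 100,
}


def words_over(draft: str, kind: str) -> int:
    """Hypothetical helper: words to cut, or 0 if within the ceiling."""
    # Assumption: whitespace-separated tokens, so "per-building" is one word.
    return max(0, len(draft.split()) - CEILINGS[kind])


print(words_over("word " * 72, "follow_up"))  # prints 12
```

Returning the overage instead of a pass or fail shows how much has to go, which usually points at one whole sentence or paragraph.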

---

## Worked rewrite

**Before — 118 words, fails every check:**

```
Hi Dana,

I hope this email finds you well! I wanted to reach out because I came across
Ridgeline Property Group and was really impressed by the portfolio you've built
in the commercial space.

At Okonkwo Mechanical, we specialize in providing comprehensive HVAC solutions
tailored to the unique needs of multi-building property managers. We'd love to
explore how we might be able to leverage our expertise to help optimize your
facilities operations.

Would you be open to a brief call to discuss how we can add value to your
portfolio? Let me know if you have any questions!

Best regards,
Ray Okonkwo
```

**After — 54 words, in Ray's actual voice:**

```
Hi Dana,

Saw you filed for the Kellogg Street building. Congratulations.

Straight answer on why I'm writing: we cover six other property managers in
the area on single service plans across all their buildings. Usually works out
cheaper than per-building contracts.

Worth 10 minutes Thursday?

Thanks, Ray
```

What changed: the opener became a real fact. The credentials became a specific claim about comparable customers. The ask became answerable. Every banned phrase is gone. And it sounds like Ray, because it uses his greeting, his sign-off, his "straight answer," and his sentence length.

---

## When a draft cannot pass

Sometimes there is no hook at all: no signal, no connection, nothing specific.

Do not manufacture one. Write a shorter, honestly cold message and tell the owner it is cold:

```
No specific trigger on this one, so it's a straight cold intro. Shorter on
purpose. There's nothing to reference, and pretending otherwise is worse.
```

An honest cold email at 40 words usually outperforms a fake-warm one at 120, and it does not cost the owner credibility if the prospect ever compares notes with another recipient.
