---
name: payroll-prep
description: >
  Gets payroll ready to run without anyone getting shorted: pulls timesheets
  from Gusto, QuickBooks Payroll, or an uploaded spreadsheet, totals regular,
  overtime, and PTO hours by person, flags every anomaly it finds (missed
  punches, overtime spikes, rate changes, mid-period hires and terminations,
  hours off the schedule), and stages the run for the owner to approve line by
  line before a dollar moves. Anomalies are always raised, never quietly
  corrected. Once the owner runs it, the journal posts to the ledger or goes
  to the bookkeeper. Reach for this whenever payroll comes up at all
  ("run payroll," "payroll is due," "check the timecards," "did everyone
  clock out," "how many hours did the crew put in," "why is payroll so high
  this week," "I need to pay the guys Friday"), and use it after
  cash-flow-snapshot when the owner is worried about whether payroll clears.
---

# Payroll Prep

Get the hours right before anyone gets paid.

Payroll is the finance workflow with the least room for error. A wrong invoice gets corrected next week. A wrong paycheck is a person who cannot cover rent, and it is the fastest way for an owner to lose a crew. Everything in this skill is built around that asymmetry: the machine assembles and checks, the owner decides.

## Step 1 — Fix the period before anything else

Confirm the pay period start and end dates, the pay date, and who is in this run. Getting the period wrong duplicates or skips a week of someone's pay, and it is a surprisingly easy mistake when a period straddles a month end.
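
A minimal sketch of the period check, assuming periods run back to back and the last paid day is known from the prior run. `period_problems` and its arguments are hypothetical names, not connector calls.

```python
from datetime import date, timedelta


def period_problems(prev_end: date, start: date, end: date) -> list:
    """Hypothetical helper: reasons to re-confirm the period with the owner."""
    problems = []
    # Assumption: periods are contiguous, so this one starts the day after the last.
    expected = prev_end + timedelta(days=1)
    if start < expected:
        problems.append(f"overlaps the last period by {(expected - start).days} day(s)")
    elif start > expected:
        problems.append(f"skips {(start - expected).days} day(s) after the last period")
    if end < start:
        problems.append("ends before it starts")
    return problems
```

Date arithmetic handles the month boundary, which is where a period counted by hand tends to slip.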

Confirm the roster too: new hires who started mid-period, anyone terminated, anyone on leave. See `reference/timesheet_intake.md`.

## Step 2 — Pull the timesheets

**With Gusto connected**, first ask Gusto itself what stands in the way: call its payroll-blockers check (`list_payroll_blockers`) before building anything. If blockers come back, translate each into plain English: what it means, who fixes it, and where. For example:

- "check payments unsupported" means this company pays by paper check, which the integration cannot stage, so the owner runs that part in Gusto directly
- "bank account not connected via Plaid" means the owner connects the bank in Gusto's settings
- "hourly employees unsupported" can block at the account level even when this run is salaried-only

Blockers are a routing signal, not a failure. The run still gets built and validated here, and the deliverable becomes the run sheet with the blocker list riding along.
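
One way to picture the routing, keyed on the blocker wording quoted here. `BLOCKER_NOTES` and `route_blockers` are hypothetical names.

```python
BLOCKER_NOTES = {
    "check payments unsupported":
        "Paper checks cannot be staged here; the owner runs that part in Gusto.",
    "bank account not connected via plaid":
        "The owner connects the bank in Gusto's settings.",
    "hourly employees unsupported":
        "Can block at the account level, even for a salaried-only run.",
}


def route_blockers(blockers: list) -> dict:
    """Hypothetical helper: choose the deliverable and explain each blocker."""
    # An unrecognized blocker is passed through as received, never dropped.
    notes = [BLOCKER_NOTES.get(b.lower(), f"Unrecognized blocker: {b}") for b in blockers]
    deliverable = "run sheet plus blocker list" if blockers else "stage after approval"
    return {"deliverable": deliverable, "notes": notes}
```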

Then pull the period's inputs, each from its own tool:

- **Hours:** `list_time_records` for the pay period; read its `source` field before anything else. `native` returns shifts with clock-in, clock-out, and breaks. `third_party` returns timesheets from the company's time-tracking partner, and `get_time_sheet` gives the per-day line items for any one of them (it refuses native shift ids). `none` means Gusto holds no hours for this company, so the spreadsheet path below supplies them.
- **Leave:** `list_time_off_requests` for the period with `status: approved`. Every approved day is paid as PTO or sick, never as worked, and a pending request is a flag, not a paid day.
- **Balances:** `get_time_off_balances`, which is what the "PTO beyond available balance" check in Step 4 reads against.
- **Rates and classifications:** the roster from `list_employees` with each person's compensations. Rates come from Gusto, never from a timesheet.

Call shapes for these are in `../../shared/connector-call-shapes.md`.
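
A sketch of the two branching rules in the pull: where hours come from, and how leave is treated. The three `source` values are Gusto's; the helper names and the `person`, `day`, and `kind` keys are the example's own placeholders, not Gusto fields. It also assumes pending requests were gathered alongside the approved ones, since an approved-only filter would not return them.

```python
def hours_route(source: str) -> str:
    """Hypothetical helper: next step for a given `source` value."""
    routes = {
        "native": "use the shifts from list_time_records",
        "third_party": "call get_time_sheet for each timesheet",
        "none": "ask for a spreadsheet",
    }
    if source not in routes:
        # An unexpected value stops the pull instead of falling into a default.
        raise ValueError(f"unrecognized time source: {source!r}")
    return routes[source]


def sort_leave(requests: list) -> tuple:
    """Hypothetical helper: approved days are paid leave, pending days are flags."""
    paid, flags = [], []
    for req in requests:  # Placeholder keys: person, day, kind
        if req["status"] == "approved":
            paid.append((req["person"], req["day"], req["kind"]))
        elif req["status"] == "pending":
            flags.append(f"{req['person']} {req['day']}: leave request still pending")
    return paid, flags
```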

**A missing punch the owner can fill.** When Step 4 flags a shift with no clock-out and the owner gives the real times, `record_time` writes them: only the times the owner stated, shown to them first, and as an `update` of the existing shift rather than a second entry. The `record_time` row of `../../shared/connector-call-shapes.md` lists the parameters the call refuses to run without (timezone, job on Gusto's own tracking, which id counts as the shift) and the one re-read trap (a contractor's confirmed hours come back with blank clock times; do not write again). Read that row before the call. This is the only way the skill ever changes a punch; an assumed time is never written.
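
The conditions on a punch fix can be sketched as a guard that runs before the write. The returned keys are placeholders, not the real `record_time` parameters, and `punch_update` is a hypothetical name.

```python
from datetime import datetime
from typing import Optional


def punch_update(shift: dict, stated_out: Optional[datetime], owner_saw_entry: bool) -> dict:
    """Hypothetical guard: describe an update only from an owner-stated time."""
    if stated_out is None:
        raise ValueError("no owner-stated clock-out; hours stay unknown")
    if not owner_saw_entry:
        raise ValueError("show the entry to the owner before writing it")
    if stated_out <= shift["clock_in"]:
        raise ValueError("clock-out is not after clock-in; ask the owner again")
    # Placeholder keys. `on_existing` defaults to `add`; pass `update` plus `shift_id`, or the hours land twice.
    return {
        "action": "update",
        "shift_id": shift["id"],
        "clock_in": shift["clock_in"],
        "clock_out": stated_out,
    }
```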

**Then prove the source is returning its data before anything is staged.** Pull the roster (`list_employees`) and the schedules (`list_pay_schedules`). If the company reports a headcount while either list comes back empty, or the blockers call errors instead of answering, the payroll source is connected but not delivering. Stop the staging path, say so in one line ("Gusto is connected but returned no employees or pay schedules, so I cannot stage a run against it"), and offer the spreadsheet path below. Never build a run from an empty roster, and never treat a green connection badge as proof the data is there.
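
A minimal sketch of that proof, assuming the two lists and the outcome of the blockers call are already in hand. `delivery_problem` and its arguments are hypothetical.

```python
from typing import Optional


def delivery_problem(headcount: int, employees: list, schedules: list,
                     blockers_errored: bool) -> Optional[str]:
    """Hypothetical helper: a reason to stop staging, or None if data arrived."""
    if blockers_errored:
        return "the blockers check errored instead of answering"
    if not employees:
        # An empty roster never becomes a run, whatever the headcount says.
        return f"no employees returned (reported headcount {headcount})"
    if headcount > 0 and not schedules:
        return "no pay schedules returned"
    return None
```

Connection status is deliberately not an argument: only returned rows count as evidence.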

**With QuickBooks Payroll connected**, pull the same fields from there. QuickBooks Payroll is a first-class source, not a fallback. It carries the full employee roster with pay type, rate and frequency, employment status, and PTO policy balances; the pay schedule and its frequency; and the last completed run with per-employee gross pay, hours, and the tax lines. Where hours came from a timesheet the record says so, which is what the anomaly checks in Step 4 need.

Two different failures look alike here, and the owner hears about them differently:

- An **empty source** (as when Gusto's lists come back with no rows on a company that reports a headcount) is a data gap: say so and use the run sheet.
- A **self-contradicting source** is a tool defect, independent of how much data the company has. If `qbo_payroll_get_company_payroll_readiness` answers `has_employees: false` and `run_payroll_ready: false` while `qbo_payroll_get_employees` on the same company returns a `total_count` of 50, the two answers cannot both be true.

When the source contradicts itself, use the employee list for the roster (it is the call that returned rows), do not stage a run while readiness says not ready, and give the owner both answers in one line so the contradiction is on record rather than hidden behind "not ready." Then take the spreadsheet path below with that roster: a validated run sheet the owner keys into QuickBooks Payroll is the outcome, the same as for an empty source.
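
A sketch of telling the two failures apart. The field names `has_employees`, `run_payroll_ready`, and `total_count` come from the connector responses; `classify_source` is a hypothetical name.

```python
def classify_source(has_employees: bool, run_payroll_ready: bool, total_count: int) -> tuple:
    """Hypothetical helper: return (kind, one line for the owner)."""
    if not has_employees and total_count > 0:
        # Both answers go in the message so the contradiction is on record.
        return ("contradiction",
                f"Readiness reports no employees, but the employee list has {total_count}.")
    if total_count == 0:
        return ("empty", "The employee list came back with no rows.")
    if not run_payroll_ready:
        return ("not ready", "Employees are present, but readiness says not ready.")
    return ("ok", f"{total_count} employees returned and readiness agrees.")
```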

Two cautions are specific to QuickBooks Payroll. Employees carry an employment status separate from an active flag, so someone marked active can still be not on payroll or on paid leave; read both before putting anyone in the run. And a single employee can hold a dozen or more pay rates, most sitting at zero hours, so total from the rate that actually has hours against it rather than from the first rate listed.
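
Both cautions can be sketched in a few lines. The `status_ok` flag (false when the employment status shows not-on-payroll or paid leave), the `(rate, hours)` pairs, and both function names are the example's own placeholders.

```python
from decimal import Decimal


def roster_action(active: bool, status_ok: bool) -> str:
    """Hypothetical helper: read both fields; a mismatch goes to the owner."""
    if active and status_ok:
        return "include"
    if not active and not status_ok:
        return "leave out"
    return "ask the owner"


def pay_from_rates(rates: list) -> tuple:
    """Hypothetical helper: total only the (rate, hours) pairs that carry hours."""
    used = [(rate, hours) for rate, hours in rates if hours > 0]
    total = sum((rate * hours for rate, hours in used), Decimal("0"))
    return total, used
```

Returning the rates that were used lets the run sheet show which rate produced the pay.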

**Without either**, take an uploaded spreadsheet or CSV. This is a fully supported path — a validated run sheet the owner keys into their payroll provider is a complete outcome. Many small crews still run on a paper timesheet photographed at the end of the week, and that works too.

Normalize into one row per person per day: date, in, out, break, regular hours, overtime hours, PTO, and the job or class if the business tracks labor to jobs.
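
A minimal sketch of the normalized row for an uploaded CSV, assuming the file already has one line per person per day, ISO dates, 24-hour times, and the column headers used below. `DayRow` and `parse_timesheet` are hypothetical names.

```python
import csv
import io
from dataclasses import dataclass
from datetime import date, time
from decimal import Decimal
from typing import Optional


@dataclass(frozen=True)
class DayRow:
    """Hypothetical row shape: one person, one day."""
    person: str
    day: date
    clock_in: Optional[time]
    clock_out: Optional[time]
    break_minutes: Optional[int]
    regular: Optional[Decimal]
    overtime: Optional[Decimal]
    pto: Optional[Decimal]
    job: Optional[str]


def parse_timesheet(text: str) -> list:
    def cell(record, column, convert):
        # A blank cell stays None, so "unknown" is never read as zero.
        value = (record.get(column) or "").strip()
        return convert(value) if value else None

    # Assumption: these column headers; map the owner's headers onto them first.
    return [
        DayRow(
            person=r["person"].strip(),
            day=date.fromisoformat(r["date"].strip()),
            clock_in=cell(r, "in", time.fromisoformat),
            clock_out=cell(r, "out", time.fromisoformat),
            break_minutes=cell(r, "break", int),
            regular=cell(r, "regular", Decimal),
            overtime=cell(r, "overtime", Decimal),
            pto=cell(r, "pto", Decimal),
            job=cell(r, "job", str),
        )
        for r in csv.DictReader(io.StringIO(text))
    ]
```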

## Step 3 — Total the hours

Compute regular, overtime, double time, PTO, holiday, and unpaid time per person, then per crew, then for the run.

Overtime rules vary by state and by how the business classifies people, and getting them wrong underpays someone. Use the owner's stated rule, and when there isn't one, use the plain weekly-overtime default and say which rule you applied. `reference/anomaly_rules.md` covers the calculation edges — mid-week rate changes, multi-job days, and shifts crossing midnight.

**Never fill a missing punch with an assumed time.** A shift with a clock-in and no clock-out has unknown hours, and it gets reported as unknown.
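
A minimal sketch of one person's weekly split, assuming the weekly default means overtime past 40 hours in a workweek. It leaves out daily overtime, double time, and daylight-saving changes, and `weekly_totals` is a hypothetical name. The owner's stated rule wins over it.

```python
from datetime import datetime


def weekly_totals(shifts: list, threshold_hours: int = 40) -> dict:
    """Hypothetical helper: shifts are (clock_in, clock_out or None, break_minutes)."""
    worked_minutes, unknown = 0, []
    for clock_in, clock_out, break_minutes in shifts:
        if clock_out is None:
            # No assumed time: record the date and add nothing to the total.
            unknown.append(clock_in.date().isoformat())
            continue
        # Full datetimes make a shift that crosses midnight subtract correctly.
        span = int((clock_out - clock_in).total_seconds() // 60)
        worked_minutes += span - break_minutes
    limit = threshold_hours * 60  # Assumption: weekly threshold only
    return {
        "regular": min(worked_minutes, limit) / 60,
        "overtime": max(worked_minutes - limit, 0) / 60,
        "unknown_days": unknown,
        "rule": f"weekly overtime past {threshold_hours} hours",
    }
```

While `unknown_days` is non-empty, both totals are lower bounds, because the missing hours could push the week into overtime.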

## Step 4 — Flag every anomaly

This is the core of the skill. Run the full check in `reference/anomaly_rules.md` and surface everything it finds, each with the person's name, the date, and what specifically looks wrong:

- Missing punches and shifts with no clock-out
- Overtime above this person's normal pattern, with both numbers
- Zero hours for someone who normally works
- Hours well above what the schedule called for
- Rate changes since the last run
- Duplicate or overlapping entries
- PTO taken beyond the available balance
- Someone paid last period who is missing from this one
- A new person appearing with no hire record

**Flags go to the owner. They never get silently corrected.** A missed punch has a real answer that only the employee and the owner know, and a plausible guess in its place becomes a wrong paycheck that looks correct on the report.
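
A sketch of four of the checks (missing clock-out, overlapping entries, a person who dropped off, a person with no hire record). The `Flag` type, the function names, and the wording are assumptions; the thresholds and wording that apply are in `reference/anomaly_rules.md`.

```python
from dataclasses import dataclass
from datetime import datetime


@dataclass(frozen=True)
class Flag:
    """Hypothetical flag: who, when, and what looks wrong."""
    person: str
    when: str
    detail: str


def punch_flags(person: str, shifts: list) -> list:
    """Shifts are (clock_in, clock_out or None). The input is read, never edited."""
    flags, latest_out = [], None
    for start, end in sorted(shifts, key=lambda s: s[0]):
        day = start.date().isoformat()
        if end is None:
            flags.append(Flag(person, day, "clock-in with no clock-out"))
        # Starting before an earlier shift ended covers duplicates and overlaps.
        if latest_out is not None and start < latest_out:
            flags.append(Flag(person, day, "overlaps an earlier entry"))
        if end is not None and (latest_out is None or end > latest_out):
            latest_out = end
    return flags


def roster_flags(last_run: set, this_run: set, hired: set, period: str) -> list:
    flags = [Flag(p, period, "paid last period, missing from this one")
             for p in sorted(last_run - this_run)]
    flags += [Flag(p, period, "no hire record") for p in sorted(this_run - hired)]
    return flags
```

Each function returns findings and nothing else, so there is no code path that repairs a timesheet.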

## Step 5 — Show the run before approving it

Present the run sheet person by person: hours by type, gross pay, and every flag attached to the person it belongs to. Then show the totals: total hours, total gross, employer taxes and contributions if available, total cash needed, and the pay date.

Compare against the prior period and explain any move over 10%. A payroll that jumped USD 4,000 has a reason, and the owner should hear it from this skill rather than find it in the bank balance.
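
A minimal sketch of the comparison, assuming gross pay per person is available for both periods. `needs_explanation` and `biggest_movers` are hypothetical names.

```python
from decimal import Decimal


def needs_explanation(prior: Decimal, current: Decimal,
                      threshold: Decimal = Decimal("0.10")) -> bool:
    """Hypothetical helper: True for a move over 10% in either direction."""
    if prior == 0:
        return current != 0  # no baseline to divide by, so any pay is a move
    return abs(current - prior) / prior > threshold


def biggest_movers(prior: dict, current: dict) -> list:
    """Per-person change in gross, largest absolute change first."""
    zero = Decimal("0")
    # Anyone in only one period counts as zero in the other.
    changes = [(p, current.get(p, zero) - prior.get(p, zero))
               for p in sorted(set(prior) | set(current))]
    return sorted((c for c in changes if c[1] != 0), key=lambda c: -abs(c[1]))
```

The top of the movers list is usually where the explanation starts: a new hire, a departure, or one person's overtime.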

If cash data is available, say whether the run clears. If it is not available, say that plainly instead of implying it is fine.
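
The answer has three states, not two. A small sketch, assuming a single available-cash figure and using `clearance_line` as a hypothetical name:

```python
from decimal import Decimal
from typing import Optional


def clearance_line(cash_needed: Decimal, cash_available: Optional[Decimal]) -> str:
    """Hypothetical helper: clears, falls short, or unknown."""
    if cash_available is None:
        # Missing data is stated outright, never treated as "fine".
        return "No cash data available, so I cannot say whether this run clears."
    margin = cash_available - cash_needed
    if margin >= 0:
        return f"Clears with USD {margin:,.2f} to spare."
    return f"Short by USD {-margin:,.2f}."
```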

## Step 6 — Resolve the flags, one at a time

Walk the owner through each flag. For each: what was found, what it would mean if left as is, and what they want done. Record the answer and apply it.

Do not batch flags into a single "looks good?" question. Each one is a person's pay.

## Step 7 — The approval gate

**Nothing stages until the owner explicitly approves the run.**

State plainly before asking: number of people, total hours, total gross, total cash leaving the account, the pay date, and the number of flags the owner chose to leave open.

Then ask. An owner who wants to skip this gate should be told, once and without lecturing, that it stays because a wrong run is not something they can take back after direct deposit lands.
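
One way to sketch the gate: the approval question cannot be built until every flag carries the owner's decision from Step 6. The dictionary keys, the `"leave open"` value, and `approval_prompt` are assumptions.

```python
from decimal import Decimal


def approval_prompt(run: dict, flags: list) -> str:
    """Hypothetical helper: the statement shown before asking for approval."""
    # Assumption: each flag has a "decision" key that is None until the owner answers.
    undecided = [f for f in flags if f["decision"] is None]
    if undecided:
        raise ValueError(f"{len(undecided)} flag(s) not yet reviewed with the owner")
    left_open = sum(1 for f in flags if f["decision"] == "leave open")
    return (
        f"{run['people']} people, {run['hours']} hours, "
        f"USD {run['gross']:,.2f} gross, USD {run['cash']:,.2f} leaving the account, "
        f"pay date {run['pay_date']}, {left_open} flag(s) left open. Approve this run?"
    )
```

A flag the owner chose to leave open passes the gate and is counted; a flag nobody reviewed does not pass.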

**With Gusto connected**, stage the run: find the unprocessed payroll with `list_payrolls` filtered to `processing_statuses: unprocessed` and an `end_date` a few weeks ahead (its date filter is on the pay period, and a bare call can miss a period that has not ended yet), take the one with the nearest check date, read it with `get_payroll`, then write the approved hours, PTO, and any bonus lines with `update_payroll`. Two shapes matter, and both are in `../../shared/connector-call-shapes.md`:

- Values **replace** rather than add, so "give Maria five more hours" means sending her new total, shown to the owner as "40 → 45" first.
- A payroll whose roster is not yet materialized takes one empty `update_payroll` call to populate it before the real one.

Leave `run_payroll` alone. That is the owner's button, in Gusto. If Gusto's blockers from Step 2 prevent staging through the connection, the validated run sheet plus the plain-English blocker list is the outcome; say so without treating it as a failure.

**With QuickBooks Payroll connected**, the connector holds the reads (roster, rates, schedules, readiness, last run) and no run-staging write, so the outcome there is the validated run sheet the owner keys in; that is what the connector holds today, not a lesser path. **The owner submits it** in either system.

**With neither**, produce the validated run sheet for manual entry.
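
A minimal sketch of the two calculations behind Gusto staging: picking the payroll and turning a requested change into a replacement total. It assumes "nearest" is measured from the pay date confirmed in Step 1 and that each payroll has a parsed `check_date`; both helper names are hypothetical.

```python
from datetime import date
from decimal import Decimal


def nearest_payroll(unprocessed: list, pay_date: date) -> dict:
    """Hypothetical helper: the payroll whose check date is closest to pay_date."""
    if not unprocessed:
        raise ValueError("no unprocessed payroll returned; check the end_date filter")
    # Assumption: check_date has already been parsed into a date.
    return min(unprocessed, key=lambda p: abs((p["check_date"] - pay_date).days))


def replacement_hours(current: Decimal, change: Decimal) -> tuple:
    """Hypothetical helper: (total to send, preview to show the owner first)."""
    total = current + change  # the total is sent, because values replace
    if total < 0:
        raise ValueError("change would take hours below zero")
    return total, f"{current} → {total}"
```

Sending the change itself in the Maria example would set her to 5 hours instead of 45.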

## Step 8 — Sync to the books

After the run is submitted, post the journal entry to the ledger: gross wages, employer taxes, and any labor allocated to jobs. Before posting, confirm the amounts match what actually ran, not what was proposed; the two differ whenever the owner edited something at the last step. Test the capability, not the logo: a connected ledger whose connector has no journal-write path cannot take the post, so say so in one line and hand the balanced entry to the owner or bookkeeper to key in. That is a complete outcome, not a failure.
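
A simplified sketch of a balanced entry. Both functions are placeholders; the structure to follow is in `reference/books_sync.md`.

```python
from decimal import Decimal


def payroll_entry(gross: Decimal, employer_taxes: Decimal, withheld: Decimal,
                  net_pay: Decimal, job_labor: dict) -> tuple:
    """Hypothetical helper: (debits, credits) built from the amounts that ran."""
    allocated = sum(job_labor.values(), Decimal("0"))
    if allocated > gross:
        raise ValueError("job allocations exceed gross wages")
    debits = [(f"Job labor: {job}", amount) for job, amount in sorted(job_labor.items())]
    if gross > allocated:
        # Job labor is a split of gross wages, so only the remainder is debited here.
        debits.append(("Wages expense", gross - allocated))
    debits.append(("Employer payroll tax expense", employer_taxes))
    credits = [
        ("Payroll liabilities — taxes withheld", withheld),
        ("Payroll liabilities — employer taxes", employer_taxes),
        ("Cash", net_pay),
    ]
    return debits, credits


def is_balanced(debits: list, credits: list) -> bool:
    return sum(a for _, a in debits) == sum(a for _, a in credits)
```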

## What not to do

- **Do not guess a punch, a rate, or a classification.** Unknown hours get named with the person and the date.
- **Do not correct an anomaly silently,** even an obvious-looking one. The owner may know something you do not.
- **Do not submit payroll.** Stage it; the owner submits. `run_payroll` is never called by this skill. This holds for QuickBooks Payroll exactly as it holds for Gusto — a connected payroll system is not permission to run payroll.
- **Do not send a delta to `update_payroll`.** Its values replace. Compute the new total from `get_payroll`, show both numbers, send the total.
- **Do not write a punch the owner did not state.** `record_time` carries only times the owner gave, and only after they saw the entry.
- **Do not read a pay rate without checking the hours against it.** In QuickBooks Payroll one person can carry many rates with zero hours on most of them.
- **Do not bury flags in a summary.** Attach each one to the person it affects.
- **Do not batch the flag review.** One decision per person per issue.
- **Do not treat a missing connector as a blocker.** A spreadsheet in, a validated run sheet out, is a designed path.
- **Do not skip the prior-period comparison.** A large move with no explanation is the most useful warning available.
- **Do not stage a run from a payroll source that reports employees but returns none.** A connected badge is not data. Say the source is not delivering, and use the spreadsheet path.
- **Do not reproduce an employee's SSN, date of birth, home address, or bank or card number** in the run sheet, the chat, or any rendered page. Gusto and QuickBooks Payroll payloads carry them; read past them (`../../shared/personal-data.md`).
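
For the personal-data rule, an allowlist is one safe pattern: copy only the fields the run sheet needs. The field names in this sketch are assumptions, not the connectors' actual keys.

```python
# Assumption: illustrative field names for what a run sheet row needs.
RUN_SHEET_FIELDS = ("name", "pay_type", "rate", "hours", "gross")


def run_sheet_view(employee: dict) -> dict:
    """Hypothetical helper: keep the listed fields and drop everything else."""
    return {key: employee[key] for key in RUN_SHEET_FIELDS if key in employee}
```

A blocklist would leak any sensitive field it did not anticipate; an allowlist drops unknown fields by default.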

## Output

**Deliver the validated run sheet per the owner's stored output preference — never default to a markdown file.** Check the `## Business context` block's `Output preference` (shared style guide rule, `../../shared/artifact-style.md`):

- **Visual artifact (the default):** render the run sheet as an HTML page in the house style — headcount, total gross, and cash leaving the account as stat tiles, each person a row with hours and pay in tabular-nums, and a pill on every flag attached to the person it belongs to. Blockers, when Gusto reports them, get their own plain-English panel.
- **docx / md / notion / canva preference:** deliver the same content in that form: a DOCX or markdown file, a Notion page created via the connector (named destination, never overwriting), or a Canva Doc created via the Canva connector (a new design each run, named with the date; tables become lists). If Notion or Canva is not connected, fall back to the visual artifact and say why.
- **Best for skill:** use the visual artifact — this output is a sheet the owner approves person by person.
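
The preference rules can be sketched as one lookup over the stored preference, which is one of `visual artifacts`, `docx`, `md`, `notion`, `canva`, or `best for skill`, or absent. `resolve_output` is a hypothetical name.

```python
from typing import Optional


def resolve_output(preference: Optional[str], connected: set) -> tuple:
    """Hypothetical helper: (format to deliver, note for the owner or None)."""
    if preference in ("docx", "md"):
        return preference, None
    if preference in ("notion", "canva"):
        if preference in connected:
            return preference, None
        # The fallback is always explained to the owner.
        return "visual artifact", f"{preference} is not connected"
    # No preference, "visual artifacts", and "best for skill" all land here.
    return "visual artifact", None
```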

## After the run

The run is staged, the flags are resolved, and the books entry is posted. If cash was the worry going in, the natural next step is "can I make payroll": `/plan-payroll` runs the forecast and the invoice chase ahead of the next run. Also nearby: "cash forecast" (`cash-flow-snapshot`) to see what this run does to the next 30 days, and "taxes" (`/tax-prep`) when quarterly estimates or 1099s are coming due. Offer at most three, and skip any offer the owner already declined this session.

## Reference files

- `reference/timesheet_intake.md` — Gusto pull, spreadsheet upload, roster and period setup
- `reference/anomaly_rules.md` — every check, its threshold, and how it is worded
- `reference/run_sheet_format.md` — the run sheet layout and the totals block
- `reference/books_sync.md` — journal entry structure and job-cost allocation
- `reference/gotchas.md` — the mistakes that shortchange a person or double-pay a period

## Using a tool that isn't listed

The connectors named in this skill are the tested paths, not a wall. If the owner wants this flow to use a tool that isn't connected or listed, offer `build-connector` — it checks the connector directory first and connects through Zapier otherwise, never hand-building against a raw API. Once the connection exists, the tool joins this skill like any other optional connector, under the same approval gates.
