# Anomaly Rules

Every check, when it fires, and the words to use. All of them raise a flag to the owner. **None of them fix anything.**

---

## Why flags never auto-correct

A missed clock-out has exactly one right answer, and it lives with the employee and the owner. A system that fills in 5:00 PM because that is the usual time produces a paycheck that looks completely normal and is wrong. Nobody catches it, because the report shows a clean 8-hour day.

Flagging costs the owner ten seconds. Guessing costs someone their correct pay and costs the owner the crew's trust in the whole system.

---

## The checks

### Missing or broken punches

- **Clock-in, no clock-out.** Hours unknown for that shift. Always fires.
- **Clock-out, no clock-in.** Same treatment.
- **Zero-length shift.** In and out within a few minutes. Usually a double-tap, but still ask.
- **Overlapping shifts for one person.** Two entries covering the same clock time. Never merged.

> Marcus, Thursday 3/12: clocked in 6:40 AM, never clocked out. Hours unknown. What did he work?
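
A minimal sketch of the four punch checks, showing that each one only reads the timesheet and reports. The `Shift` record, the `punch_flags` helper, the 5-minute reading of "a few minutes", the year, and Dee's entries are all assumptions for illustration.

```python
from dataclasses import dataclass
from datetime import datetime, timedelta
from typing import Optional

# Assumption: "a few minutes" is read as 5 minutes or less.
ZERO_LENGTH = timedelta(minutes=5)


@dataclass(frozen=True)
class Shift:
    """Hypothetical timesheet row. At least one punch is assumed present."""
    person: str
    clock_in: Optional[datetime]
    clock_out: Optional[datetime]


def punch_flags(shifts):
    """Return (person, date, reason) tuples. Shifts are never edited or merged."""
    flags, complete = [], []
    for s in shifts:
        when = (s.clock_in or s.clock_out).date().isoformat()
        if s.clock_out is None:
            flags.append((s.person, when, "no clock-out, hours unknown"))
        elif s.clock_in is None:
            flags.append((s.person, when, "no clock-in, hours unknown"))
        else:
            complete.append(s)
            if s.clock_out - s.clock_in <= ZERO_LENGTH:
                flags.append((s.person, when, "zero-length shift"))

    # Walk complete shifts in start order, tracking each person's latest clock-out.
    latest_out = {}
    for s in sorted(complete, key=lambda shift: shift.clock_in):
        prev = latest_out.get(s.person)
        if prev is not None and s.clock_in < prev:
            when = s.clock_in.date().isoformat()
            flags.append((s.person, when, "overlapping shifts"))
        if prev is None or s.clock_out > prev:
            latest_out[s.person] = s.clock_out
    return flags


# Illustrative data only.
shifts = [
    Shift("Marcus", datetime(2026, 3, 12, 6, 40), None),
    Shift("Dee", datetime(2026, 3, 12, 7, 0), datetime(2026, 3, 12, 15, 0)),
    Shift("Dee", datetime(2026, 3, 12, 14, 30), datetime(2026, 3, 12, 18, 0)),
]
for flag in punch_flags(shifts):
    print(flag)
# ('Marcus', '2026-03-12', 'no clock-out, hours unknown')
# ('Dee', '2026-03-12', 'overlapping shifts')
```

Tracking the latest clock-out, rather than only the previous entry, also catches a short entry nested inside an earlier long one.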

### Hours anomalies

- **Overtime above this person's own pattern.** Fires above 125% of their trailing four-period average OT, or on any OT for someone who normally has none.
- **Total hours above the schedule** by more than 10%, when a schedule exists.
- **Zero hours for someone who normally works.** Often a missing timesheet, sometimes a quiet termination.
- **Over 16 hours in a day.** Almost always a punch error, occasionally real.
- **Any single shift over 12 hours — fires on the first run, with nothing on file.**
  Every other hours check needs a baseline, a schedule, or a stated policy to compare
  against, so on a first run they all sit silent and a 19-hour shift sails straight
  through into a paycheck. This one needs none of that. Twelve hours is long enough
  to be worth a sentence even when it turns out to be real, and it is the rule that
  catches the missed clock-out that every other rule cannot see yet.

  > Marcus shows a 19-hour shift Tuesday, 5:10 AM to 12:20 AM. This is your first
  > run so I have nothing to compare it against — real long day, or a punch he
  > forgot to close?
- **Seven consecutive days worked** — matters for both fatigue and, in some states, premium pay.
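
The 12-hour shift check in this list can be sketched from one person's punches alone. The `threshold_flags` helper and the calendar dates are hypothetical, and the shift is credited to the start day, the default for a shift crossing midnight.

```python
from datetime import datetime, timedelta


def threshold_flags(shifts):
    """Hypothetical helper. shifts: (clock_in, clock_out) pairs for one person."""
    flags = []
    for clock_in, clock_out in shifts:
        length = clock_out - clock_in
        if length > timedelta(hours=12):
            flags.append((clock_in.date().isoformat(), "shift over 12 hours"))
    return flags


# Marcus, Tuesday 5:10 AM to 12:20 AM (dates assumed for illustration).
marcus = [(datetime(2026, 3, 10, 5, 10), datetime(2026, 3, 11, 0, 20))]
print(threshold_flags(marcus))
# [('2026-03-10', 'shift over 12 hours')]
```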

> Dee logged 14.5 OT hours. Her four-period average is 2. That is 12.5 hours above normal, about USD 560 extra. Real, or a punch problem?
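
A minimal sketch of the two comparison checks, reproducing the arithmetic in Dee's flag. The function names, her per-period history, the USD 30 base rate, and the 1.5x multiplier are assumptions; they are one combination that lands near USD 560.

```python
def ot_flag(ot_hours, history, base_rate=None):
    """Hypothetical helper. history: OT hours per prior period, oldest first."""
    trailing = history[-4:]
    if not trailing:
        return None  # no baseline yet, so this check stays silent
    average = sum(trailing) / len(trailing)
    # With an average of 0 the threshold is 0, so any OT at all fires.
    if ot_hours <= 1.25 * average:
        return None
    excess = ot_hours - average
    # Assumption: OT pays 1.5x. With no rate, the cost stays unknown (None).
    cost = None if base_rate is None else excess * base_rate * 1.5
    return {"average": average, "excess": excess, "cost": cost}


def over_schedule(total_hours, scheduled_hours=None):
    """True when hours exceed an existing schedule by more than 10%."""
    if scheduled_hours is None:
        return False
    return total_hours > 1.10 * scheduled_hours


# Illustrative history averaging 2 hours, and an assumed USD 30 base rate.
print(ot_flag(14.5, [1, 3, 2, 2], base_rate=30))
# {'average': 2.0, 'excess': 12.5, 'cost': 562.5}
```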

### Pay setup anomalies

- **Rate changed since last run.** Fires on any change, up or down, with both rates and the effective date.
- **Classification changed.** Hourly to salary, or employee to contractor.
- **New person with no hire record.**
- **Person on the last run missing from this one.**
- **PTO taken beyond the available balance.** The balance is the payroll source's figure (Gusto `get_time_off_balances`; QuickBooks Payroll policy balances), never an estimate from accrual rules.
- **Salaried person with logged hours** that suggest an unpaid partial week.

> Luis's rate reads USD 32.00 this period, USD 29.50 last period. If that raise is real I'll use it. If not, it is USD 100 a week I would rather ask about.
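
The rate, classification, and roster checks amount to a diff between two runs. A minimal sketch, assuming a hypothetical `Setup` record and `setup_flags` helper, a 40-hour week for the dollar figure, and made-up effective dates; it is not the data model of any payroll provider.

```python
from dataclasses import dataclass
from decimal import Decimal


@dataclass(frozen=True)
class Setup:
    """Hypothetical per-person pay setup for one run."""
    rate: Decimal
    classification: str
    effective: str  # date the current rate took effect


def setup_flags(previous, current, hire_records, weekly_hours=40):
    """Diff two runs keyed by name. weekly_hours=40 is an assumption."""
    flags = []
    for name in sorted(previous.keys() - current.keys()):
        flags.append(f"{name}: on the last run, missing from this one")
    for name in sorted(current.keys() - previous.keys()):
        if name not in hire_records:
            flags.append(f"{name}: new person with no hire record")
    for name in sorted(previous.keys() & current.keys()):
        old, new = previous[name], current[name]
        if old.classification != new.classification:
            flags.append(f"{name}: {old.classification} to {new.classification}")
        if old.rate != new.rate:  # any change, up or down
            text = f"{name}: USD {old.rate} to USD {new.rate}, effective {new.effective}"
            # A weekly cost is only computed when both rates are hourly.
            if old.classification == new.classification == "hourly":
                text += f", USD {abs(new.rate - old.rate) * weekly_hours} a week"
            flags.append(text)
    return flags


last_run = {"Luis": Setup(Decimal("29.50"), "hourly", "2025-01-06")}
this_run = {"Luis": Setup(Decimal("32.00"), "hourly", "2026-03-09")}
print(setup_flags(last_run, this_run, hire_records=set()))
# ['Luis: USD 29.50 to USD 32.00, effective 2026-03-09, USD 100.00 a week']
```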

### Cross-checks

- **Gross pay moved more than 10% from the prior period** at the run level, with the driver named.
- **Labor hours that do not reconcile to job hours**, when the business tracks labor to jobs.
- **A job with labor charged but no active work order.**
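
The cross-checks can be sketched as two small functions. Both names and all figures are hypothetical. Two readings are assumptions: the "driver" is taken to be the person who moved most in the direction of the total, and job hours must match labor hours exactly, with no rounding tolerance.

```python
from decimal import Decimal

ZERO = Decimal(0)


def gross_pay_flag(prior, current):
    """Hypothetical helper. prior, current: gross pay by person."""
    before, after = sum(prior.values(), ZERO), sum(current.values(), ZERO)
    if before == 0:
        return None  # no prior period to compare against
    change = (after - before) / before
    if abs(change) <= Decimal("0.10"):
        return None
    deltas = {
        name: current.get(name, ZERO) - prior.get(name, ZERO)
        for name in sorted(prior.keys() | current.keys())
    }
    # Assumption: the driver is the largest move in the direction of the total.
    pick = max if change > 0 else min
    driver = pick(deltas, key=deltas.get)
    return (f"Gross pay {change:+.1%} (USD {before} to USD {after}); "
            f"driver: {driver}, USD {deltas[driver]:+}")


def job_flags(labor_hours, hours_by_job, active_jobs):
    """Compare paid labor hours with job-coded hours and active work orders."""
    flags = []
    gap = labor_hours - sum(hours_by_job.values(), ZERO)
    if gap != 0:  # assumption: exact match required
        flags.append(f"labor hours differ from job hours by {gap}")
    for job in sorted(hours_by_job.keys() - active_jobs):
        if hours_by_job[job] > 0:
            flags.append(f"{job}: labor charged, no active work order")
    return flags


prior = {"Dee": Decimal(1200), "Luis": Decimal(1180), "Marcus": Decimal(1120)}
current = {"Dee": Decimal(1760), "Luis": Decimal(1280), "Marcus": Decimal(1120)}
print(gross_pay_flag(prior, current))
# Gross pay +18.9% (USD 3500 to USD 4160); driver: Dee, USD +560
```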

---

## How a flag is worded

Four parts, always:

1. **Who:** the person's name
2. **When:** the specific date or shift
3. **What:** what the records show, with both numbers where two exist
4. **What it costs:** the dollar impact, when it can be computed honestly

A flag without a name and a date is noise. A flag without a dollar figure is hard to prioritize. A flag with an invented dollar figure is worse than no flag at all. If the hours are unknown, the cost is unknown, and that is what to say.
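
One way to hold the four parts together is a record that refuses to exist without a name and a date and keeps an unknown cost distinct from zero. The `Flag` class and its exact phrasing are assumptions for illustration.

```python
from dataclasses import dataclass
from decimal import Decimal
from typing import Optional


@dataclass(frozen=True)
class Flag:
    """Hypothetical four-part flag."""
    who: str
    when: str
    what: str
    cost_usd: Optional[Decimal]  # None means unknown, never zero

    def __post_init__(self):
        # A flag with no name or no date is rejected at construction.
        if not self.who or not self.when:
            raise ValueError("a flag needs a name and a date")

    def render(self):
        if self.cost_usd is None:
            cost = "Cost unknown."
        else:
            cost = f"About USD {self.cost_usd}."
        return f"{self.who}, {self.when}: {self.what} {cost}"


flag = Flag("Marcus", "Thursday 3/12", "clocked in 6:40 AM, never clocked out.", None)
print(flag.render())
# Marcus, Thursday 3/12: clocked in 6:40 AM, never clocked out. Cost unknown.
```

`cost_usd` has no default value, so the caller has to supply a figure or state `None` on purpose.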

---

## Presenting flags

Group by person, not by flag type. The owner thinks in people: "what is going on with Marcus," not "show me all the missed punches."

Order people by the size of the open question: unknown hours first, then large dollar variances, then everything else.

Ask about each flag separately and record the answer. Batching flags into one confirmation defeats the purpose, because the owner will skim.
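
The grouping and ordering above can be sketched as one sort key. The `order_by_person` helper and the dictionary fields are hypothetical, and it assumes a person ranks by their single largest dollar figure rather than by the sum.

```python
from collections import defaultdict


def order_by_person(flags):
    """Hypothetical helper. Returns (person, their flags) in presentation order."""
    by_person = defaultdict(list)
    for flag in flags:
        by_person[flag["who"]].append(flag)

    def rank(person):
        items = by_person[person]
        unknown = any(f["hours_unknown"] for f in items)
        # Assumption: rank on the largest single variance, ignoring unknown costs.
        largest = max(
            (abs(f["cost"]) for f in items if f["cost"] is not None), default=0
        )
        # False sorts before True, so unknown hours come first; name breaks ties.
        return (not unknown, -largest, person)

    return [(person, by_person[person]) for person in sorted(by_person, key=rank)]


flags = [
    {"who": "Luis", "hours_unknown": False, "cost": 100},
    {"who": "Dee", "hours_unknown": False, "cost": 560},
    {"who": "Marcus", "hours_unknown": True, "cost": None},
]
print([person for person, _ in order_by_person(flags)])
# ['Marcus', 'Dee', 'Luis']
```

Sorting by dollar size avoids picking a cutoff for "large": small and zero variances fall to the end on their own. Each person's flags stay a list, so each one can still be asked separately.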

---

## Overtime calculation edges

| Situation | Handling |
|---|---|
| Rate change mid-week | OT premium uses the weighted average rate for the week unless the owner specifies otherwise |
| Two rates in one week (shop vs field) | Same — weighted average, and say which rates went in |
| Daily OT states | The owner's rule wins. If they have not stated one, apply weekly OT and say so explicitly |
| Shift crossing midnight | Hours belong to the start day unless the owner's policy differs |
| PTO in an OT week | PTO usually does not count toward OT hours. State the assumption |
| Holiday premium | Only if the owner has a stated policy. Never assumed |
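
A minimal sketch of the weighted-average rows and the PTO row together. It assumes weekly OT after 40 hours at 1.5x, PTO excluded from OT hours, and no bonuses or differentials; the `weekly_pay` helper and the shop and field rates are hypothetical.

```python
from decimal import ROUND_HALF_UP, Decimal

ZERO = Decimal(0)
CENT = Decimal("0.01")


def weekly_pay(worked, pto_hours=ZERO, pto_rate=ZERO):
    """Hypothetical helper. worked: (hours, rate) pairs for one week."""
    hours = sum((h for h, _ in worked), ZERO)
    straight = sum((h * r for h, r in worked), ZERO)
    average = straight / hours if hours else ZERO  # weighted average rate
    # Assumption: weekly OT after 40 worked hours; PTO hours are not counted.
    ot_hours = max(hours - 40, ZERO)
    # Straight time already paid every hour once, so the premium is the extra half.
    premium = ot_hours * average / 2
    gross = straight + premium + pto_hours * pto_rate
    money = {"average_rate": average, "ot_premium": premium, "gross": gross}
    return {k: str(v.quantize(CENT, ROUND_HALF_UP)) for k, v in money.items()}


# Illustrative week: 30 shop hours at USD 20 and 20 field hours at USD 25.
week = [(Decimal(30), Decimal(20)), (Decimal(20), Decimal(25))]
print(weekly_pay(week))
# {'average_rate': '22.00', 'ot_premium': '110.00', 'gross': '1210.00'}
```

Straight time is USD 1,100 over 50 hours, so the weighted average is USD 22, and the 10 OT hours add half of that each.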

**Whenever a rule is assumed rather than stated, say which one was applied.** An owner who sees "applied weekly overtime, no daily rule on file" can correct it in five seconds. An owner who sees only a total cannot.
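
One way to make that hard to skip is to return the disclosure alongside the rule, so a default cannot be used silently. In this sketch the key names, the `resolve_rules` helper, and every note except the weekly-overtime one are assumptions; the default values follow the table.

```python
# Hypothetical keys. Each entry is (default value, sentence shown to the owner).
DEFAULTS = {
    "overtime": ("weekly", "applied weekly overtime, no daily rule on file"),
    "multiple_rates": ("weighted average", "used the weighted average rate for OT"),
    "midnight": ("start day", "credited overnight hours to the start day"),
    "pto_counts_toward_ot": (False, "did not count PTO toward OT hours"),
    "holiday_premium": (None, "paid no holiday premium, no policy on file"),
}


def resolve_rules(owner_policy):
    """Return (rules to apply, notes for every rule that was assumed)."""
    rules, assumed = {}, []
    for key, (default, note) in DEFAULTS.items():
        if key in owner_policy:
            rules[key] = owner_policy[key]  # stated by the owner, no note needed
        else:
            rules[key] = default
            assumed.append(note)
    return rules, assumed


# The owner has stated only a midnight policy, so four rules are assumed.
rules, assumed = resolve_rules({"midnight": "split at midnight"})
print(len(assumed), assumed[0])
# 4 applied weekly overtime, no daily rule on file
```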
