# Books Sync

How to post payroll to the ledger after it runs: through the connector when it has a
journal-write path, otherwise as a balanced entry handed to the owner or bookkeeper to
key in. Which connectors can write a journal entry changes by release, so check before
promising a direct post, and never name one ledger as the expected home for the entry.

---

## Timing

**Sync after the run is submitted, never before.** The proposed run and the run that actually happened differ any time the owner edited a line at the last step, and posting the proposal creates a journal entry that will not reconcile to the bank.

Pull the final figures from the payroll provider where possible. Where the owner ran payroll manually, ask them to confirm the final gross and tax amounts before posting.
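
A minimal sketch of that order of preference, assuming the figures arrive as simple totals. `RunTotals`, `figures_to_post`, their fields, and the sample amounts are hypothetical and do not come from any provider's API.

```python
from dataclasses import dataclass
from decimal import Decimal
from typing import Optional


# Hypothetical container for the totals a payroll entry needs.
@dataclass(frozen=True)
class RunTotals:
    gross: Decimal
    employee_tax: Decimal
    employer_tax: Decimal


def figures_to_post(
    submitted: bool,
    provider_final: Optional[RunTotals] = None,
    owner_confirmed: Optional[RunTotals] = None,
) -> RunTotals:
    """Return the totals that are safe to post, or raise if there are none yet."""
    if not submitted:
        raise ValueError("Run not submitted yet; do not sync.")
    if provider_final is not None:
        return provider_final  # preferred source
    if owner_confirmed is not None:
        return owner_confirmed  # manual run, confirmed by the owner
    raise ValueError("No final figures; ask the owner to confirm gross and taxes.")


# Illustrative amounts for a manual run.
confirmed = RunTotals(Decimal("5000.00"), Decimal("900.00"), Decimal("400.00"))
chosen = figures_to_post(submitted=True, owner_confirmed=confirmed)
```

The proposed run is deliberately not a parameter, so it cannot slip through as a fallback.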

---

## The entry

A standard payroll journal has these components:

| Account | Side | Source |
|---|---|---|
| Wages expense (or job cost) | Debit | Gross wages by person, allocated |
| Employer payroll tax expense | Debit | Employer share only |
| Payroll liabilities — taxes withheld | Credit | Employee withholding |
| Payroll liabilities — employer taxes | Credit | Employer share |
| Cash | Credit | Net pay actually disbursed |

The entry must balance. If it does not, a source figure is wrong or missing. Say so and stop rather than plugging the difference to a suspense account, because a forced balance hides the error permanently.
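
A minimal sketch of the five-line entry and the stop-on-imbalance rule, assuming taxes are the only deductions from gross. `build_payroll_entry` is a hypothetical helper and the withholding and net pay amounts are made up for illustration.

```python
from decimal import Decimal


def build_payroll_entry(gross, employer_tax, withheld, net_paid):
    """Hypothetical helper: return (account, side, amount) lines, or raise."""
    # Assumption: taxes are the only amounts deducted from gross pay.
    lines = [
        ("Wages expense", "debit", gross),
        ("Employer payroll tax expense", "debit", employer_tax),
        ("Payroll liabilities: taxes withheld", "credit", withheld),
        ("Payroll liabilities: employer taxes", "credit", employer_tax),
        ("Cash", "credit", net_paid),
    ]
    total_debits = sum(amount for _, side, amount in lines if side == "debit")
    total_credits = sum(amount for _, side, amount in lines if side == "credit")
    if total_debits != total_credits:
        # Stop here: no suspense line is added to absorb the difference.
        gap = total_debits - total_credits
        raise ValueError(f"Out of balance by {gap}; check the source figures.")
    return lines


# Withholding and net pay are illustrative amounts.
entry = build_payroll_entry(
    gross=Decimal("9840.00"),
    employer_tax=Decimal("812.00"),
    withheld=Decimal("2100.00"),
    net_paid=Decimal("7740.00"),
)
```

Employer tax sits on both sides, so the test reduces to gross equals withholding plus net pay. That is why `net_paid` is taken from the source figures: deriving it as gross minus withholding would make the check pass every time.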

---

## Job costing

When the business tracks labor to jobs, allocate wages expense by the job hours already captured on the timesheets.

- Allocate at **fully burdened cost** when the owner has given a burden rate. Otherwise allocate raw wages and label the allocation as unburdened.
- **Do not invent a burden rate.** A made-up 22% loading makes every job margin wrong in the same invisible direction.
- Hours with no job assigned go to unallocated labor, visibly, so the owner can see how much is drifting there. A large unallocated bucket is itself worth reporting.
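
The three rules above can be sketched as a per-person split in proportion to hours. It assumes each person's pay spreads evenly across their hours (overtime on one job is not weighted) and that the burden rate is a fraction added on top of gross. `allocate_labor`, the job names, and the amounts are hypothetical.

```python
from collections import defaultdict
from decimal import ROUND_HALF_UP, Decimal

CENT = Decimal("0.01")
UNALLOCATED = "Unallocated labor"


def allocate_labor(people, burden_rate=None):
    """Hypothetical helper. `people` holds (gross, {job or None: hours}) pairs."""
    totals = defaultdict(Decimal)
    for gross, hours_by_job in people:
        # No default rate: without one from the owner, raw wages are used.
        cost = gross
        if burden_rate is not None:
            cost = (gross * (1 + burden_rate)).quantize(CENT, rounding=ROUND_HALF_UP)

        total_hours = sum(hours_by_job.values())
        if total_hours == 0:
            totals[UNALLOCATED] += cost  # nothing to allocate against
            continue

        # Assumption: every hour a person worked costs the same.
        jobs = list(hours_by_job.items())
        remaining = cost
        for job, hours in jobs[:-1]:
            share = (cost * hours / total_hours).quantize(CENT, rounding=ROUND_HALF_UP)
            totals[job or UNALLOCATED] += share
            remaining -= share
        # The last bucket takes the remainder so rounding never loses a cent.
        totals[jobs[-1][0] or UNALLOCATED] += remaining

    basis = "raw wages" if burden_rate is None else "fully burdened"
    return dict(totals), basis


# Illustrative timesheets; None marks hours with no job assigned.
crew = [
    (Decimal("1200.00"), {"Job A": 30, None: 10}),
    (Decimal("900.00"), {"Job A": 10, "Job B": 20}),
]
allocation, basis = allocate_labor(crew)
```

Burdened totals exceed gross wages, so they cannot replace the wages debit one for one; ask the bookkeeper how the extra is offset before posting them.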

---

## Reconciliation check

After posting, verify:

1. Total debits equal total credits
2. Net pay in the entry matches the actual bank debit from the payroll provider
3. Job-allocated hours sum to total paid hours, minus whatever went unallocated
4. The period the entry lands in matches the pay date, not the period end

Point 4 catches the month-end straddle. A period ending March 31 with an April 4 pay date posts to April cash and, if the owner accrues, March wages. Ask which treatment they use rather than picking one.
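
A minimal sketch of the four checks, assuming calendar-month ledger periods and that the net pay portion of the provider's bank debit has been isolated. `reconcile`, its parameters, the amounts, and the year are hypothetical.

```python
from datetime import date
from decimal import Decimal


def reconcile(*, debits, credits_, net_pay, net_pay_bank_debit,
              job_hours, unallocated_hours, paid_hours, entry_date, pay_date):
    """Hypothetical helper: return one message per failed check."""
    failures = []
    if debits != credits_:
        failures.append("1: debits do not equal credits")
    if net_pay != net_pay_bank_debit:
        failures.append("2: net pay does not match the bank debit")
    if job_hours != paid_hours - unallocated_hours:
        failures.append("3: job hours do not tie to paid hours")
    # Assumption: ledger periods are calendar months.
    if (entry_date.year, entry_date.month) != (pay_date.year, pay_date.month):
        failures.append("4: entry is not in the pay date's period")
    return failures


# Month-end straddle: the entry was dated at period end instead of the pay date.
problems = reconcile(
    debits=Decimal("10652.00"), credits_=Decimal("10652.00"),
    net_pay=Decimal("7740.00"), net_pay_bank_debit=Decimal("7740.00"),
    job_hours=220, unallocated_hours=80, paid_hours=300,
    entry_date=date(2025, 3, 31), pay_date=date(2025, 4, 4),
)
print(problems)  # ["4: entry is not in the pay date's period"]
```

Collecting every failure, instead of stopping at the first, lets the owner see all mismatches in one report.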

---

## Accruals

If the owner accrues wages at month end, the portion of the period worked in the prior month gets an accrual entry and a reversal. Ask once whether they accrue and remember the answer. Most small businesses do not, and adding accruals to books that have never had them makes the year harder to close, not easier.
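
A minimal sketch of the accrual and its reversal, assuming gross is prorated by timesheet hours and the reversal is dated the first day of the new month. `accrual_entries`, the account name "Accrued wages", and the sample dates and amounts are hypothetical; use whatever the owner's chart of accounts has.

```python
from datetime import date, timedelta
from decimal import ROUND_HALF_UP, Decimal

CENT = Decimal("0.01")


def accrual_entries(gross, hours_by_date, month_end, owner_accrues):
    """Hypothetical helper: return (date, debit, credit, amount) entries."""
    if owner_accrues is None:
        raise ValueError("Ask the owner whether they accrue wages.")
    if not owner_accrues:
        return []  # the whole run posts on the pay date

    prior_hours = sum(h for day, h in hours_by_date.items() if day <= month_end)
    if prior_hours == 0:
        return []  # nothing was worked in the prior month

    # Assumption: every hour in the period costs the same.
    total_hours = sum(hours_by_date.values())
    amount = (gross * prior_hours / total_hours).quantize(CENT, rounding=ROUND_HALF_UP)
    return [
        (month_end, "Wages expense", "Accrued wages", amount),
        # Assumption: reverse on the first day of the next month.
        (month_end + timedelta(days=1), "Accrued wages", "Wages expense", amount),
    ]


# Illustrative crew hours on either side of month end.
hours = {
    date(2025, 3, 28): 40, date(2025, 3, 31): 40,
    date(2025, 4, 1): 40, date(2025, 4, 2): 40,
}
entries = accrual_entries(Decimal("4000.00"), hours, date(2025, 3, 31), True)
```

The reversal is what lets the full run post on the pay date without counting the March share twice: April nets to the wages actually worked in April.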

---

## What to confirm back

After posting, report plainly:

> Posted to QuickBooks, March 20: USD 9,840 wages, USD 812 employer taxes, USD 10,652 cash.
> USD 7,210 allocated across four jobs, USD 2,630 unallocated.
> Entry balances and matches the Gusto debit.

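Cash in this example is wages plus employer taxes (9,840 + 812), the total that leaves the bank when the provider also withdraws the taxes. If the posted totals, the job allocation, or the bank match fails to line up, say so out loud instead of smoothing it over.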
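
One way to keep the closing line honest is to write it only after the figures are compared. This sketch reuses the sample report's numbers and assumes the provider withdraws net pay and all taxes, so cash should equal wages plus employer taxes. `confirmation` and its parameters are hypothetical.

```python
from decimal import Decimal


def confirmation(*, ledger, provider, posted_on, wages, employer_tax, cash,
                 allocated, job_count, unallocated, bank_debit):
    """Hypothetical helper: build the report lines, naming any mismatch."""
    lines = [
        f"Posted to {ledger}, {posted_on}: USD {wages:,} wages, "
        f"USD {employer_tax:,} employer taxes, USD {cash:,} cash.",
        f"USD {allocated:,} allocated across {job_count} jobs, "
        f"USD {unallocated:,} unallocated.",
    ]
    mismatches = []
    # Assumption: the provider withdraws taxes too, so no liability stays open.
    if wages + employer_tax != cash:
        mismatches.append("Wages plus employer taxes do not equal cash.")
    if allocated + unallocated != wages:
        mismatches.append("Job allocation does not add up to wages.")
    if cash != bank_debit:
        mismatches.append(f"Cash does not match the {provider} debit.")
    # The all-clear line appears only when every comparison passed.
    return lines + (mismatches or [f"Entry balances and matches the {provider} debit."])


report = confirmation(
    ledger="QuickBooks", provider="Gusto", posted_on="March 20",
    wages=Decimal("9840"), employer_tax=Decimal("812"), cash=Decimal("10652"),
    allocated=Decimal("7210"), job_count=4, unallocated=Decimal("2630"),
    bank_debit=Decimal("10652"),
)
print("\n".join(report))
```

The ledger and provider are passed in, so the report names wherever the entry actually landed.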
