# Gotchas

These are the mistakes that shortchange a person or double-pay a period. Payroll errors are not just accounting errors: they land in someone's bank account on Friday.

---

## Gotcha: filling in a missing clock-out

**Why it matters:** This is the single most damaging thing this skill could do. A filled-in punch produces a paycheck that looks completely normal, so nobody checks it. If the guess is low, someone worked for free. If it is high, the owner overpaid and will never know.

### Bad

```
Marcus, Thursday: 6:40 AM – 3:10 PM (estimated out, matches his usual)
8.0 regular hours
```

### Good

```
Marcus, Thursday 3/12: clocked in 6:40 AM, no clock-out.
Hours unknown — his gross below excludes that shift entirely.
What did he actually work?
```
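
One way to enforce this is to make a missing clock-out impossible to total. A minimal sketch, assuming a hypothetical `Shift` record and `total_hours` helper; real timesheet exports will look different, and breaks are ignored here.

```python
from dataclasses import dataclass
from datetime import datetime
from decimal import Decimal
from typing import Optional


# Hypothetical record shape, not a real export format.
@dataclass
class Shift:
    name: str
    clock_in: datetime
    clock_out: Optional[datetime]  # None when the punch is missing


def total_hours(shifts):
    """Return (hours from complete shifts, one flag per incomplete shift)."""
    minutes = 0
    flags = []
    for shift in shifts:
        if shift.clock_out is None:
            # Never estimate: leave the shift out and raise it with the owner.
            flags.append(
                f"{shift.name}, {shift.clock_in:%m/%d}: no clock-out, shift excluded"
            )
            continue
        minutes += int((shift.clock_out - shift.clock_in).total_seconds() // 60)
    return Decimal(minutes) / 60, flags


# Illustrative shifts: one complete, one with no clock-out.
hours, flags = total_hours([
    Shift("Marcus", datetime(2026, 3, 11, 6, 40), datetime(2026, 3, 11, 15, 10)),
    Shift("Marcus", datetime(2026, 3, 12, 6, 40), None),
])
print(hours, flags)
```

The total and the flags come back together, so a short total never travels without its explanation.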

---

## Gotcha: breaks deducted twice, or not at all

**Why it matters:** Half an hour a day across five people for two weeks (ten working days) is 25 hours. On an uploaded sheet you cannot tell by looking whether lunch is already netted out.

### Bad

Assume the uploaded sheet's hours are gross and subtract 30 minutes a day.

### Good

Ask once: "Does this sheet already take out lunch, or should I?" Then apply it consistently and say which way you went in the run sheet.
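
A rough sketch of that rule, with the answer as a required input rather than a default. The `paid_hours` helper is hypothetical, and it assumes every entry is one person-day with a single unpaid 30-minute lunch.

```python
from decimal import Decimal

# Assumption: one unpaid 30-minute lunch per person-day.
LUNCH_HOURS = Decimal("0.5")


def paid_hours(daily_hours, lunch_already_deducted):
    """Return (payable hours, note for the run sheet). Hypothetical helper."""
    if lunch_already_deducted is None:
        # Unanswered means stop and ask, not pick a default.
        raise ValueError("Does this sheet already take out lunch, or should I?")
    total = sum(daily_hours, Decimal(0))
    if lunch_already_deducted:
        return total, "Lunch: already netted out in the sheet"
    return total - LUNCH_HOURS * len(daily_hours), "Lunch: 0.5 h deducted per day"


# Five people, ten working days, an illustrative 8.5 hours each day.
sheet = [Decimal("8.5")] * 50
as_net, _ = paid_hours(sheet, True)
as_gross, _ = paid_hours(sheet, False)
print(as_net - as_gross)  # 25.0 hours ride on the answer
```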

---

## Gotcha: estimating employer taxes

**Why it matters:** The owner uses the total to decide whether payroll clears. A percentage-of-gross estimate looks precise and can be off by hundreds, which is exactly the margin that matters when cash is tight.

### Bad

```
Employer taxes (est. 8.25%)   USD 812.00
Total cash                  USD 10,652.00
```

### Good

```
Employer taxes   not available — no payroll provider connected
Gross wages      USD 9,840.00
You will need gross plus your usual employer share in the account by the 20th.
```
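
The same rule in code: a total appears only when the tax figure came from the provider. A minimal sketch; `cash_lines` and `provider_tax` are hypothetical names, and `None` stands for "no payroll provider connected".

```python
from decimal import Decimal


def cash_lines(gross, provider_tax):
    """Build the cash section of the run sheet. Hypothetical helper."""
    if provider_tax is None:
        # No provider figure: report gross only, with no estimate and no total.
        return [
            "Employer taxes   not available, no payroll provider connected",
            f"Gross wages      USD {gross:,.2f}",
        ]
    return [
        f"Employer taxes   USD {provider_tax:,.2f}",
        f"Gross wages      USD {gross:,.2f}",
        f"Total cash       USD {gross + provider_tax:,.2f}",
    ]


print("\n".join(cash_lines(Decimal("9840.00"), None)))
```

There is deliberately no tax-rate parameter, so a percentage-of-gross guess has nowhere to enter.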

---

## Gotcha: silently accepting a rate change

**Why it matters:** A rate that moved is either a raise the owner gave or a data error. Both are common, and the record alone does not say which. Use the new rate on a bad entry and you pay the wrong amount; keep the old rate on a real raise and you short the employee. Pay corrections are miserable to unwind.

### Bad

Read USD 32.00 from the record, use it, mention nothing.

### Good

```
Luis reads USD 32.00 this period, USD 29.50 last. That is USD 100 a week.
Raise, or a bad entry?
```
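
The check is a period-over-period comparison with the dollar impact attached. A small sketch, assuming a hypothetical `rate_question` helper and a 40-hour week, which is what makes a USD 2.50 difference come to USD 100.

```python
from decimal import Decimal


def rate_question(name, last_rate, this_rate, weekly_hours=Decimal(40)):
    """Return a question if the rate moved, else None. Hypothetical helper."""
    if this_rate == last_rate:
        return None
    # Assumption: a 40-hour week unless the caller passes actual hours.
    weekly = abs(this_rate - last_rate) * weekly_hours
    kind = "Raise" if this_rate > last_rate else "Pay cut"
    return (
        f"{name} reads USD {this_rate:.2f} this period, USD {last_rate:.2f} last. "
        f"That is USD {weekly:.2f} a week. {kind}, or a bad entry?"
    )


print(rate_question("Luis", Decimal("29.50"), Decimal("32.00")))
```

There is no tolerance threshold: any change, up or down, gets asked about.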

---

## Gotcha: batching the flag review

**Why it matters:** "Three flags, all look minor, proceed?" gets a yes. Each flag asked separately gets a real answer, because the owner is thinking about one person at a time.

### Bad

```
3 anomalies found. Review and confirm to proceed.
```

### Good

Ask three separate questions, each naming the person, the day, and the dollars. Get and record each answer before moving to the next flag.
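
One possible shape for that review loop. The `Flag` record, `review_flags`, and the `ask` callback are hypothetical; `ask` stands for whatever puts one question to the owner and returns the reply.

```python
from dataclasses import dataclass
from decimal import Decimal


# Hypothetical flag shape: person, day, dollars, and what looks wrong.
@dataclass
class Flag:
    person: str
    day: str
    amount: Decimal
    issue: str


def review_flags(flags, ask):
    """Ask about each flag separately and return (question, answer) pairs."""
    decisions = []
    for flag in flags:
        question = f"{flag.person}, {flag.day}, USD {flag.amount:.2f}: {flag.issue}"
        answer = ask(question).strip()
        if not answer:
            # A blank reply is not approval; stop instead of moving on.
            raise ValueError(f"Unanswered flag: {question}")
        decisions.append((question, answer))
    return decisions
```

At a terminal, `review_flags(flags, input)` would ask each question in turn.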

---

## Gotcha: submitting the payroll

**Why it matters:** Once direct deposit is submitted it is very hard to reverse, and the reversal itself is visible to the employee. The gap between staging and submitting is the last place an error can be caught for free.

### Bad

Stage the run and submit it in Gusto because the owner said yes to the run sheet.

### Good

Stage it, tell the owner it is ready in Gusto, and let them press submit. Say why: it is the last free chance to catch something.

Same rule in QuickBooks Payroll. Having write access to a payroll system is not permission to run payroll, and the reversal there is no easier.
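
One way to make the rule structural is to hand the skill a staging function and nothing else. A minimal sketch; `StagingOnly` and `stage_fn` are hypothetical and do not reflect the Gusto or QuickBooks Payroll APIs.

```python
class StagingOnly:
    """Hypothetical wrapper that can stage a run and has no submit method."""

    def __init__(self, provider_name, stage_fn):
        self._provider_name = provider_name
        # Only the staging callable is kept, never the full provider client.
        self._stage_fn = stage_fn

    def stage(self, run):
        """Stage the run and return the hand-off message for the owner."""
        self._stage_fn(run)
        return (
            f"The run is staged in {self._provider_name}. Look it over and press "
            "submit yourself: it is the last free chance to catch something."
        )


# A plain list stands in for the provider's staging area.
staged = []
payroll = StagingOnly("Gusto", staged.append)
message = payroll.stage({"gross": "9840.00"})
print(message)
```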

---

## Gotcha: the period that straddles month end

**Why it matters:** A period ending the 31st with a pay date on the 4th sits in two months: the work in one, the cash in the next. Guess wrong and either the month's labor cost is understated or the cash lands in the wrong period.

### Bad

Post the whole entry to the period end date because that is when the work happened.

### Good

Ask once whether they accrue. Post cash to the pay date. If they accrue, split the wages by the month the hours were worked; if they do not, do not invent accrual entries for books that have never had them.
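
A simplified sketch of the two paths, covering gross wages only. The `wage_postings` helper, dates, and amounts are hypothetical, and it assumes wages are available per day worked.

```python
from collections import defaultdict
from datetime import date
from decimal import Decimal


def wage_postings(daily_wages, pay_date, accrues):
    """Return (expense by (year, month), (cash date, cash amount)). Hypothetical."""
    if accrues is None:
        raise ValueError("Do you accrue wages at month end?")
    total = sum((amount for _, amount in daily_wages), Decimal(0))
    cash = (pay_date, total)  # cash always follows the pay date
    if not accrues:
        # No accrual: the whole expense sits in the month it was paid.
        return {(pay_date.year, pay_date.month): total}, cash
    expense = defaultdict(Decimal)
    for day, amount in daily_wages:
        # Accrual: each day's wages go to the month they were earned.
        expense[(day.year, day.month)] += amount
    return dict(expense), cash


# Illustrative figures: two days worked in March, one in April.
wages = [
    (date(2026, 3, 30), Decimal("800")),
    (date(2026, 3, 31), Decimal("800")),
    (date(2026, 4, 1), Decimal("800")),
]
print(wage_postings(wages, date(2026, 4, 3), accrues=True))
print(wage_postings(wages, date(2026, 4, 3), accrues=False))
```

The cash posting is identical on both paths; only the expense months change.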

---

## Gotcha: paying someone who is not on the roster

**Why it matters:** A name on a timesheet with no hire record is either a new person nobody set up or an error. Paying first and sorting it out later creates a tax problem and a worker-classification problem (employee or contractor).

### Bad

New name on the sheet, hours look normal, include them.

### Good

```
"D. Amara" appears on the sheet with 22 hours. No hire record.
New apprentice, or a name I should be matching to someone?
```
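
A sketch of the roster check, assuming names are the only key available. Exact matches are payable; everything else is held. `check_roster` and the roster names are hypothetical, and fuzzy matching with `difflib` is an added technique used only to suggest candidates for the question.

```python
from difflib import get_close_matches


def check_roster(sheet_hours, roster):
    """Split {name: hours} into (payable, held). Hypothetical helper."""
    payable, held = {}, {}
    for name, hours in sheet_hours.items():
        if name in roster:
            payable[name] = hours
        else:
            # Near matches are suggestions for the owner, never an auto-match.
            held[name] = {
                "hours": hours,
                "maybe": get_close_matches(name, roster, n=3, cutoff=0.6),
            }
    return payable, held


# Illustrative roster and hours.
payable, held = check_roster({"Luis": 40, "D. Amara": 22}, ["Luis", "Marcus"])
print(payable, held)
```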

---

## Gotcha: allocating labor with an invented burden rate

**Why it matters:** Every job margin in the business inherits the burden rate, the employer costs loaded on top of raw wages. A guessed 22% loading makes them all wrong in the same direction, which is the hardest kind of error to notice.

### Bad

Apply a standard burden multiplier so job costs look complete.

### Good

Allocate raw wages, label them as raw, and ask the owner for their burden rate once. Then remember it.
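
A minimal sketch of that allocation, where the label always says which kind of number the owner is looking at. The `job_labor` helper, job names, and hours are hypothetical, and burden is assumed to be a single percentage on top of wages.

```python
from collections import defaultdict
from decimal import Decimal

CENT = Decimal("0.01")


def job_labor(entries, burden_rate=None):
    """Return ({job: labor cost}, label). Hypothetical helper.

    entries holds (job, hours, hourly rate); burden_rate comes from the owner only.
    """
    raw = defaultdict(Decimal)
    for job, hours, rate in entries:
        raw[job] += hours * rate
    if burden_rate is None:
        # No default multiplier: report raw wages and say so.
        return dict(raw), "raw wages, no burden rate on file"
    # Assumption: one flat percentage applies to every job.
    loaded = {job: (cost * (1 + burden_rate)).quantize(CENT) for job, cost in raw.items()}
    return loaded, f"burdened at the owner's rate of {burden_rate:.1%}"


# Illustrative jobs and hours.
entries = [
    ("Job A", Decimal(10), Decimal("29.50")),
    ("Job B", Decimal(30), Decimal("29.50")),
]
print(job_labor(entries))
```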
