# Run Sheet Format

What the owner looks at before saying yes.

---

## Design principle

The owner is checking two things, in this order: does anyone's line look wrong, and can the business afford the total. Everything on the sheet serves one of those. Anything else is clutter that makes the skim less careful.

---

## Per-person block

One block per person. Flags attach to the person they concern, not to a separate section at the bottom where they get skipped.

```
Marcus Reyes
  Regular      32.0 h @ USD 34.00   USD 1,088.00
  Overtime      0.0 h
  PTO           8.0 h               USD   272.00
  Gross                             USD 1,360.00
  FLAG  Thursday 3/12 — clocked in 6:40 AM, no clock-out. Hours unknown.
        Gross above excludes that shift.
```

**When a shift has unknown hours, say what the gross excludes.** Otherwise the number reads as final and the owner approves an incomplete check.
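
A minimal sketch of that rule, showing how the flag and the exclusion note can be produced together so one never appears without the other. The `Person` fields and function names are hypothetical. The 1.5x overtime multiplier is an assumption, and PTO is paid at the base rate as in the sample block.

```python
from dataclasses import dataclass, field
from decimal import Decimal

OT_MULTIPLIER = Decimal("1.5")  # assumption: use the rate that applies to the business


@dataclass
class Person:  # hypothetical shape
    name: str
    rate: Decimal
    regular_h: Decimal
    overtime_h: Decimal
    pto_h: Decimal
    open_shifts: list = field(default_factory=list)  # shifts with no clock-out


def gross(p: Person) -> Decimal:
    # Only known hours count; open shifts contribute nothing.
    paid_hours = p.regular_h + p.pto_h + p.overtime_h * OT_MULTIPLIER
    return (paid_hours * p.rate).quantize(Decimal("0.01"))


def gross_lines(p: Person) -> list:
    lines = [f"  Gross  USD {gross(p):,.2f}"]
    for shift in p.open_shifts:
        # Every open shift adds the flag and the exclusion note as a pair.
        lines.append(f"  FLAG  {shift}. Hours unknown.")
        lines.append("        Gross above excludes that shift.")
    return lines


marcus = Person(
    "Marcus Reyes", Decimal("34.00"), Decimal("32.0"), Decimal("0.0"), Decimal("8.0"),
    ["Thursday 3/12, clocked in 6:40 AM, no clock-out"],
)
print("\n".join(gross_lines(marcus)))
```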

---

## Totals block

```
Pay period      Mar 2 – Mar 15
Pay date        Mar 20

People                        5
Regular hours             182.0
Overtime hours             32.0
PTO hours                  16.0

Gross wages       USD  9,840.00
Employer taxes    USD    812.00
Total cash        USD 10,652.00

Prior period      USD  8,960.00   (+9.8%)
Open flags                    2
```

Employer taxes appear only when the payroll provider supplies them. Gusto and QuickBooks Payroll both supply the figure; name whichever one it came from. **Never estimate the tax figure.** An estimate looks precise, and an owner planning cash around it is being misled. If no payroll provider is connected, the line reads "not available — no payroll provider connected" and the total is labeled gross wages only.
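
One way to sketch the tax rule is to accept the figure only together with the name of its source, so there is no code path that estimates it. The function name, the `(provider, amount)` pair, and the exact row labels are assumptions for illustration.

```python
from decimal import Decimal
from typing import Optional, Tuple

NO_PROVIDER = "not available \u2014 no payroll provider connected"


def money_rows(gross: Decimal, tax: Optional[Tuple[str, Decimal]] = None) -> list:
    """Hypothetical helper. `tax` is (provider name, amount), or None."""
    rows = [("Gross wages", f"USD {gross:,.2f}")]
    if tax is None:
        # No provider: show the fixed text and relabel the total.
        rows.append(("Employer taxes", NO_PROVIDER))
        rows.append(("Total (gross wages only)", f"USD {gross:,.2f}"))
    else:
        provider, amount = tax
        # Name the provider the figure came from.
        rows.append((f"Employer taxes ({provider})", f"USD {amount:,.2f}"))
        rows.append(("Total cash", f"USD {gross + amount:,.2f}"))
    return rows


for label, value in money_rows(Decimal("9840.00"), ("Gusto", Decimal("812.00"))):
    print(f"{label:<26}{value}")
```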

---

## The variance line

Any move over 10% from the prior period gets one sentence naming the driver.

> Up USD 880 from last period. Dee's first full week accounts for USD 640 of it; the rest is Marcus's overtime on the Maple St callback.

If the driver cannot be identified from the data, say that instead of offering a theory.
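
A rough sketch of the threshold check and the no-theory fallback, assuming the comparison is on gross wages and applies in both directions. The function name and the fallback wording are hypothetical.

```python
from decimal import Decimal
from typing import Optional

THRESHOLD = Decimal("0.10")


def variance_line(
    current: Decimal, prior: Decimal, driver: Optional[str] = None
) -> Optional[str]:
    """Hypothetical helper. Returns None when no variance line is needed."""
    delta = current - prior
    # A move of exactly 10% is not "over 10%", so it produces no line.
    if abs(delta) <= THRESHOLD * prior:
        return None
    direction = "Up" if delta > 0 else "Down"
    # Assumed wording for the case where the data names no driver.
    reason = driver or "The driver cannot be identified from the data."
    return f"{direction} USD {abs(delta):,.0f} from last period. {reason}"


# Illustrative figures only.
print(variance_line(Decimal("12000"), Decimal("10000")))
```

Comparing against `THRESHOLD * prior` instead of dividing by `prior` avoids a division by zero when there was no prior payroll.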

---

## Cash line

With cash data available:

> Account balance is USD 31,400. This run takes USD 10,652 on the 20th. The Ferguson payment run of USD 22,140 is also queued for the 18th, which would leave USD 8,608 — tight but clear.

Without it:

> I do not have a current balance. This run needs USD 10,652 in the account by the 20th.
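
Both cases can be sketched as one function that computes the remaining balance rather than leaving it to mental arithmetic. The function name, the `(date, amount)` shape for queued payments, and the output wording are assumptions, as is ignoring incoming deposits.

```python
from datetime import date
from decimal import Decimal
from typing import Optional, Sequence, Tuple


def cash_line(
    run_total: Decimal,
    pay_date: date,
    balance: Optional[Decimal] = None,
    queued: Sequence[Tuple[date, Decimal]] = (),
) -> str:
    """Hypothetical helper. Assumes no deposits arrive before the pay date."""
    day = f"{pay_date:%B} {pay_date.day}"
    if balance is None:
        return (f"I do not have a current balance. "
                f"This run needs USD {run_total:,.2f} in the account by {day}.")
    # Only payments due on or before the pay date compete with this run.
    earlier = sum((amt for due, amt in queued if due <= pay_date), Decimal(0))
    left = balance - earlier - run_total
    outcome = (f"leaves USD {left:,.2f}" if left >= 0
               else f"is USD {-left:,.2f} short")
    return (f"Account balance is USD {balance:,.2f}. After USD {earlier:,.2f} "
            f"in queued payments, this run of USD {run_total:,.2f} on {day} {outcome}.")


# The year is illustrative.
print(cash_line(Decimal("10652"), date(2026, 3, 20)))
```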

---

## The approval question

Last thing on the sheet, stated as a total and a date:

> 5 people, 230 hours, USD 10,652 out on March 20, with 2 flags still open. Stage it?

Flags still open at this point are ones the owner chose to leave. Say the count anyway: it is their last chance to change their mind before the sheet becomes a paycheck.
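
A small sketch of building the question from the totals block, with the flag count always included. The function name and parameters are hypothetical, and the year in the usage line is an assumption.

```python
from datetime import date
from decimal import Decimal


def approval_question(
    people: int, hours_by_type: dict, total: Decimal, pay_date: date, open_flags: int
) -> str:
    """Hypothetical helper. Hours are regular, overtime, and PTO added together."""
    hours = sum(hours_by_type.values())
    noun = "flag" if open_flags == 1 else "flags"
    # The flag count is unconditional, so it cannot be dropped from the question.
    return (f"{people} people, {hours:g} hours, USD {total:,.0f} out on "
            f"{pay_date:%B} {pay_date.day}, with {open_flags} {noun} still open. Stage it?")


sample_hours = {"regular": 182.0, "overtime": 32.0, "pto": 16.0}
print(approval_question(5, sample_hours, Decimal("10652.00"), date(2026, 3, 20), 2))
```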

---

## Output formats

- **Chat summary** — the totals block, the variance line, the cash line, flag count
- **XLSX run sheet** — one row per person per pay type, plus a detail tab with every punch, so the owner or their bookkeeper can audit any line
- **Manual-entry sheet** when no payroll connector is present — the same data laid out in the order the owner's provider asks for it, so keying it in is transcription rather than translation
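
The XLSX layout can be sketched as plain rows per tab, ready to hand to whichever spreadsheet library is in use. The tab names, column headers, input shapes, and the `MISSING` marker are assumptions.

```python
from decimal import Decimal


def workbook_tabs(pay_by_person: dict, punches: list) -> dict:
    """Hypothetical helper. Returns {tab name: rows}, header row first."""
    summary = [("Person", "Pay type", "Hours", "Amount (USD)")]
    for name, pay in pay_by_person.items():
        # One row per person per pay type.
        for pay_type, (hours, amount) in pay.items():
            summary.append((name, pay_type, hours, amount))

    detail = [("Person", "Date", "Clock-in", "Clock-out")]
    for name, day, clock_in, clock_out in punches:
        # Keep incomplete punches and mark them instead of leaving a blank cell.
        detail.append((name, day, clock_in, clock_out or "MISSING"))

    return {"Run sheet": summary, "Punch detail": detail}


tabs = workbook_tabs(
    {"Marcus Reyes": {
        "Regular": (Decimal("32.0"), Decimal("1088.00")),
        "PTO": (Decimal("8.0"), Decimal("272.00")),
    }},
    [("Marcus Reyes", "3/12", "6:40 AM", None)],
)
```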
