# Timesheet Intake

Setting the period, the roster, and getting hours in from wherever they live.

---

## Period setup

Confirm all four before pulling anything:

- **Period start and end** — inclusive dates
- **Pay date** — when money actually lands
- **Pay frequency** — weekly, biweekly, semimonthly, monthly
- **Who is in this run** — hourly crew, salaried staff, or both

Biweekly and semimonthly get mixed up constantly. Biweekly is every two weeks, usually 26 runs a year. Semimonthly is twice a month, typically the 15th and the last day, 24 runs a year. If the owner says "twice a month" but the last period ran the 1st through the 14th, that 14-day span looks biweekly, so ask rather than assume.
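
A minimal sketch of that check, assuming semimonthly periods run the 1st through the 15th and the 16th through month end. Some owners use other cutoffs. `frequency_conflicts` is a hypothetical helper.

```python
from datetime import date, timedelta


def frequency_conflicts(stated: str, start: date, end: date) -> bool:
    """Hypothetical helper: True when the last period does not fit the stated frequency."""
    same_month = (start.year, start.month) == (end.year, end.month)
    ends_month = (end + timedelta(days=1)).day == 1
    # Assumption: semimonthly periods are 1st-15th and 16th-month end.
    first_half = (start.day, end.day) == (1, 15)
    second_half = start.day == 16 and ends_month
    fits = {
        "biweekly": (end - start).days + 1 == 14,  # dates are inclusive
        "semimonthly": same_month and (first_half or second_half),
    }
    return not fits[stated]


# Owner said "twice a month", but the last period ran the 1st through the 14th.
print(frequency_conflicts("semimonthly", date(2025, 3, 1), date(2025, 3, 14)))  # True
```

A `True` result is a reason to ask the owner, not a reason to change the frequency.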

**Period boundaries matter most at month end.** A week that straddles the 31st has hours in two months for job costing but one paycheck. Keep the pay period whole and let the books sync handle the split.
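
Keeping the period whole loses nothing as long as every row keeps its date. A minimal sketch with made-up hours and a hypothetical `hours_by_month` helper; it shows the idea, not how the books sync actually performs the split.

```python
from collections import defaultdict
from datetime import date


def hours_by_month(days):
    """Hypothetical helper: group dated hours by calendar month for job costing."""
    totals = defaultdict(float)
    for day, hours in days:
        totals[day.strftime("%Y-%m")] += hours
    return dict(totals)


# Illustrative rows from one pay period that crosses month end.
period = [(date(2025, 3, 31), 8.0), (date(2025, 4, 1), 8.0), (date(2025, 4, 2), 7.5)]

paycheck_hours = sum(hours for _, hours in period)  # one paycheck, one total
print(paycheck_hours)          # 23.5
print(hours_by_month(period))  # {'2025-03': 8.0, '2025-04': 15.5}
```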

---

## Roster

Pull the active employee list and compare it to the last run.

| Change | What to do |
|---|---|
| New hire mid-period | Confirm the start date and that hours before it are excluded |
| Termination | Confirm the final date, unused PTO payout if owed, and whether a final check has different timing under state rules |
| On leave | Confirm paid or unpaid, and whether PTO is being drawn |
| Someone paid last period, absent now | Flag it. This is either a termination nobody recorded or a missing timesheet |
| Someone new with no hire record | Flag it. Never pay a person who is not on the roster |
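
The comparison comes down to set differences. A minimal sketch for an hourly crew, assuming each source yields a set of employee IDs; `roster_flags`, its keys, and the IDs are hypothetical.

```python
def roster_flags(roster: set, paid_last_run: set, has_hours_now: set) -> dict:
    """Hypothetical helper: bucket the roster changes that need the owner's attention."""
    return {
        # Unrecorded termination or missing timesheet.
        "paid_last_absent_now": sorted(paid_last_run - has_hours_now),
        # Hours submitted by someone not on the roster: never pay.
        "no_hire_record": sorted(has_hours_now - roster),
        # On the roster but not paid last run: confirm the start date.
        "new_since_last_run": sorted((has_hours_now & roster) - paid_last_run),
    }


flags = roster_flags(
    roster={"E1", "E2", "E3"},
    paid_last_run={"E1", "E2"},
    has_hours_now={"E1", "E3", "E9"},
)
print(flags)
```

Salaried staff may have no timesheet at all, so they would need to be left out of the hours comparison. Someone back from unpaid leave also lands in `new_since_last_run`, which is why that bucket prompts a question instead of a conclusion.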

---

## Source: Gusto

Before pulling anything, call `list_payroll_blockers` and translate any blockers into plain English per Step 2 of the SKILL.md. The blockers decide whether the run stages in Gusto or ships as a run sheet.

Then pull `list_employees` and `list_pay_schedules`. If either comes back empty for a company that reports a headcount, or the blockers call errors, the source is not delivering. Stop the Gusto path, say so, and ship a run sheet instead.
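
A minimal sketch of that stop condition, assuming the tool results have already been reduced to a flag, a count, and two lists. `gusto_failures` and its parameters are hypothetical, not part of the connector.

```python
def gusto_failures(blockers_errored: bool, headcount: int,
                   employees: list, pay_schedules: list) -> list:
    """Hypothetical helper: reasons to stop the Gusto path. Empty means continue."""
    reasons = []
    if blockers_errored:
        reasons.append("list_payroll_blockers returned an error")
    # Empty lists only signal a failure when the company reports staff.
    if headcount > 0:
        if not employees:
            reasons.append("list_employees is empty")
        if not pay_schedules:
            reasons.append("list_pay_schedules is empty")
    return reasons


reasons = gusto_failures(False, 5, [], ["weekly"])
path = "run sheet" if reasons else "gusto"
print(path, reasons)  # run sheet ['list_employees is empty']
```

Returning the reasons instead of a bare yes or no leaves something concrete to tell the owner.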

Pull, tool by tool:

| Input | Tool | Read it like this |
|---|---|---|
| Hours | `list_time_records` (period start and end) | Check `source` first. `native`: shifts with clock-in, clock-out, breaks. `third_party`: timesheets; `get_time_sheet` on a timesheet's top-level id for per-day lines. `none`: no hours here, use the spreadsheet path. |
| Leave taken | `list_time_off_requests` (period, `status: approved`) | Each approved day is paid as PTO or sick, not as worked. Pending is a flag. Notes are withheld by the tool; do not ask for them. |
| Balances | `get_time_off_balances` | Available, accrued, used, pending per policy. Policy names need the time-off-policies scope; without it match on policy uuid. Feeds the over-balance check. |
| Roster, rates, classifications | `list_employees` and its compensations | Employment status and the active flag are separate fields; read both (see the QuickBooks Payroll section below). |
| Prior run | `list_payrolls`, `get_payroll` | The last processed run's per-person totals, for the comparison. |
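
The leave and balance rows combine into one check. A minimal sketch; the field names are hypothetical stand-ins for what the tools return.

```python
from collections import defaultdict


def review_leave(requests: list, available: dict):
    """Hypothetical helper: return leave hours to pay and flags for the owner.

    `available` maps (person, policy_uuid) to the available balance from `get_time_off_balances`.
    """
    paid = defaultdict(float)
    flags = []
    for req in requests:
        key = (req["person"], req["policy_uuid"])  # uuid works without policy names
        if req["status"] == "approved":
            paid[key] += req["hours"]  # paid as leave, not as worked time
        elif req["status"] == "pending":
            flags.append(("pending", key))
    for key, hours in paid.items():
        if hours > available.get(key, 0.0):
            flags.append(("over_balance", key))
    return dict(paid), flags


# Illustrative data only.
requests = [
    {"person": "E1", "policy_uuid": "p1", "status": "approved", "hours": 8.0},
    {"person": "E1", "policy_uuid": "p1", "status": "approved", "hours": 8.0},
    {"person": "E2", "policy_uuid": "p1", "status": "pending", "hours": 8.0},
]
paid, flags = review_leave(requests, {("E1", "p1"): 12.0, ("E2", "p1"): 40.0})
print(paid, flags)
```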

When the owner fills in a missing punch, write it with `record_time` per Step 2 of the SKILL.md: owner-stated times only, shown before they are written. The required parameters, along with the id and re-read traps, are in the `record_time` row of `../../../shared/connector-call-shapes.md`; this file does not repeat them.

Rates come from Gusto, never from the timesheet. A rate written on a paper timesheet is a note, not a record.

---

## Source: QuickBooks Payroll

Equal footing with Gusto, not a lesser path. Pull the employee roster, pay type and rate with its frequency, employment status, PTO policy balances, the pay schedule and frequency, and the last completed run for the prior-period comparison. The run detail carries per-employee gross pay, hours, and the source of those hours, so a timesheet-sourced entry is distinguishable from a manual one.

Rates come from the payroll record here too, never from the timesheet.

Three things to get right on this source:

- **Employment status and the active flag are separate fields.** Someone flagged active can still be not-on-payroll or on paid leave. Read both before including anyone.
- **One employee can carry many pay rates.** Most sit at zero hours. Total from the rates that have hours against them, not from the first rate returned.
- **The employee roster is paginated.** Read every page before totaling; a partial roster silently shorts whoever fell off the end.
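
A minimal sketch of all three, assuming cursor-style paging and straight-time pay with no overtime. `fetch_page`, the field names, and the `on_payroll` status value are hypothetical, not the QuickBooks Payroll API.

```python
from decimal import Decimal


def read_all_pages(fetch_page):
    """Assumption: fetch_page(cursor) returns (employees, next cursor or None)."""
    employees, cursor = [], None
    while True:
        items, cursor = fetch_page(cursor)
        employees.extend(items)
        if cursor is None:
            return employees


def include_without_review(emp: dict) -> bool:
    """Both fields must agree; anything else goes to the owner."""
    return emp["active"] and emp["status"] == "on_payroll"  # hypothetical value


def straight_time_gross(emp: dict) -> Decimal:
    """Sum only the rates that have hours against them."""
    return sum(
        (r["rate"] * r["hours"] for r in emp["rates"] if r["hours"] > 0),
        Decimal("0"),
    )


# Illustrative two-page roster.
pages = {
    None: ([{"id": "E1", "active": True, "status": "on_payroll", "rates": [
        {"rate": Decimal("20.00"), "hours": Decimal("0")},
        {"rate": Decimal("25.00"), "hours": Decimal("40")},
    ]}], "page2"),
    "page2": ([{"id": "E2", "active": True, "status": "paid_leave", "rates": []}], None),
}
roster = read_all_pages(lambda cursor: pages[cursor])
print(straight_time_gross(roster[0]))  # 1000.00
```

`Decimal` keeps currency arithmetic exact where binary floats would drift.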

---

## Source: spreadsheet upload

The fallback path, and a common one. Small crews run on paper, a shared sheet, or a photo of a whiteboard.

Accept any reasonable layout and map it. Expected columns, however they are named:

- Employee name or ID
- Date
- Time in, time out
- Break minutes, or a flag that breaks are already deducted
- Hours, if the sheet is already totaled
- Job, class, or cost code, if tracked
- Pay type: regular, PTO, holiday, unpaid
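
One way to do the mapping, as a minimal sketch. The alias lists and `map_columns` are hypothetical and would grow with the sheets owners actually send.

```python
# Assumption: these aliases are illustrative, not exhaustive.
ALIASES = {
    "person": {"employee", "name", "employee id"},
    "date": {"date", "day"},
    "in": {"time in", "clock in", "in"},
    "out": {"time out", "clock out", "out"},
    "break_min": {"break", "break minutes", "lunch"},
    "hours": {"hours", "total hours"},
    "job": {"job", "class", "cost code"},
    "pay_type": {"pay type", "type"},
}


def map_columns(headers: list):
    """Hypothetical helper: map headers to fields and list the ones to ask about."""
    mapped, ask = {}, []
    for header in headers:
        key = " ".join(header.lower().split())  # ignore case and extra spaces
        field = next((f for f, names in ALIASES.items() if key in names), None)
        if field is None or field in mapped.values():
            ask.append(header)  # unknown, or a second column for the same field
        else:
            mapped[header] = field
    return mapped, ask


mapped, ask = map_columns(["Name", "Date", "Clock  In", "Clock Out", "Job", "Class", "Notes"])
print(ask)  # ['Class', 'Notes']
```

Unknown and duplicate headers come back as questions, so no column gets dropped or overwritten silently.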

**Ask which convention the sheet uses for breaks.** A sheet that already nets out lunch, processed as though it doesn't, loses the break twice: with a 30-minute lunch, everyone is shorted half an hour a day. This one question prevents the most common upload error there is.
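
A minimal sketch of the arithmetic, assuming an 8.5-hour day with a 30-minute unpaid lunch. `paid_hours` is a hypothetical helper that refuses to run until the convention is confirmed.

```python
from typing import Optional


def paid_hours(sheet_hours: float, break_min: int,
               already_deducted: Optional[bool]) -> float:
    """Hypothetical helper: apply the unpaid break exactly once."""
    if already_deducted is None:
        raise ValueError("Ask the owner whether breaks are already deducted")
    return sheet_hours if already_deducted else sheet_hours - break_min / 60


print(paid_hours(8.5, 30, False))  # 8.0: raw hours, break taken out here
print(paid_hours(8.0, 30, True))   # 8.0: sheet already netted the break
print(paid_hours(8.0, 30, False))  # 7.5: the error, break taken out twice
```

Over a five-day week, that error costs each person 2.5 hours.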

If the sheet has both totals and punches, recompute from the punches. If it has only totals, use them and say so: the anomaly checks that depend on punch times will not run, and the owner should know which safety nets are off.
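
A minimal sketch of that precedence. `choose_hours`, the one-minute tolerance, and the wording of the notes are assumptions.

```python
from typing import Optional


def choose_hours(sheet_total: Optional[float], punch_hours: Optional[float]):
    """Hypothetical helper: prefer punches, and return notes for the owner."""
    if punch_hours is not None:
        notes = []
        # Assumption: a gap over one minute is worth mentioning.
        if sheet_total is not None and abs(sheet_total - punch_hours) > 1 / 60:
            notes.append(f"sheet says {sheet_total}, punches say {punch_hours}")
        return punch_hours, notes
    if sheet_total is not None:
        return sheet_total, ["totals only: punch-time checks did not run"]
    return None, ["no hours readable"]


print(choose_hours(40.0, 38.5))  # (38.5, ['sheet says 40.0, punches say 38.5'])
print(choose_hours(40.0, None))  # (40.0, ['totals only: punch-time checks did not run'])
```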

---

## Normalizing

Produce one row per person per day:

```
person | date | in | out | break_min | regular | ot | pto | holiday | job
```

Rules that keep this honest:

- A shift crossing midnight belongs to the day it started, unless the owner's policy says otherwise
- Overlapping entries for one person are never merged automatically — they are flagged
- A row with an in and no out gets hours recorded as unknown, not estimated
- Rounding follows the owner's stated policy; with no policy, do not round at all
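
The four rules can be sketched as follows, assuming naive local times (no daylight saving change mid-shift), shifts under 24 hours, breaks not yet deducted, and no rounding policy. `build_shift` and `find_overlaps` are hypothetical, and the regular and overtime split is left out.

```python
from datetime import date, datetime, time, timedelta
from typing import Optional


def build_shift(person: str, day: date, t_in: time,
                t_out: Optional[time], break_min: int) -> dict:
    """Hypothetical helper: one shift, dated by the day it started."""
    start = datetime.combine(day, t_in)
    if t_out is None:
        # No clock-out: hours are unknown, not estimated.
        return {"person": person, "date": day, "start": start, "end": None, "hours": None}
    end = datetime.combine(day, t_out)
    if end < start:
        end += timedelta(days=1)  # assumption: an earlier out time means past midnight
    hours = (end - start).total_seconds() / 3600 - break_min / 60  # no rounding
    return {"person": person, "date": day, "start": start, "end": end, "hours": hours}


def find_overlaps(shifts: list) -> list:
    """Hypothetical helper: return shifts that start before an earlier one ended."""
    flagged, latest_end = [], {}
    for shift in sorted(shifts, key=lambda s: s["start"]):
        previous = latest_end.get(shift["person"])
        if previous is not None and shift["start"] < previous:
            flagged.append(shift)  # flagged only, never merged
        if shift["end"] is not None and (previous is None or shift["end"] > previous):
            latest_end[shift["person"]] = shift["end"]
    return flagged


# Illustrative overnight shift: 10 PM to 6 AM with a 30-minute break.
night = build_shift("E1", date(2025, 3, 10), time(22, 0), time(6, 0), 30)
print(night["date"], night["hours"])  # 2025-03-10 7.5
```

Unknown hours are `None` rather than zero, so an open shift cannot pass for a day off.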

---

## Worked example

Okonkwo Mechanical, week ending 3/15, five on the crew.

- Gusto not connected. Ray uploaded a shared sheet with in and out times, breaks not deducted.
- Confirmed: breaks are 30 minutes unpaid, taken daily, not punched.
- Roster matched last period except one new apprentice, Dee, started Wednesday.
- One row for Marcus on 3/12 has a 6:40 AM in and no out.

Reported: 5 people, 214 hours readable, 1 shift with no clock-out (Marcus, Thursday), 1 new hire to confirm hours for (Dee, started 3/12).
