---
name: plan-payroll
description: Runs the payroll-confidence chain end to end — forecasts cash across the payroll window with cash-flow-snapshot, ranks and drafts overdue-invoice reminders with invoice-chase to close any gap, then assembles timesheets, flags every anomaly, and stages the run with payroll-prep. On Gusto the run is staged for the owner to submit; on QuickBooks Payroll, or with no payroll system, the last step is a validated run sheet the owner keys in. This chain never presses the payroll button. Builds on the ledger (MYOB, NetSuite, QuickBooks, Xero, or Zoho Books), with Gmail or M365, PayPal, Square, Stripe, and either Gusto or QuickBooks Payroll adding detail, and falls back to CSV and timesheet uploads. Use it whenever payroll is the worry, including "can I make payroll," "payroll is due Friday," "plan payroll," "will I have enough to pay the crew," or "I need to run payroll but money is tight." Accepts optional horizon and payroll-date arguments.
---

# Plan Payroll

Three skills in order: confirm payroll is covered, close the gap if it is not, then stage the run for the owner to submit.

Owners do not ask two separate questions here. "Can I make payroll" and "run payroll" are one worry, and splitting them across two sessions is how a run gets keyed in at 11pm without anyone checking the bank balance first.

Parse arguments:

- `--horizon` (default `30`) — forecast window in days: 30, 60, or 90
- `--payroll-date` (optional) — the date payroll runs; defaults to the next scheduled pay date
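A minimal sketch of those two arguments using Python's `argparse`. `parse_args` and `resolve_payroll_date` are hypothetical helper names.

```python
import argparse


def parse_args(argv):
    """Hypothetical parser for the two arguments listed above."""
    parser = argparse.ArgumentParser(prog="plan-payroll")
    # Only the three supported windows are accepted; anything else exits with an error.
    parser.add_argument("--horizon", type=int, choices=[30, 60, 90], default=30)
    parser.add_argument("--payroll-date", default=None)
    return parser.parse_args(argv)


def resolve_payroll_date(args, next_scheduled):
    """Hypothetical helper: use the given date, else the next scheduled pay date."""
    return args.payroll_date or next_scheduled
```

Leaving `--payroll-date` as `None` keeps the default out of the parser, since the next scheduled pay date has to come from the pay schedule.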

## Step 1 — Is payroll covered? (cash-flow-snapshot)

Invoke `cash-flow-snapshot`. It owns the forecast math, the confidence bands, and the CSV fallback — do not rebuild any of it here.

- **Goes in:** the horizon and the payroll date.
- **Comes out:** a 30/60/90-day forecast, named risk flags, a chat summary, and an XLSX.

Say the verdict in one line before anything else: covered, tight, or short by a named dollar amount on a named date.

**Gate: where the chain goes next.** If payroll is comfortably covered, ask whether to skip the collection step and go straight to the run. If there is a gap, present the amount and the date, then wait for an explicit "see what we can collect" before starting Step 2.

## Step 2 — Close the gap (invoice-chase)

Invoke `invoice-chase`. It owns the ranking, the tone matching, and the send path per invoice type.

- **Goes in:** the gap amount and the date it lands, from Step 1.
- **Comes out:** ranked overdue invoices with a drafted reminder each, PayPal-issued invoices queued as PayPal sends and the rest as mail drafts.

Tie the ranking back to Step 1: show what is projected to be collected inside the horizon, and whether enough of it lands in time to close the payroll gap. A reminder that pays in 45 days does nothing for a Friday run, so say that.
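The timing check can be sketched as a split on the gap date. It assumes each reminder carries an expected payment date and that money arriving on the gap date itself counts; `Reminder` and `gap_coverage` are hypothetical names.

```python
from dataclasses import dataclass
from datetime import date


@dataclass
class Reminder:  # hypothetical shape, not the invoice-chase output format
    customer: str
    amount: int  # whole USD
    expected_pay_date: date


def gap_coverage(reminders, gap, gap_date):
    """Report which reminders help this payroll and how much gap is left."""
    # Assumption: payment on the gap date itself arrives in time.
    in_time = [r for r in reminders if r.expected_pay_date <= gap_date]
    too_late = [r for r in reminders if r.expected_pay_date > gap_date]
    projected = sum(r.amount for r in in_time)
    return {
        "in_time": [r.customer for r in in_time],
        "too_late": [r.customer for r in too_late],
        "projected": projected,
        "remaining_gap": max(gap - projected, 0),
    }
```

Returning `too_late` by name, rather than dropping those invoices, gives the chain what it needs to tell the owner which reminders will not help this run.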

**Gate: nothing sends without approval.** Every reminder stays a draft until the owner says to send it, either one reminder at a time or as a batch the owner names.
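A small sketch of the approval gate, assuming each draft has an identifier the owner can name. The `id` key and `split_by_approval` are hypothetical; the function only partitions drafts and sends nothing.

```python
def split_by_approval(drafts, approved_ids):
    """Hypothetical gate: return (release, held). Only named drafts are released."""
    approved = set(approved_ids)
    # Assumption: each draft is a dict with an "id" key.
    release = [d for d in drafts if d["id"] in approved]
    held = [d for d in drafts if d["id"] not in approved]
    return release, held
```

A single reminder is a one-item list and a named batch is a longer one. With no approvals, everything stays held.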

## Step 3 — Stage the run (payroll-prep)

Invoke `payroll-prep`. It owns the period setup, the hour totals, the anomaly checks, and the books sync.

- **Goes in:** the pay period, the roster, and the cash verdict from Step 1.
- **Comes out:** a run sheet person by person, every anomaly flagged against the person it belongs to, totals, and the cash needed on the pay date.

Carry Step 1 forward instead of recomputing it. When `payroll-prep` reports whether the run clears, it uses the forecast this chain already produced, plus anything Step 2 is expected to collect.
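The carry-forward amounts to one comparison over numbers the chain already has. `run_clears` and its return strings are hypothetical.

```python
def run_clears(step1_cash, step2_projected, cash_needed):
    """Hypothetical check. All inputs are passed in; nothing is re-forecast here."""
    if step1_cash >= cash_needed:
        return "clears"
    # The Step 1 forecast plus anything Step 2 is expected to collect.
    with_collections = step1_cash + step2_projected
    if with_collections >= cash_needed:
        # Projected money is labeled as projected, never reported as landed.
        return "clears only if projected collections land"
    return f"short USD {cash_needed - with_collections:,} even with projected collections"
```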

**Gate: the flags, one at a time.** `payroll-prep` walks each anomaly separately. Do not collapse them into a single "looks good?" prompt, because each one is a person's pay.
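As a sketch, the review is a loop with one owner prompt per flag. `review_flags` and the `ask_owner` callback are hypothetical, and treating a `None` answer as "left open" is an assumption.

```python
def review_flags(flags, ask_owner):
    """Hypothetical review loop: one decision per (person, issue) pair."""
    decisions, still_open = {}, []
    for person, issue in flags:
        answer = ask_owner(person, issue)  # one prompt per flag, never batched
        if answer is None:
            # Assumption: None means the owner deferred, so the flag stays open.
            still_open.append((person, issue))
        else:
            decisions[(person, issue)] = answer
    return decisions, still_open
```

Keying on the pair means one person with two issues gets two separate decisions.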

**Gate: the run itself.** The outcome depends on the payroll source, and on every path **the owner submits it.**

- **Gusto connected:** the run is staged in Gusto (`payroll-prep` writes the approved inputs with `update_payroll`; `run_payroll` is never called). Staging holds only when the source actually returned a roster and a schedule. If a connected source reports employees but delivers none, `payroll-prep` stops the staging path and the chain ends on the run sheet, stated plainly. If Gusto reports blockers, the chain also ends on the run sheet, which inherits the blocker list from `payroll-prep`.
- **QuickBooks Payroll connected:** the connector has reads but no run-staging write, so the outcome is the validated run sheet the owner keys in. That is what the connector holds today, not a lesser path.
- **Neither connected:** the deliverable is a validated run sheet for manual entry, and that is a complete outcome, not a degraded one.
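The path selection above can be sketched as a single condition. The source labels, the return values, and `choose_outcome` are hypothetical; in practice `payroll-prep` makes this call.

```python
def choose_outcome(payroll_source, roster, schedule, blockers):
    """Hypothetical selector. Neither outcome submits payroll; the owner does that."""
    # Assumption: payroll_source is "gusto", "quickbooks_payroll", or None.
    can_stage = (
        payroll_source == "gusto"
        and bool(roster)      # the source actually delivered employees
        and bool(schedule)    # and a pay schedule
        and not blockers      # and reported nothing blocking the run
    )
    if can_stage:
        return {"outcome": "staged_in_gusto", "blockers": []}
    # Every other case ends on the run sheet, which carries any blockers forward.
    return {"outcome": "run_sheet", "blockers": list(blockers)}
```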

## Step 4 — Close the loop

One recap, in this order: the cash verdict, what was sent and to whom, the projected position if the reminders convert, and the staged run — headcount, total hours, total gross, cash leaving the account, pay date, and any flags left open.

Ray Okonkwo sees it in four lines:

- Cash short USD 4,200 on the 15th.
- Three reminders sent, covering USD 6,800.
- Two likely inside the window.
- Run staged for 9 people at USD 18,340, with one missing punch still open on Marcus.
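A sketch of the recap order as code, one line per item. The `recap` function, the keys on `run`, and the exact wording are assumptions for illustration.

```python
def recap(verdict, sent, projected_position, run):
    """Hypothetical recap: verdict, sends, projected position, then the run."""
    # Assumption: sent is a list of (customer, amount) pairs in whole USD.
    total = sum(amount for _, amount in sent)
    names = ", ".join(name for name, _ in sent) or "nobody"
    # Assumption: these keys on `run` are illustrative names.
    flags = "; ".join(run["open_flags"]) or "none"
    return [
        f"Cash: {verdict}",
        f"Sent: {len(sent)} reminders (USD {total:,}) to {names}",
        f"Projected position if reminders convert: USD {projected_position:,}",
        f"Run: {run['headcount']} people, {run['hours']} hours, "
        f"gross USD {run['gross']:,}, cash out USD {run['cash_out']:,} "
        f"on {run['pay_date']}, open flags: {flags}",
    ]
```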

## Output

**Deliver the Step 4 recap per the owner's stored output preference — never default to a markdown file.** Check the `## Business context` block's `Output preference` (shared style guide rule, `../../shared/artifact-style.md`):

- **Visual artifact (the default):** render the recap as an HTML page in the house style — the cash verdict as the lead stat tile, the reminders sent and their projected collections in tabular-nums, and the staged run's totals with a pill on any flag left open. Projected cash is labeled projected.
- **docx / md / notion / canva preference:** deliver the same content in that form: a DOCX or markdown file, a Notion page created via the connector (named destination, never overwriting), or a Canva Doc created via the Canva connector (a new design each run, named with the date; tables become lists). If Notion or Canva is not connected, fall back to the visual artifact and tell the owner why.
- **Best for skill:** use the visual artifact — this output is one screen that answers "can I make payroll".
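These rules reduce to a short lookup, sketched here. The lowercase preference strings, the `"visual"` label, and `resolve_output` are assumptions rather than values defined by the style guide.

```python
def resolve_output(preference, connected):
    """Hypothetical resolver: return (format, note to tell the owner or None)."""
    pref = (preference or "").strip().lower()
    # Notion and Canva need their connector; without it, fall back and say why.
    if pref in ("notion", "canva") and pref not in connected:
        return "visual", f"{pref} is not connected"
    if pref in ("docx", "md", "notion", "canva"):
        return pref, None
    # No preference, "visual", or "best for skill" all resolve to the visual artifact.
    return "visual", None
```

Markdown is only ever returned when the owner asked for it.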

## Connector failures

- **No ledger reachable** (MYOB, NetSuite, QuickBooks, Xero, or Zoho Books, whichever the owner uses): stop and say so by category. The forecast is the foundation of the chain.
- **A payment connector or the mail connector (Gmail or M365) fails:** name it and continue with the rest.
- **The payroll system fails:** fall back to the run sheet path rather than aborting; the owner still gets a payroll they can run.
- **The run cannot be staged or synced into the books** (blockers, missing write access): say so in the Step 4 recap and deliver the run sheet plus the journal-entry summary for the bookkeeper to key in. `payroll-prep`'s blocker check decides which path applies.
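A minimal sketch of how the ledger, payment, mail, and payroll failures differ in severity. The connector keys, action labels, and `handle_failures` are hypothetical, and the staging and books-sync case is left to `payroll-prep`.

```python
# Assumption: these lowercase keys stand in for the real connector names.
LEDGERS = {"myob", "netsuite", "quickbooks", "xero", "zoho_books"}
PAYROLL = {"gusto", "quickbooks_payroll"}


def handle_failures(reachable, failed):
    """Hypothetical triage: return (action, notes for the owner)."""
    # If no ledger is reachable, stop: the forecast is the foundation of the chain.
    if not LEDGERS & set(reachable):
        return "stop", ["no ledger reachable"]
    action, notes = "continue", []
    for name in sorted(failed):
        if name in PAYROLL:
            action = "run_sheet"  # fall back instead of aborting
            notes.append(f"{name} failed; using the run sheet path")
        else:
            notes.append(f"{name} failed; continuing without it")
    return action, notes
```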

## What not to do

- **Do not submit payroll.** The chain stages; the owner submits. This holds even when the owner asks it to go ahead.
- **Do not send a reminder without approval.** Drafts until told otherwise.
- **Do not skip Step 1 because the owner asked to "just run payroll."** The cash check takes thirty seconds, and it is the reason this chain exists.
- **Do not recompute the forecast inside Step 3.** One set of cash numbers, from one place.
- **Do not batch the anomaly review.** One decision per person per issue.
- **Do not treat a missing payroll connector as a blocker.** The run sheet is a designed path. Check for QuickBooks Payroll before concluding there is no payroll source; a business on QuickBooks often has it without having Gusto.
- **Do not promise collected cash as if it landed.** Projected is projected; label it.
- **Do not reproduce anyone's SSN, date of birth, home address, or bank number** anywhere in the chain's outputs (`../../shared/personal-data.md`).
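One way to honor the personal-data rule is an allowlist, sketched here. The field names and `safe_row` are hypothetical, and the shared personal-data file remains the rule that applies.

```python
# Assumption: illustrative field names for a run-sheet row.
ALLOWED_FIELDS = ("name", "hours", "gross", "flags")


def safe_row(employee):
    """Hypothetical filter: copy only allowlisted fields into an output row."""
    return {key: employee[key] for key in ALLOWED_FIELDS if key in employee}
```

An allowlist drops any field it does not recognize, so a sensitive field with an unexpected name is left out by default.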

## After the chain

Payroll is covered, the reminders are out, and the run is staged for the owner to submit. The natural next step is "pay the bills" — `/pay-the-bills` handles the vendor side with the same cash picture on screen. Also nearby: "cash forecast" (`cash-flow-snapshot`) to watch the position as the reminders convert, and "close the month" (`/close-month`) when the period wraps. Offer at most three, and skip any offer the owner already declined this session.

## Using a tool that isn't listed

The connectors named in this skill are the tested paths, not a wall. If the owner wants this flow to use a tool that isn't connected or listed, offer `build-connector` — it checks the connector directory first and connects through Zapier otherwise, never hand-building against a raw API. Once the connection exists, the tool joins this skill like any other optional connector, under the same approval gates.
