# Discovery Extraction

Discovery arrives in whatever form the owner could capture between jobs. Every form covered here is a normal input, not a degraded one.

The output of this step is always the same structure, regardless of what came in:

```
Customer:      <who, and who signs>
Wants:         <the job, in their words>
Scope, clear:  <what is definitely in>
Scope, fuzzy:  <what is implied but not stated>
Constraints:   <access, timing, code, site conditions>
Out of scope:  <anything explicitly excluded>
Dates:         <deadlines, start windows>
Budget signal: <anything said about money>
Gaps:          <what is missing and would change the price>
```

The Gaps line is the one that protects the owner. Everything else describes the job; that line describes what could go wrong.
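
One way to keep the structure fixed is to render all nine lines every time, even when the input covered only a few of them. A minimal sketch, assuming extracted values arrive as a dictionary; the key names, `render_discovery`, and the `(not stated)` marker are hypothetical.

```python
# Hypothetical keys, paired with the labels from the template.
FIELDS = [
    ("customer", "Customer"),
    ("wants", "Wants"),
    ("scope_clear", "Scope, clear"),
    ("scope_fuzzy", "Scope, fuzzy"),
    ("constraints", "Constraints"),
    ("out_of_scope", "Out of scope"),
    ("dates", "Dates"),
    ("budget_signal", "Budget signal"),
    ("gaps", "Gaps"),
]


def render_discovery(found: dict[str, str]) -> str:
    """Return all nine lines, marking any field the input did not cover."""
    lines = []
    for key, label in FIELDS:
        # A missing or blank value is shown as missing instead of being dropped.
        value = found.get(key, "").strip() or "(not stated)"
        lines.append((label + ":").ljust(15) + value)
    return "\n".join(lines)
```

A field marked `(not stated)` is a candidate for the Gaps line whenever the missing answer would change the price.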

---

## Call and meeting transcripts

The richest input. Read the whole thing: the useful details are usually in the middle, not the summary.

**Know Zoom's limits, so a missing transcript is not mistaken for an empty call.** Access is read-only and reaches only meetings the owner hosted or attended. A recordings list covers a one-month range per request, so older history needs a second request for the earlier range. When a meeting is not reachable, say which one and ask the owner for the recording or their notes. Never build a proposal on a call you could not read.
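
To cover a longer history, split the date range into pieces that each fit the one-month limit. A minimal sketch, assuming that splitting on calendar-month boundaries satisfies the limit; `month_windows` is a hypothetical helper, not part of any Zoom interface.

```python
import calendar
from datetime import date, timedelta


def month_windows(start: date, end: date) -> list[tuple[date, date]]:
    """Split start..end (inclusive) into windows of at most one calendar month."""
    windows = []
    cursor = start
    while cursor <= end:
        # Assumption: a window that stays inside one calendar month is accepted.
        last_day = calendar.monthrange(cursor.year, cursor.month)[1]
        window_end = min(cursor.replace(day=last_day), end)
        windows.append((cursor, window_end))
        cursor = window_end + timedelta(days=1)
    return windows
```

A range from January 20 to March 5 becomes three windows, so three requests. A meeting should only be reported as unreachable after every window has been checked.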

Look for:

- **Direct quotes about what they want.** Use their words in the proposal. Customers recognize their own phrasing and it signals they were heard.
- **Constraints mentioned in passing.** "We can only get in after 6" is a cost driver that never appears in a scope list.
- **Who actually decides.** "I'll need to run it by the board" changes the timeline and the follow-up.
- **Budget signals.** "Last time we paid around 8" is the most valuable sentence in the transcript.
- **Complaints about their last vendor.** These are what the proposal should quietly address.

---

## Voice memos

Recorded in a truck, often mid-thought, often with detail nobody would write down.

Treat interruptions and self-corrections as real information. If the owner says "call it four units, no, five, there's one on the back roof," the answer is five, and the fact that they nearly missed it means the back roof deserves a note.

If the audio is unclear on a number, do not guess it. Flag it: "couldn't make out the tonnage at 0:47, confirm before this goes out."

---

## Photos

Photos are excellent for some things and worthless for others. Being honest about which is which keeps the owner out of trouble.

**Photos can establish:** equipment make and model from a nameplate, visible condition and apparent age, access constraints, obvious obstructions, approximate layout, and what is already installed.

**Photos cannot establish:** dimensions without a reference object, what is behind or above anything, condition of concealed components, code compliance, or capacity.

Never derive a quantity from a photo unless something of known size is in frame. Estimated square footage from a photo is the single most common way a job goes underwater.
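
When a reference object is in frame, the estimate is a simple proportion. A minimal sketch, assuming the reference and the target lie in the same plane and the photo was taken roughly square-on; `length_from_photo` and the numbers in the example are hypothetical.

```python
from typing import Optional


def length_from_photo(
    target_px: float,
    ref_px: Optional[float],
    ref_inches: Optional[float],
) -> Optional[float]:
    """Estimate a length in inches, or return None when there is no reference."""
    if not ref_px or not ref_inches:
        return None  # no object of known size: record a gap instead
    # Assumption: same plane and a square-on shot, so one scale applies to both.
    return target_px * ref_inches / ref_px


# Hypothetical: a 36-inch door spans 120 px and the wall spans 480 px.
print(length_from_photo(480, 120, 36))  # 144.0
```

Even then the result is an estimate to confirm. Errors compound in area: overestimating both length and width by 10% overstates the square footage by 21%.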

State what each photo contributed and what it left open:

```
Photo 3 shows a Carrier 48TC rooftop unit, nameplate legible, visible rust at
the base pan. Age not determinable from the plate. Roof access appears to be
ladder-only. Confirm, because a crane changes the number materially.
```

---

## Drawings and plan sheets

Read the title block first: revision, date, scale, and whether it is issued for construction or preliminary. A quote against a superseded revision is a quote against the wrong job.

Take quantities from schedules and legends rather than measuring the drawing. If a schedule is absent and quantities must be counted, say so and state the count as an assumption.

Note anything marked "by others" or "NIC" (not in contract). That is a scope boundary, and it belongs in the not-included section verbatim.
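
If the sheet notes are available as text, a first pass can pull these lines out unchanged. A minimal sketch, assuming one note per string; `boundary_notes` is hypothetical, and accepting the dotted spelling "N.I.C." is an assumption.

```python
import re

# "by others" in any case; "NIC" in capitals, with optional dots (assumed variant).
# Word boundaries keep words such as TECHNICAL from matching.
BOUNDARY = re.compile(r"\b(?:(?i:by others)|N\.?I\.?C)\b")


def boundary_notes(notes: list[str]) -> list[str]:
    """Return the notes that mark a scope boundary, with wording untouched."""
    return [note for note in notes if BOUNDARY.search(note)]
```

The notes come back exactly as written, so they can go into the not-included section as is. A pattern match only finds these two markers, so it supplements reading the sheet and does not replace it.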

---

## RFPs, RFQs, and solicitations

These are compliance documents before they are pricing documents. A perfect price on a non-compliant response loses.

Extract in this order:

1. **Submission mechanics:** deadline, format, page limits, delivery method. Miss any of these and nothing else matters.
2. **Mandatory qualifications:** licenses, bonding, insurance limits, certifications, past-performance minimums.
3. **The actual scope of work.**
4. **Evaluation criteria and their weights:** these tell you what the response should emphasize.
5. **Terms that carry cost:** liquidated damages, retainage, payment timing, warranty length, prevailing wage.

**Run a go/no-go before writing anything.** If the owner cannot meet a mandatory qualification, say so immediately. Writing a full response to an RFP they are disqualified from is a wasted evening, and small-business owners do not have spare evenings.

```
Go/no-go: This requires a USD 2M umbrella policy and you carry USD 1M. That's
disqualifying unless you can bind additional coverage before the 8th.
Worth checking before I write the rest?
```
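
The check itself is a comparison of each mandatory minimum against what the owner holds. A minimal sketch, assuming the qualifications can be expressed as numeric minimums; `go_no_go` and the key names are hypothetical.

```python
def go_no_go(required: dict[str, int], held: dict[str, int]) -> list[str]:
    """Return one message per blocker; an empty list means go."""
    blockers = []
    for item, minimum in required.items():
        have = held.get(item)
        if have is None:
            # Unknown is not treated as met: the owner has to confirm it.
            blockers.append(f"{item}: not confirmed, ask the owner")
        elif have < minimum:
            blockers.append(f"{item}: requires {minimum:,}, owner has {have:,}")
    return blockers


# Hypothetical key, using the figures from the umbrella policy example.
print(go_no_go({"umbrella_usd": 2_000_000}, {"umbrella_usd": 1_000_000}))
# ['umbrella_usd: requires 2,000,000, owner has 1,000,000']
```

Returning every blocker at once, instead of stopping at the first, lets the owner make the decision in a single exchange.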

---

## Scrappy notes

Sometimes it is four lines typed on a phone. That is enough to start, and it is better than the owner writing the proposal from scratch.

Extract what is there, then list what is missing as direct questions. Ask the smallest set that would make the price real:

```
Enough here to draft the shape of it. Three things I need before the number
means anything:
  - Square footage of the space
  - Is the existing ductwork staying?
  - Any deadline you know about?
```

Three questions, not a form. The owner is answering this on a phone.

---

## Handling the gaps

Every gap resolves in one of two ways, never a third:

**Ask,** when the answer materially changes the price and the owner can get it quickly.

**Assume, in writing,** when the job needs to move. The assumption goes in the proposal itself, in the customer-visible text:

```
This quote assumes roof access by existing ladder. If a crane or lift is
required, add USD 1,800.
```

That sentence has saved more margin than any pricing refinement. It converts a dispute into a pre-agreed line item.

**Never guess silently.** A number with an invisible assumption behind it is the mechanism by which a profitable job becomes a loss.
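
The two-way rule can be sketched as a function with no silent path. A minimal sketch, assuming every gap that is not asked about must carry written assumption text; `Gap`, its fields, and `resolve` are hypothetical.

```python
from dataclasses import dataclass


@dataclass
class Gap:
    """Hypothetical record for one missing piece of information."""
    question: str
    changes_price: bool
    quick_to_answer: bool
    assumption: str = ""  # customer-visible wording for the proposal


def resolve(gap: Gap) -> tuple[str, str]:
    """Return ("ask", question) or ("assume", text); refuse anything else."""
    if gap.changes_price and gap.quick_to_answer:
        return ("ask", gap.question)
    if not gap.assumption.strip():
        # No question and no written assumption would be a silent guess.
        raise ValueError(f"no written assumption for: {gap.question}")
    return ("assume", gap.assumption)
```

Raising an error is deliberate: a draft that stops is cheaper than a price with a hidden assumption in it.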
