# Gotchas

Failure modes that lose money or lose the job. Proposals are binding documents, so every mistake here has a dollar value attached.

---

## Gotcha: a quantity estimated from a photo

**Why it matters:** This is the classic way a job goes underwater. A photo without a reference object cannot establish dimensions, and a square-footage guess that is 30% low turns a profitable job into a loss the owner cannot renegotiate.
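
A rough sketch of the arithmetic, assuming cost scales linearly with area and the price is fixed at signing. The symbols are introduced here for illustration: $A$ is the true area, $c$ the cost per square foot, $m$ the gross margin the owner planned for, and $P$ the price built on a guess of $0.7A$.

$$
P = \frac{0.7\,cA}{1 - m},
\qquad
m_{\text{actual}} = 1 - \frac{cA}{P} = 1 - \frac{1 - m}{0.7}
$$

Under those assumptions the actual margin is negative whenever $m < 0.30$. A hypothetical job planned at 25% lands at $1 - 0.75/0.7 \approx -7.1\%$.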

### Bad

```
Approximately 4,200 sq ft based on the photos.
```

### Good

```
Square footage not determinable from the photos — nothing in frame for scale.
Two options: give me the number, or I price it per-unit and add a line that
adjusts on field verification.
```

Photos establish make, model, condition, and access. They do not establish size.
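
The two options can be sketched as one rule: a total appears only when someone has confirmed the quantity. The function name, the line wording, the USD 3.25 rate, and the 6,000 sq ft figure are all hypothetical.

```python
from decimal import Decimal
from typing import Optional


def area_line(unit_price: Decimal, confirmed_sqft: Optional[int]) -> str:
    """Hypothetical helper: render an area-based line without guessing size."""
    if confirmed_sqft is None:
        # No confirmed quantity: quote per unit and defer the total.
        return f"USD {unit_price} per sq ft; total set on field verification"
    total = unit_price * confirmed_sqft
    return f"{confirmed_sqft:,} sq ft x USD {unit_price} = USD {total:,.2f}"


rate = Decimal("3.25")  # assumed rate, for illustration only
print(area_line(rate, None))
print(area_line(rate, 6000))  # 6,000 sq ft x USD 3.25 = USD 19,500.00
```

There is deliberately no parameter for an estimated size, so a photo guess has nowhere to go.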

---

## Gotcha: no "not included" section

**Why it matters:** Scope disputes are the single largest source of lost margin in service businesses, and every one of them starts with something nobody wrote down.

### Bad

Scope section only. The customer assumes ductwork is included. It isn't.

### Good

List explicitly what a reasonable customer might assume is covered but isn't. It costs three lines and heads off the argument before it starts.
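
One way to draft that list is as a difference: what customers tend to assume, minus what the scope covers. A minimal sketch, assuming the owner keeps a per-trade checklist of commonly assumed items; the function name and every item other than ductwork are hypothetical.

```python
def not_included(commonly_assumed: list[str], scope: list[str]) -> list[str]:
    """Hypothetical helper: return assumed items the scope does not list."""
    in_scope = {item.casefold() for item in scope}  # case-insensitive match
    return [item for item in commonly_assumed if item.casefold() not in in_scope]


# Assumed checklist and scope, for illustration only.
assumed = ["Ductwork", "Permits", "Disposal of old equipment"]
scope = ["Rooftop unit install", "Disposal of old equipment"]
print(not_included(assumed, scope))  # ['Ductwork', 'Permits']
```

Matching is on exact wording, so treat the result as a draft for the owner to review.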

---

## Gotcha: a silent assumption

**Why it matters:** An assumption the owner knows about but the customer never saw is not protection. It becomes the owner's problem the moment it turns out wrong.

### Bad

Price the job assuming ladder access. Mention it to the owner. Leave it out of the document.

### Good

```
This price assumes roof access by the existing ladder. If a crane or lift is
required, add USD 1,800.
```

Put the assumption in the customer-visible text and name its consequence. That converts a dispute into a pre-agreed change order.
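
A minimal sketch of that shape, assuming each assumption can be written as a condition, a trigger, and a price adder. The class and field names are hypothetical.

```python
from dataclasses import dataclass


@dataclass(frozen=True)
class Assumption:
    """Hypothetical record: no field has a default, so all three are required."""
    condition: str  # what the price assumes
    trigger: str    # what would break the assumption
    adder_usd: int  # what the customer pays if it breaks

    def customer_text(self) -> str:
        return (f"This price assumes {self.condition}. "
                f"If {self.trigger}, add USD {self.adder_usd:,}.")


roof = Assumption("roof access by the existing ladder",
                  "a crane or lift is required", 1800)
print(roof.customer_text())
```

Leaving out the adder raises a `TypeError`, so an assumption cannot be recorded without its consequence.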

---

## Gotcha: an invented rate

**Why it matters:** Labor rate is the owner's core economics. A plausible-looking number they don't catch either loses them the job or loses them money on it.

### Bad

```
Line 4 (Controls integration): USD 4,200
```

Derived from nothing.

### Good

```
Line 4 — Controls integration: $______

No comparable in your history, nothing in the rate card. Everything else is
priced. Give me a number and it's ready.
```

A blank is honest and takes the owner five seconds to fill. A fabricated number takes ten minutes to catch, if it gets caught at all.
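
The lookup can be sketched as a chain that ends in a blank rather than a fallback number. The function names and sample prices are hypothetical.

```python
def sourced_prices(item: str, rate_card: dict[str, int],
                   history: dict[str, int]) -> list[int]:
    """Hypothetical helper: return only prices that have a source."""
    # no source, so no number: the list stays empty
    return [source[item] for source in (history, rate_card) if item in source]


def render(item: str, prices: list[int]) -> str:
    amount = " / ".join(f"{price:,}" for price in prices) or "______"
    return f"{item}: USD {amount}"


# Sample data, for illustration only.
rate_card = {"Startup": 600}
history = {"Crane": 1800}
for name in ("Startup", "Crane", "Controls integration"):
    print(render(name, sourced_prices(name, rate_card, history)))
```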

---

## Gotcha: redesigning their template

**Why it matters:** A proposal that doesn't look like their other proposals gets rebuilt by hand, which is the exact work this skill exists to remove. Familiar beats better.

### Bad

Produce a cleaner, more modern layout than the owner's own.

### Good

Match their template exactly, including the parts that could be improved. Offer improvements separately, after the proposal is out the door.

---

## Gotcha: writing an RFP response the owner is disqualified from

**Why it matters:** A full RFP response is an evening of work. If a mandatory qualification can't be met, that evening is wasted, and small-business owners have no spare evenings.

### Bad

Write the whole response, then mention the insurance requirement at the end.

### Good

Go/no-go first, before drafting anything:

```
Go/no-go: requires a USD 2M umbrella; you carry USD 1M. Disqualifying unless you
can bind more before the 8th. Worth checking before I write the rest?
```
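
A minimal sketch of that check, assuming the mandatory items are dollar minimums already pulled out of the RFP. The function name and the `"bond"` entry are hypothetical; licenses, certifications, and deadlines would need their own checks.

```python
def blockers(required: dict[str, int], held: dict[str, int]) -> list[str]:
    """Hypothetical helper: list mandatory minimums the owner may not meet."""
    found = []
    for name, minimum in required.items():
        if name not in held:
            # Unknown is a blocker too: ask the owner instead of assuming.
            found.append(f"{name}: requires USD {minimum:,}, nothing on file")
        elif held[name] < minimum:
            found.append(
                f"{name}: requires USD {minimum:,}, you carry USD {held[name]:,}")
    return found


required = {"umbrella": 2_000_000, "bond": 50_000}  # bond is an assumed example
held = {"umbrella": 1_000_000}
for line in blockers(required, held):
    print(line)
```

Drafting starts only when the list is empty or the owner has a way to clear each item.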

---

## Gotcha: burying the risk in the customer document

**Why it matters:** The owner needs the honest read; the customer needs the proposal. Mixing them either alarms the customer or hides the risk from the owner.

### Bad

Fold a softened version of the risk into the proposal's assumptions section and say nothing to the owner directly.

### Good

Keep the two separate. The proposal states assumptions in neutral, customer-appropriate language. The chat message to the owner says bluntly what actually worries you.

---

## Gotcha: sending without explicit approval

**Why it matters:** A priced proposal commits money, calendar, and reputation, and it cannot be recalled once the customer has read it.

### Bad

Route to DocuSign because the owner said the proposal looked good.

### Good

State what will happen (recipient, total, routing, what fires on acceptance) and wait for a yes on that specific action.
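
One way to model "a yes on that specific action" is to tie the approval to the exact details the owner saw. A sketch under that assumption; the class, the function, and the sample values are hypothetical, and nothing here calls DocuSign.

```python
from dataclasses import dataclass, replace
from typing import Optional


@dataclass(frozen=True)
class SendAction:
    """Hypothetical record of what the owner is asked to approve."""
    recipient: str
    total_usd: int
    routing: str
    on_acceptance: str


def may_send(pending: SendAction, approved: Optional[SendAction]) -> bool:
    # Dataclass equality compares every field, so any change voids the approval.
    return approved is not None and approved == pending


# Sample values, for illustration only.
action = SendAction("customer@example.com", 12_000, "DocuSign", "deposit invoice")
print(may_send(action, None))                               # False
print(may_send(action, action))                             # True
print(may_send(replace(action, total_usd=12_500), action))  # False
```

"Looks good" corresponds to the `None` case: it is feedback on the draft, not approval of a send.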

---

## Gotcha: not recording the outcome

**Why it matters:** Won proposals are tomorrow's comparables. Lost ones are more valuable still, and nothing else in the plugin captures them.

### Bad

Send it and move on.

### Good

Record won, lost, or no response, with the final price and the reason when it's known:

```
Ridgeline — lost. USD 18,650. Dana said a competitor came in at USD 16,000.
Our per-unit was USD 3,550; theirs implies about USD 3,050.
```

That short record makes every future quote in this category sharper, and the owner would likely never have written it down themselves.
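
The implied per-unit figure in the Ridgeline record can be reproduced by scaling our per-unit price by the ratio of the two totals. This is a sketch that assumes the competitor bid the same scope and splits its total across line items in the same proportions, neither of which the record confirms.

$$
3{,}550 \times \frac{16{,}000}{18{,}650} \approx 3{,}046 \approx 3{,}050 \text{ USD per unit}
$$

That puts the competing bid about 14% below ours. Treat the per-unit number as an inference, not as the competitor's rate.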

---

## Gotcha: a deposit weaker than their standard

**Why it matters:** Deposit terms are cash flow. A quiet drop from 50% to 25% on a material-heavy job can leave the owner financing the customer's equipment.

### Bad

Use a reasonable-sounding deposit without checking what the owner normally asks for.

### Good

Pull terms from past proposals, and flag any softening:

```
Your usual deposit is 50%. I put 40% here since it's a repeat-adjacent
customer. Change it if you'd rather not.
```
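
A minimal sketch of the check, assuming the owner's standard is the most common deposit in past proposals and that materials are paid for before the next customer payment arrives. The function name, the job total, the materials cost, and the history are hypothetical.

```python
from statistics import mode
from typing import Optional


def deposit_flag(past_pcts: list[int], proposed_pct: int,
                 total_usd: int, materials_usd: int) -> Optional[str]:
    """Hypothetical helper: describe a softened deposit, or return None."""
    standard = mode(past_pcts)  # assumption: most common value is the standard
    if proposed_pct >= standard:
        return None
    deposit = total_usd * proposed_pct / 100
    # Materials the deposit does not cover come out of the owner's cash.
    floated = max(0.0, materials_usd - deposit)
    return (f"Usual deposit is {standard}%, this one is {proposed_pct}%. "
            f"You would float USD {floated:,.0f} in materials.")


# Assumed job: USD 20,000 total, USD 9,000 of it materials.
print(deposit_flag([50, 50, 40, 50], 25, 20_000, 9_000))
```

On this hypothetical job, 50% brings in USD 10,000 and covers the materials, while 25% brings in USD 5,000 and leaves the owner carrying USD 4,000.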
