# Output Template

The owner checks two things before sending: the price and the scope. Structure the review around those two, then get out of the way.

---

## Structure

```
## Proposal — <customer>, <job in four words>

**<total>** · <one line on how it was priced>

Based on: <the comparables used, with dates and amounts>

### Open assumptions

- <assumption> — <what happens if it's wrong, in dollars>

### Worth knowing before you send

- <risk, in plain terms>

<DOCX and PDF attached.>

<Send question.>
```

The message itself is for the owner alone; only the attached DOCX and PDF go to the customer. The customer never sees the risk section.
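
One way to enforce that split is to build the customer document from an allowlist of fields. This is a minimal sketch: the `Proposal` record, its field names, and `customer_view` are hypothetical, and it assumes open assumptions are restated to the customer while comparables and risks stay with the owner.

```python
from dataclasses import dataclass, field


@dataclass
class Proposal:
    """Hypothetical record; field names mirror the template sections."""
    customer: str
    total_usd: int
    comparables: list = field(default_factory=list)  # owner only
    assumptions: list = field(default_factory=list)
    risks: list = field(default_factory=list)        # owner only


# Assumption: these are the only fields the customer document may draw on.
CUSTOMER_FIELDS = ("customer", "total_usd", "assumptions")


def customer_view(proposal):
    """Return only the allowlisted fields, for building the DOCX and PDF."""
    return {name: getattr(proposal, name) for name in CUSTOMER_FIELDS}


draft = Proposal(
    customer="Ridgeline Property Group",
    total_usd=18_650,
    comparables=["Fairmount Commercial, Mar 2026"],
    assumptions=["Roof access by existing ladder"],
    risks=["Lower-roof unit may need a lift"],
)
print(sorted(customer_view(draft)))  # ['assumptions', 'customer', 'total_usd']
```

With an allowlist, any field added later stays private until someone chooses to expose it.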

---

## Worked example

```
## Proposal — Ridgeline Property Group, 5 rooftop units

**USD 18,650** · Priced from your Fairmount job, adjusted for the extra unit
and the lower-roof access.

Based on: Fairmount Commercial, Mar 2026 — 4 units, same scope, USD 14,200
          (USD 3,550/unit). Corwin & Bay, Nov 2025 — 6 units, USD 21,300
          (USD 3,550/unit). Your per-unit number has been steady.

### Open assumptions

- Roof access by existing ladder. If a crane is needed, add USD 1,800.
  This one is stated in the proposal, so it's a change order rather than
  an argument.
- Existing electrical is adequate. Quoted separately if inspection says no.

### Worth knowing before you send

- The lower-roof unit is the risk on this job. Photo 3 shows ladder access
  only and I couldn't see the parapet height. If it needs a lift, the USD 900
  allowance won't cover it.
- Dana mentioned "we paid around 8 last time" on the call. That was for two
  units (about USD 4,000 each), so USD 18,650 for five (USD 3,730 each) is
  consistent. Say that plainly in your cover note, because the headline
  number is more than double what she remembers.
- Your usual deposit is 50%. I put 40% here because this is close to a
  repeat customer. Change it back if you'd rather keep 50%.

Proposal-Ridgeline-2026-07-27.docx and .pdf attached.

Send to Dana for signature via DocuSign, or do you want to change anything first?
```

The second risk bullet is the kind of thing that wins jobs. It came from the transcript, not from the pricing, and no template would have surfaced it.
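
The figures in the worked example can be checked in a few lines. This sketch assumes the USD 900 allowance is the whole lower-roof adjustment and that "around 8" means USD 8,000; the variable names are hypothetical.

```python
# (units, total in USD) for Fairmount Commercial and Corwin & Bay.
comparables = [(4, 14_200), (6, 21_300)]

# Pooled per-unit price: total dollars over total units.
per_unit = sum(usd for _, usd in comparables) / sum(n for n, _ in comparables)

units = 5
access_allowance = 900  # Assumption: the only adjustment beyond unit count.
quote = units * per_unit + access_allowance

remembered_total = 8_000  # Assumption: "around 8" read as USD 8,000.
remembered_units = 2

print(f"{per_unit:,.0f}")                             # 3,550
print(f"{quote:,.0f}")                                # 18,650
print(f"{quote / units:,.0f}")                        # 3,730
print(f"{remembered_total / remembered_units:,.0f}")  # 4,000
print(f"{quote / remembered_total:.2f}")              # 2.33
```

On those assumptions the quote is lower per unit than what Dana remembers, even though the headline is about 2.3 times larger.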

---

## When a price line is open

Show the proposal as complete except for the gap, and make the question trivial to answer:

```
## Proposal — Corwin & Bay, controls upgrade

**USD 12,400 + controls integration** · Everything priced except one line.

Line 4 — Controls integration: $______

No comparable in your history and nothing in the rate card. Give me a number
and this is ready to go. Everything else is built.
```
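
The headline in that example sums the priced lines and names the open one. A minimal sketch, assuming a hypothetical `headline` helper that marks an open line with `None`, and collapsing the priced lines into a single placeholder entry because the example gives only their total:

```python
def headline(lines):
    """Build the headline from (label, usd) pairs; usd is None when open."""
    subtotal = sum(usd for _, usd in lines if usd is not None)
    open_labels = [label.lower() for label, usd in lines if usd is None]
    # Open lines are named after the subtotal so the gap stays visible.
    return " + ".join([f"USD {subtotal:,}", *open_labels])


lines = [
    ("All priced lines", 12_400),  # Hypothetical placeholder for the subtotal.
    ("Controls integration", None),
]
print(headline(lines))  # USD 12,400 + controls integration
```

`None` keeps an unpriced line distinct from a line priced at zero, so the subtotal is never presented as the full price.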

---

## For an RFP response

Compliance leads, because a perfect price on a non-compliant submission loses:

```
## RFP response — Marion County, HVAC maintenance, RFP 26-114

**USD 84,000/yr** · 3-year term, priced from your commercial service contracts.

### Compliance check

✓ USD 2M umbrella — bound Jul 12
✓ CCB license current
✓ 3 references, all commercial, all over 2 years
⚠ Prevailing wage applies. I priced at the current rate sheet, which is
  about 22% over your standard labor. Confirm that's right.

Due Aug 8, 2 pm, submitted via county portal. Page limit 15; we're at 12.

### Worth knowing before you send

- Liquidated damages are USD 500/day past the response window on emergency
  calls. That's aggressive for a maintenance contract and it's the main
  reason to walk if you're not confident on staffing.
```
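
The liquidated damages risk is easier to judge in dollars against the contract value. A rough sketch, assuming a flat USD 84,000 per year with no escalation, no cap on damages, and a hypothetical count of late days:

```python
ANNUAL_USD = 84_000
TERM_YEARS = 3
DAMAGES_PER_DAY_USD = 500


def damages_exposure(late_days):
    """Return (dollars owed, share of one year's revenue). Assumes no cap."""
    owed = late_days * DAMAGES_PER_DAY_USD
    return owed, owed / ANNUAL_USD


term_value = ANNUAL_USD * TERM_YEARS  # Assumption: no annual escalation.
owed, share = damages_exposure(10)    # Hypothetical: 10 late days in a year.

print(f"{term_value:,}")          # 252,000
print(f"{owed:,} ({share:.1%})")  # 5,000 (6.0%)
```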

---

## Rules

**Lead with the number.** It is what the owner opens the message to see.

**Always show the comparables.** They are the difference between a price the owner can approve in ten seconds and one they rebuild from scratch.

**Keep the risk section honest and separate.** It never appears in the customer document. Softening it to be encouraging removes the only reason it exists.

**One send question at the end.** Ask a single yes-or-change question, not a checklist of options.

**Never send without an explicit yes.** A priced document commits the owner's money, calendar, and reputation.
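
The last rule can be sketched as a gate that defaults to not sending. The `may_send` helper and its list of accepted replies are hypothetical, and it assumes an open price line also blocks the send.

```python
# Hypothetical list; any reply not on it counts as "not yet".
EXPLICIT_YES = {"yes", "send it", "yes, send it"}


def may_send(owner_reply, open_price_lines=0):
    """True only for an unqualified yes on a fully priced proposal."""
    if open_price_lines > 0:  # Assumption: a price gap blocks the send.
        return False
    # Ignore case, surrounding whitespace, and trailing "." or "!".
    normalized = owner_reply.strip().lower().rstrip(".!")
    return normalized in EXPLICIT_YES


print(may_send("Yes, send it."))                # True
print(may_send("Yes, but change the deposit"))  # False
print(may_send("Looks good"))                   # False
```

Matching the whole reply matters: "yes, but change the deposit" contains a yes and is still a change request.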
