# Pricing Method

Price from what this owner has actually charged. Not from a general estimate, not from an industry average, and never from a plausible-sounding number.

The owner can sanity-check a price in ten seconds if they can see what it was based on. They cannot check a number that appeared from nowhere, so they rebuild the whole quote by hand, which is the work this skill is supposed to remove.

---

## The method

**1. Find comparable jobs.**

Pull past invoices and proposals for similar work:

- Invoices with line detail from the connected ledger (MYOB, NetSuite, QuickBooks, Xero, or Zoho Books): these show what was actually billed, which is what makes them comparable
- Charge history by customer from a payments connector (PayPal, Square, or Stripe) when no ledger is connected: this gives totals only, so the line breakdown has to come from the owner
- Past proposals in Drive or M365
- An uploaded price list or rate card
- Anything the owner pastes in

A good comparable matches on type of work, rough scale, and customer type. Two or three comparables are plenty. One is thin but usable if it is a close match.
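
The three matching criteria can be sketched as a filter. This is a minimal sketch, not the skill's implementation: the `Job` fields, the sample jobs, and `find_comparables` are hypothetical, and reading "rough scale" as "within a factor of two" is an assumption.

```python
from dataclasses import dataclass


@dataclass(frozen=True)
class Job:
    # Hypothetical record shape; real ledger exports will differ.
    name: str
    work_type: str
    customer_type: str
    units: int


def find_comparables(target, history, scale_ratio=2.0, limit=3):
    """Hypothetical helper: up to `limit` matching past jobs, closest first."""
    matches = [
        job
        for job in history
        if job.work_type == target.work_type
        and job.customer_type == target.customer_type
        # Assumption: "rough scale" means within a factor of `scale_ratio`.
        and target.units / scale_ratio <= job.units <= target.units * scale_ratio
    ]
    # Rank by how close the unit count is to the new job.
    matches.sort(key=lambda job: abs(job.units - target.units))
    return matches[:limit]


# Hypothetical sample data.
target = Job("New job", "rooftop", "commercial", 5)
history = [
    Job("Job A", "rooftop", "commercial", 8),
    Job("Job B", "rooftop", "commercial", 4),
    Job("Job C", "rooftop", "residential", 5),  # wrong customer type
    Job("Job D", "rooftop", "commercial", 30),  # wrong scale
]
print([job.name for job in find_comparables(target, history)])
# ['Job B', 'Job A']
```

An empty result is a valid answer: it means there is no comparable, not that the filter should be loosened until something matches.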

**2. Build from the comparable, adjust for difference.**

State the arithmetic:

```
Comparable: Fairmount Commercial, Mar 2026 — 4 rooftop units, same scope.
            USD 14,200 total, USD 3,550 per unit.

This job:   5 units, one on a lower roof with harder access.
            5 x USD 3,550 = USD 17,750
            + USD 900 access allowance for the lower roof unit
            = USD 18,650
```

The owner reads that and either agrees or adjusts one number. That is the whole point.
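
The same arithmetic can be produced together with its explanation, so the total never travels without its basis. A minimal sketch using the Fairmount figures; `derive_price` is a hypothetical helper, and rounding the unit price to the cent is an assumption.

```python
from decimal import Decimal


def derive_price(comp_total, comp_units, job_units, adjustments):
    """Hypothetical helper: return (total, lines that show the arithmetic)."""
    # Assumption: round to the cent so the printed steps add up exactly.
    per_unit = (comp_total / comp_units).quantize(Decimal("0.01"))
    base = per_unit * job_units
    lines = [f"{job_units} x USD {per_unit:,.2f} = USD {base:,.2f}"]

    total = base
    for label, amount in adjustments:
        # Each adjustment gets its own line so the owner can change one number.
        total += amount
        lines.append(f"+ USD {amount:,.2f} {label}")

    lines.append(f"= USD {total:,.2f}")
    return total, lines


total, lines = derive_price(
    Decimal("14200"), 4, 5, [("access allowance", Decimal("900"))]
)
print("\n".join(lines))
# 5 x USD 3,550.00 = USD 17,750.00
# + USD 900.00 access allowance
# = USD 18,650.00
```

`Decimal` keeps cent amounts exact, which binary floats do not guarantee.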

**3. Check it against the rate card, if one exists.**

If the derived price is more than about 15% above or below the rate card price, say so, and explain which of the two you used and why. A silent discrepancy is how a shop ends up with two different prices in the market.
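
One way to express the 15% check, assuming the gap is measured relative to the rate card price. The function name and both rate card figures are hypothetical.

```python
def rate_card_flag(derived, rate_card, tolerance=0.15):
    """Hypothetical helper: a note for the owner, or None if prices agree."""
    # Assumption: the rate card price is the baseline for the percentage.
    gap = (derived - rate_card) / rate_card
    if abs(gap) <= tolerance:
        return None
    return (
        f"Derived USD {derived:,} is {gap:+.0%} against "
        f"rate card USD {rate_card:,}."
    )


# Both rate card prices below are made up for illustration.
print(rate_card_flag(18650, 17000))  # None
print(rate_card_flag(18650, 15500))
# Derived USD 18,650 is +20% against rate card USD 15,500.
```

The check only detects the gap. Which price to use, and why, still has to be written out for the owner.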

---

## When there is no comparable

Do not invent one. Leave a placeholder, be specific about what is needed, and build the rest of the proposal around it:

```
Line 3 — Controls integration:  $______

I have no comparable for controls work in your history and no rate card entry.
Everything else is priced and ready. Give me a number for this line and the
proposal is done.
```

That is a five-second ask. A fabricated USD 4,200 is a number the owner has to notice, distrust, and replace, and they might not catch it at all.
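
In code, the rule amounts to keeping "no price" distinct from zero. A minimal sketch, assuming `None` marks an unpriced line; both helpers and the sample lines are hypothetical.

```python
def render_line(description, price):
    """Hypothetical helper: show a blank, never a guess, for a missing price."""
    amount = "______" if price is None else f"{price:,}"
    return f"{description}: USD {amount}"


def proposal_total(items):
    """Hypothetical helper: return (priced total, unpriced descriptions)."""
    missing = [description for description, price in items if price is None]
    return sum(price for _, price in items if price is not None), missing


# Hypothetical sample lines; None means no comparable and no rate card entry.
items = [("Equipment", 14800), ("Controls integration", None)]
for description, price in items:
    print(render_line(description, price))
# Equipment: USD 14,800
# Controls integration: USD ______
print(proposal_total(items))  # (14800, ['Controls integration'])
```

The list of unpriced lines is exactly the ask to put in front of the owner.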

---

## What must never be invented

| Never invent | Why |
|---|---|
| A labor rate | It is the owner's core economics |
| A material cost | It moves constantly and varies by supplier |
| A lead time | It is a promise to the customer |
| A quantity from a photo | Estimated square footage is the classic way a job goes underwater |
| A subcontractor's price | Not the owner's number to give |
| A discount | Discounting is always the owner's call |
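
The table can be enforced by tagging each value with where it came from. A minimal sketch: the source labels, the mapping of which sources count for which value, and `unsourced` are all assumptions to adapt.

```python
# Assumption: which sources are acceptable for each protected value.
ACCEPTED_SOURCES = {
    "labor rate": {"ledger", "rate card", "owner"},
    "material cost": {"supplier quote", "owner"},
    "lead time": {"supplier quote", "owner"},
    "quantity": {"site measurement", "owner"},  # a photo is not accepted
    "subcontractor price": {"subcontractor quote"},
    "discount": {"owner"},  # always the owner's call
}


def unsourced(values):
    """Hypothetical helper: protected values lacking an accepted source."""
    return [
        kind
        for kind, source in values
        if kind in ACCEPTED_SOURCES and source not in ACCEPTED_SOURCES[kind]
    ]


# Hypothetical draft as (kind, source) pairs.
draft = [("labor rate", "rate card"), ("quantity", "photo"), ("discount", None)]
print(unsourced(draft))  # ['quantity', 'discount']
```

Anything returned becomes a placeholder and a question for the owner.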

---

## Structuring the price

**Break it into lines the customer understands.** A single number invites a single objection. Four lines invite a conversation about scope, which is a better conversation.

But do not itemize down to fasteners. Lines should map to things the customer recognizes as decisions:

```
Good:
  Equipment: 5 rooftop units, installed       USD 14,800
  Electrical and controls                      USD 2,100
  Roof access allowance, lower unit              USD 900
  Permit and inspection                          USD 850
                                              ----------
  Total                                       USD 18,650

Bad:
  Materials                                   USD 11,240
  Labor                                        USD 7,410
```

The good version lets a customer cut the access allowance or supply their own permit. The bad version leaves them nothing to say but "too expensive."
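
Splitting a price into lines should not change it, so the lines are worth reconciling against the derived total. A minimal sketch using the figures from the good version; `check_breakdown` is a hypothetical helper that assumes whole-dollar amounts.

```python
def check_breakdown(lines, derived_total):
    """Hypothetical helper: return the line sum, or raise if it has drifted."""
    # Assumption: amounts are whole dollars, so exact comparison is safe.
    line_sum = sum(lines.values())
    if line_sum != derived_total:
        raise ValueError(
            f"Lines sum to USD {line_sum:,}, expected USD {derived_total:,}"
        )
    return line_sum


good = {
    "Equipment": 14800,
    "Electrical and controls": 2100,
    "Roof access allowance": 900,
    "Permit and inspection": 850,
}
print(check_breakdown(good, 18650))  # 18650

# A scope cut removes one recognizable line and reprices cleanly.
without_permit = {k: v for k, v in good.items() if k != "Permit and inspection"}
print(sum(without_permit.values()))  # 17800
```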

---

## Options, when they help

Two or three tiers work well when the customer's budget is unclear. More than three stalls the decision.

Anchor on the recommended option: label it, and give the reason in one line. An unlabeled menu makes the customer do the owner's job.

Never present an option the owner would not actually want to deliver. A cheap tier that produces a bad outcome damages the owner's reputation when the customer picks it.
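
These three rules can be run as a pre-send check. A minimal sketch; the `Tier` fields, the sample tiers, and `option_problems` are hypothetical.

```python
from dataclasses import dataclass


@dataclass(frozen=True)
class Tier:
    # Hypothetical record shape.
    name: str
    owner_approved: bool
    recommended_because: str = ""  # non-empty marks the recommended tier


def option_problems(tiers):
    """Hypothetical helper: list every rule the option set breaks."""
    problems = []
    if not 2 <= len(tiers) <= 3:
        problems.append("offer two or three tiers")
    # Storing the reason as the marker means no recommendation goes unexplained.
    if sum(1 for tier in tiers if tier.recommended_because) != 1:
        problems.append("recommend exactly one tier, with a reason")
    problems.extend(
        f"owner has not approved {tier.name}"
        for tier in tiers
        if not tier.owner_approved
    )
    return problems


# Hypothetical sample tiers.
tiers = [Tier("Basic", False), Tier("Standard", True, "Best fit for the scope")]
print(option_problems(tiers))  # ['owner has not approved Basic']
```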

---

## Terms

Pull the owner's standard terms from past proposals rather than inventing them. If none exist, use conservative defaults and flag them for confirmation:

- Deposit: 30% to 50% for material-heavy work, less for pure labor
- Payment: net 15 or net 30, matched to what the owner's invoices already say
- Validity: 30 days, or shorter when material prices are moving
- Change orders: written approval before work proceeds

**Flag terms weaker than the owner's usual.** If their standard is a 50% deposit and this proposal says 25%, tell the owner before it goes to the customer.
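
Each term weakens in its own direction, which a short comparison makes explicit. A minimal sketch: `Terms` and `weaker_terms` are hypothetical, and treating longer payment and validity windows as weaker for the owner is an assumption.

```python
from dataclasses import dataclass


@dataclass(frozen=True)
class Terms:
    # Hypothetical record shape.
    deposit_pct: int
    net_days: int
    validity_days: int
    written_change_orders: bool


def weaker_terms(standard, proposed):
    """Hypothetical helper: terms where the proposal gives up ground."""
    flags = []
    if proposed.deposit_pct < standard.deposit_pct:
        flags.append(f"Deposit {proposed.deposit_pct}% vs {standard.deposit_pct}%")
    # Assumption: a longer payment window is weaker (cash arrives later).
    if proposed.net_days > standard.net_days:
        flags.append(f"Net {proposed.net_days} vs net {standard.net_days}")
    # Assumption: longer validity is weaker (the price is held while costs move).
    if proposed.validity_days > standard.validity_days:
        flags.append(
            f"Valid {proposed.validity_days} days vs {standard.validity_days}"
        )
    if standard.written_change_orders and not proposed.written_change_orders:
        flags.append("Written change order approval dropped")
    return flags


standard = Terms(50, 30, 30, True)
print(weaker_terms(standard, Terms(25, 30, 30, True)))  # ['Deposit 25% vs 50%']
```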

---

## Recording the outcome

After a proposal is sent, record the outcome (won, lost, or no response), the final price, and the reason if known.

Won proposals become tomorrow's comparables. Lost ones are just as valuable: knowing that a USD 18,650 quote lost the Ridgeline job to a competitor at USD 16,000 is what makes the next quote sharper. Nothing else in the plugin captures that, and owners almost never track it themselves.
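
The record can stay small. A minimal sketch using the Ridgeline figures; the field names and `comparables` are the sketch's own, not a schema the plugin defines.

```python
from dataclasses import dataclass
from typing import Optional

STATUSES = {"won", "lost", "no response"}


@dataclass(frozen=True)
class Outcome:
    # Hypothetical record shape; unknown values stay None, never guessed.
    job: str
    status: str
    final_price_usd: int
    reason: Optional[str] = None
    competitor_price_usd: Optional[int] = None

    def __post_init__(self):
        if self.status not in STATUSES:
            raise ValueError(f"unknown status: {self.status}")


def comparables(outcomes):
    """Hypothetical helper: won proposals become tomorrow's comparables."""
    return [outcome for outcome in outcomes if outcome.status == "won"]


ridgeline = Outcome("Ridgeline", "lost", 18650, competitor_price_usd=16000)
print(ridgeline)
print(comparables([ridgeline]))  # []
```

A lost record is just as valuable: it keeps the losing price and the competitor's price, which is how the next quote gets sharper.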
