# Proposal Structure

Use the owner's own template when one exists. This structure is the fallback, and it is the layout to offer to save as their template if they have never had one.

---

## Sections, in order

**1. Header**

Owner's business name and contact, customer name and contact, date, proposal number, and a validity date. The validity date protects the owner when material prices move.
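The validity date appears in both the header and the terms, so it helps to derive it once. A minimal sketch, assuming a 30-day window counted in calendar days; the window length and the function names are hypothetical, and the owner's real window should replace the default.

```python
from datetime import date, timedelta


def validity_date(issued: date, window_days: int = 30) -> date:
    """Last day the quoted price holds. The 30-day default is an assumption."""
    return issued + timedelta(days=window_days)


def price_still_holds(issued: date, today: date, window_days: int = 30) -> bool:
    """True through the validity date itself, False from the next day on."""
    return today <= validity_date(issued, window_days)


# Hypothetical issue date.
print(validity_date(date(2025, 3, 1)))  # 2025-03-31
```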

**2. What you asked for**

Two or three sentences restating the customer's need in their own words, pulled from the discovery notes. This is not filler. Customers scan for whether the vendor actually understood the job, and most proposals fail that test in the first paragraph.

**3. What we'll do**

The scope, in specifics. Quantities, equipment, locations, and sequence where it matters.

Write it so a stranger could tell whether the work was completed. "Upgrade the HVAC system" is not scope. "Replace five rooftop units with Carrier 48TC, reconnect existing ductwork and electrical, haul away old units" is.

**4. What's not included**

The most valuable section in the document. Scope disputes are where service businesses lose money, and they begin with what nobody wrote down.

Include anything a reasonable customer might assume is covered:

```
Not included:
  - Ductwork replacement or modification beyond reconnection
  - Electrical service upgrades, if required by inspection
  - Roof repair or patching beyond the curb penetrations
  - Crane or lift, if roof access proves inadequate (see assumptions)
  - After-hours or weekend labor
```

Every line is a conversation that happens now instead of an argument later.

**5. Assumptions**

The conditions the price depends on, in customer-visible language, each with what happens if it turns out otherwise:

```
This price assumes:
  - Roof access by the existing ladder. If a crane or lift is required, add USD 1,800.
  - Existing electrical service is adequate. If an upgrade is needed, quoted separately.
  - Work performed during normal business hours.
```

Naming the consequence converts a dispute into a pre-agreed change order.
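One way to see how that works: each assumption carries either a fixed adder or a "quoted separately" flag, so the change order follows directly from which assumptions failed. A minimal sketch; the USD 1,800 adder comes from the sample assumptions, while the base price, `Assumption`, and `change_order` are hypothetical.

```python
from dataclasses import dataclass
from decimal import Decimal
from typing import Optional


@dataclass(frozen=True)
class Assumption:  # hypothetical structure
    condition: str
    adder_usd: Optional[Decimal] = None  # None means "quoted separately"


def change_order(
    base: Decimal, failed: list[Assumption]
) -> tuple[Decimal, list[str]]:
    """Return the new price and the failed conditions that still need a quote."""
    fixed = sum(
        (a.adder_usd for a in failed if a.adder_usd is not None), Decimal("0")
    )
    to_quote = [a.condition for a in failed if a.adder_usd is None]
    return base + fixed, to_quote


ladder = Assumption("Roof access by the existing ladder", Decimal("1800"))
electrical = Assumption("Existing electrical service is adequate")

# Hypothetical base price, with both assumptions turning out false.
new_price, pending = change_order(Decimal("42000"), [ladder, electrical])
print(new_price)  # 43800
```

Keeping unpriced items in a separate list avoids presenting a total that silently leaves out work still to be quoted.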

**6. Investment**

The price, broken into lines the customer recognizes as decisions. If there are options, present them as clearly labeled tiers and name the recommended one.
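A minimal sketch of the tier rule, refusing to render options unless the recommended tier is one of them. The tier names, prices, and `tier_lines` helper are all hypothetical.

```python
def tier_lines(tiers: dict[str, int], recommended: str) -> list[str]:
    """One labeled line per tier, with the recommended tier marked."""
    if recommended not in tiers:
        raise ValueError("the recommended tier must be one of the options")
    return [
        f"{name}: USD {price:,}" + (" (recommended)" if name == recommended else "")
        for name, price in tiers.items()
    ]


# Hypothetical tiers and prices.
options = {"Repair": 9500, "Replace": 42000, "Replace + service plan": 46200}
for line in tier_lines(options, recommended="Replace"):
    print(line)
```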

**7. Timeline**

Start window, duration, and what both depend on. Say what would move the dates: permit approval, equipment lead time, customer access. A timeline with no dependencies listed is a promise the owner cannot keep.
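The start date is set by whichever dependency clears last. A minimal sketch, assuming every dependency runs in parallel from the deposit date in calendar days. The 3-week lead time matches the Next step example; the other durations, the deposit date, and `earliest_start` are hypothetical.

```python
from datetime import date, timedelta


def earliest_start(deposit: date, days_needed: dict[str, int]) -> tuple[date, str]:
    """Return the earliest start date and the dependency that sets it.

    Assumption: all dependencies start at the deposit and run in parallel.
    """
    if not days_needed:
        raise ValueError("list at least one dependency")
    gate = max(days_needed, key=lambda name: days_needed[name])
    return deposit + timedelta(days=days_needed[gate]), gate


dependencies = {
    "equipment lead time": 21,  # 3 weeks from deposit
    "permit approval": 14,      # hypothetical
    "customer access": 0,       # hypothetical
}
start, gate = earliest_start(date(2025, 3, 3), dependencies)
print(start, gate)  # 2025-03-24 equipment lead time
```

If one dependency cannot begin until another finishes (for example, ordering only after the permit clears), add those durations together instead of taking the longest.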

**8. Terms**

Deposit, payment schedule, change-order process, warranty, validity window.
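The payments in the schedule should add up to the quoted total to the cent. A minimal sketch that rounds each early payment and lets the final one absorb the remainder; the 30/40/30 split, milestone names, total, and `payment_schedule` are hypothetical, so use the owner's actual terms.

```python
from decimal import ROUND_HALF_UP, Decimal

CENT = Decimal("0.01")


def payment_schedule(
    total: Decimal, shares: dict[str, Decimal]
) -> dict[str, Decimal]:
    """Split total by share; the last milestone takes any rounding remainder."""
    if sum(shares.values()) != 1:
        raise ValueError("shares must add up to 1")
    *early, last = shares
    amounts = {
        name: (total * shares[name]).quantize(CENT, rounding=ROUND_HALF_UP)
        for name in early
    }
    amounts[last] = total - sum(amounts.values())
    return amounts


# Hypothetical split and total.
schedule = payment_schedule(
    Decimal("10000.01"),
    {
        "Deposit": Decimal("0.3"),
        "Delivery": Decimal("0.4"),
        "Completion": Decimal("0.3"),
    },
)
print(schedule["Completion"])  # 3000.01
```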

**9. Next step**

One sentence. Not "we look forward to hearing from you" — an actual instruction:

```
Sign below and I'll order the units. Lead time is 3 weeks from deposit.
```

**10. Signature block**

Both parties, with dates. When the proposal is routed through DocuSign, the signature fields go here.

---

## Length

Most small-business proposals should run two to four pages.

An RFP response runs as long as the RFP requires. Compliance beats brevity there, and the RFP usually sets the page limit anyway.

A repeat customer for routine work can take one page. Do not make a customer who has bought this six times read a full proposal.
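The three cases reduce to a short decision. A minimal sketch, assuming the RFP rule wins when a repeat customer issues an RFP; that precedence and the `target_pages` helper are assumptions.

```python
from typing import Optional


def target_pages(is_rfp: bool, repeat_routine: bool) -> Optional[tuple[int, int]]:
    """Return (min, max) pages, or None when the RFP dictates the length."""
    if is_rfp:  # assumption: RFP compliance takes precedence over repeat status
        return None
    if repeat_routine:
        return (1, 1)
    return (2, 4)


print(target_pages(is_rfp=False, repeat_routine=False))  # (2, 4)
```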

---

## Tone

Match [the shared voice profile](../../../shared/voice-profile.md). A proposal that reads nothing like the owner's emails is jarring, and the customer has usually already exchanged mail with them.

**If that file has no profile yet**, follow its "When there is no sample" instruction: ask for three emails the owner was happy with. If they decline, write in a plain, neutral tone and say the proposal is un-voiced. Never invent a personality.

Plain language throughout. These owners sell to people who are reading on a phone between jobs.

Avoid the standard proposal padding: no mission statement, no "why choose us" section, no stock photos of handshakes. Owners in this segment win on being clear and being responsive, and a padded document undercuts both.

---

## Formatting

- DOCX and PDF, both, every time. The customer wants the PDF; the owner sometimes needs to edit.
- Owner's logo and colors when available from the template or brand assets.
- Price table with numbers right-aligned and amounts formatted as currency.
- Page numbers and the proposal number in the footer, so a page that gets separated can be matched back to its proposal.
- Signature block on its own page if the document runs past two pages.
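The price table, footer, and signature rules can be sketched in plain text, independent of whichever tool produces the DOCX and PDF. The function names, footer wording, line items, and amounts are hypothetical.

```python
from decimal import Decimal


def price_table(rows: list[tuple[str, Decimal]]) -> list[str]:
    """Left-align labels, right-align currency amounts, and append a total."""
    total = sum((amount for _, amount in rows), Decimal("0"))
    cells = [
        (label, f"USD {amount:,.2f}") for label, amount in [*rows, ("Total", total)]
    ]
    label_width = max(len(label) for label, _ in cells)
    amount_width = max(len(amount) for _, amount in cells)
    return [
        f"{label:<{label_width}}  {amount:>{amount_width}}" for label, amount in cells
    ]


def footer(proposal_number: str, page: int, page_count: int) -> str:
    """Footer text carrying the proposal number and page (wording assumed)."""
    return f"Proposal {proposal_number} | Page {page} of {page_count}"


def signature_on_own_page(page_count: int) -> bool:
    """True once the document runs past two pages."""
    return page_count > 2


# Hypothetical line items.
table = price_table(
    [("Rooftop units (5)", Decimal("38500")), ("Haul-away", Decimal("750"))]
)
print("\n".join(table))
```

Space padding only lines up in a monospaced font; in the DOCX, set right alignment on the amount column instead.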

---

## Offering to save it as a template

If the owner had no template and the proposal comes out well, offer once:

```
Want me to save this layout as your standard proposal template? Next one would
start from it instead of from scratch.
```

If yes, store it so later proposals use the same layout. That is the difference between a skill that saves an evening once and one that saves an evening every week.
