---
name: report-builder
description: >
  Turns a plain-English description of a recurring report into a real, repeatable
  report: defines the metrics, pulls them from whatever data sources are
  connected, delivers a chat summary, an XLSX workbook, and a report page, and
  saves the definition so the same report reruns on demand or on a schedule. Handles
  anything from "sales by location versus last year" to AR aging to labor as a
  percentage of revenue. Works fully from an uploaded CSV or XLSX when no
  connector is available. Use this whenever the owner asks for a report,
  dashboard, KPI pack, metrics summary, or recurring numbers, including
  phrasings like "can you track this every week," "I need to see these numbers
  monthly," "build me a report on," "same report as last time," or "put together
  a KPI dashboard." Reach for it even when the owner names the metrics without
  using the word report.
---

# Report Builder

The owner describes a report once. You build it, run it, and save the definition so it never has to be described again.

Owners are pulling numbers out of three dashboards by hand and trying to find the story themselves. The job is to end that.

## Step 1 — Check for an existing definition

Before anything else, read `reference/saved_reports.md` and check whether this report already exists. Also check for `report-definitions.md` in the working directory, which is where definitions land when the skill folder isn't writable (see Step 7).

If the owner says "same report as last time," "run the weekly one," or names a report you have a definition for, skip straight to Step 4 and run it. Re-interviewing someone about a report they already defined is the fastest way to make this skill feel broken.

If nothing matches, continue.
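
A minimal sketch of the lookup across both files. Each definition starts with a `### <Report name>` heading, the entry format in `saved_reports.md`. The function `find_definition` and its parameters are hypothetical.

```python
from pathlib import Path


def find_definition(name, skill_dir, work_dir):
    """Return the body of the definition saved under `name`, or None.

    Hypothetical helper. Each definition opens with "### <name>".
    """
    wanted = name.strip().lower()
    candidates = [
        Path(skill_dir) / "reference" / "saved_reports.md",
        Path(work_dir) / "report-definitions.md",
    ]
    for path in candidates:
        if not path.is_file():
            continue  # either file may be absent
        text = "\n" + path.read_text(encoding="utf-8")
        # Everything before the first "### " heading is preamble, so skip it.
        for block in text.split("\n### ")[1:]:
            title, _, body = block.partition("\n")
            if title.strip().lower() == wanted:
                return body.strip()
    return None
```

`saved_reports.md` is checked first, then `report-definitions.md` in the working directory. An entry is never overwritten; if a report changes, a revision line is added beneath it.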

## Step 2 — Turn the description into a spec

Owners describe reports loosely: "every Monday, sales by location versus last year, AR aging, and labor percent." That sentence names four of the five decisions a spec needs (cadence, metrics, grouping, comparison) and leaves the period open. Resolve all five into a spec using the format in `reference/report_spec.md`:

- **Metrics** — each one named, with its formula and source
- **Grouping** — by location, product, customer, channel, rep
- **Comparison** — versus prior period, versus last year, versus target
- **Period** — the window each run covers
- **Cadence** — one-off, weekly, monthly, quarterly
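
As a rough illustration, the owner's sentence can be mapped onto these five fields with `None` marking anything still unresolved. The `Metric` and `ReportSpec` classes and the `open_questions` method are hypothetical; `reference/report_spec.md` defines the real format.

```python
from dataclasses import dataclass
from typing import List, Optional


@dataclass
class Metric:  # hypothetical shape
    name: str
    formula: Optional[str]  # None until the definition is unambiguous
    source: str


@dataclass
class ReportSpec:  # hypothetical shape
    metrics: List[Metric]
    grouping: Optional[str]
    comparison: Optional[str]
    period: Optional[str]
    cadence: Optional[str]

    def open_questions(self):
        """List every unresolved item so it can be asked in a single batch."""
        names = ("grouping", "comparison", "period", "cadence")
        gaps = [name for name in names if getattr(self, name) is None]
        gaps += [f"formula for {m.name}" for m in self.metrics if m.formula is None]
        return gaps


# "every Monday, sales by location versus last year, AR aging, and labor percent"
spec = ReportSpec(
    metrics=[
        Metric("sales", "sum of invoice totals, excluding tax", "ledger"),
        Metric("AR aging", "open invoices bucketed 0-30 / 31-60 / 61+ days past due", "ledger"),
        Metric("labor percent", None, "ledger"),  # denominator not stated
    ],
    grouping="location",
    comparison="last year",
    period=None,  # the sentence never says which window a run covers
    cadence="weekly, Monday",
)
print(spec.open_questions())  # ['period', 'formula for labor percent']
```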

Infer what you reasonably can. "Sales by location vs last year" gives you the metric, the grouping, and the comparison, so don't ask about those. Ask only about what's genuinely ambiguous, and put all your questions in one batch rather than asking one at a time.

The two questions worth asking almost every time:

- Which period does each run cover — calendar month, trailing 30 days, month-to-date?
- Is a number like "labor percent" measured against revenue or against total costs?

Guessing wrong on either produces a report that looks right but is quietly wrong, which costs far more than asking.
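
A small sketch of how much each answer moves the result. The function names, the exact window boundaries, and the dollar figures are illustrative assumptions.

```python
from datetime import date, timedelta


def period_window(kind, run_date):
    """Return the inclusive (start, end) dates for a run. Hypothetical helper."""
    if kind == "calendar_month":
        # Assumption: the last complete month before the run date.
        end = run_date.replace(day=1) - timedelta(days=1)
        return end.replace(day=1), end
    if kind == "trailing_30":
        # Assumption: 30 full days ending the day before the run.
        end = run_date - timedelta(days=1)
        return end - timedelta(days=29), end
    if kind == "month_to_date":
        return run_date.replace(day=1), run_date
    raise ValueError(f"unknown period: {kind}")


def labor_percent(labor, denominator):
    """Labor as a percentage of whichever base the owner chose."""
    return 100 * labor / denominator


run = date(2025, 3, 10)
for kind in ("calendar_month", "trailing_30", "month_to_date"):
    print(kind, *period_window(kind, run))
# calendar_month 2025-02-01 2025-02-28
# trailing_30 2025-02-08 2025-03-09
# month_to_date 2025-03-01 2025-03-10

# Made-up figures: labor 30,000, revenue 100,000, total costs 80,000.
print(labor_percent(30_000, 100_000))  # 30.0 against revenue
print(labor_percent(30_000, 80_000))   # 37.5 against total costs
```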

## Step 3 — Confirm the spec, once

Show the resolved spec in a compact block. Ask for one confirmation, then build. Do not walk the owner through the spec field by field: they described this in one sentence and expect one answer.

If they correct something, apply it and go. Do not ask for a second confirmation.

## Step 4 — Pull the data

Dispatch every source call in a single parallel batch. See `reference/data_sources.md` for the metric-to-tool mapping.

Sources, tried simultaneously:

- **The ledger:** MYOB, NetSuite, QuickBooks, Xero, or Zoho Books, whichever is connected; treat them as peers per `../../shared/connector-neutrality.md`. Supplies P&L lines, revenue, expenses, AR aging, AP, and class and location splits. MYOB covers only P&L, AR, and payables, going back three financial years. If two ledgers are connected, ask which is the source of record and take totals from that one
- **HubSpot:** deals, stages, owners, close dates, pipeline value
- **PayPal, Square, Stripe:** settlements, fees, refunds, transaction detail
- **Shopify:** orders, SKU-level revenue, fulfillment status
- **Ramp, Expensify:** card spend and expense detail. This skill only reads from both; Expensify offers read-only search

If a source errors or returns nothing, record it and move on. Never block the whole report on one bad connector.
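
One way to picture the dispatch-and-record pattern, as a sketch only. `pull_all` is hypothetical, and the three stub fetchers stand in for real connector calls.

```python
from concurrent.futures import ThreadPoolExecutor


def pull_all(sources):
    """Run every fetcher at once and return (data, gaps), keyed by source name."""
    data, gaps = {}, {}
    with ThreadPoolExecutor(max_workers=max(len(sources), 1)) as pool:
        futures = {name: pool.submit(fetch) for name, fetch in sources.items()}
        for name, future in futures.items():
            try:
                rows = future.result()
            except Exception as exc:  # one failing connector must not stop the rest
                gaps[name] = f"error: {exc}"
                continue
            if rows:
                data[name] = rows
            else:
                gaps[name] = "returned nothing"
    return data, gaps


def failing_fetch():
    """Hypothetical stub for a connector that errors."""
    raise RuntimeError("token expired")


data, gaps = pull_all({
    "ledger": lambda: [{"revenue": 100}],  # hypothetical stub with rows
    "hubspot": lambda: [],                 # hypothetical stub with no rows
    "stripe": failing_fetch,
})
print(sorted(data))  # ['ledger']
print(gaps)  # {'hubspot': 'returned nothing', 'stripe': 'error: token expired'}
```

The `gaps` entries are what later appear as "n/a" with the source named. This sketch waits for every call, so each fetcher needs its own timeout or a hung connector would still stall the run.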

**No connectors at all is a supported path, not a failure.** Ask for a CSV or XLSX export, read it, and build the identical report from the file. Say so plainly: "I don't see a connected data source. Export the sales report from your system and drop it here — I'll build the same report from that." Owners with tool sprawl live in this mode, and the report is just as good.
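
A minimal sketch of the CSV path: map the export's columns onto the fields the report uses, and fail loudly if one is missing. The column names, ISO date format, sample rows, and `load_export` are all assumptions, since every system exports differently.

```python
import csv
import io
from datetime import date
from decimal import Decimal

# Hypothetical mapping from export headers to report fields.
COLUMN_MAP = {"Date": "date", "Location": "location", "Net Sales": "amount"}


def load_export(handle, column_map=COLUMN_MAP):
    """Read a CSV export into typed rows. Hypothetical helper."""
    reader = csv.DictReader(handle)
    missing = [col for col in column_map if col not in (reader.fieldnames or [])]
    if missing:
        raise ValueError(f"export is missing columns: {missing}")
    rows = []
    for raw in reader:
        row = {field: raw[col].strip() for col, field in column_map.items()}
        row["date"] = date.fromisoformat(row["date"])  # assumes YYYY-MM-DD
        # Drop thousands separators; Decimal avoids float drift on money.
        row["amount"] = Decimal(row["amount"].replace(",", ""))
        rows.append(row)
    return rows


# Made-up sample standing in for an uploaded file.
sample = (
    "Date,Location,Net Sales\n"
    '2025-02-03,Portland,"1,200.50"\n'
    "2025-02-04,Seattle,980.00\n"
)
rows = load_export(io.StringIO(sample))
print(sum(row["amount"] for row in rows))  # 2180.50
```

For a real upload, `open(path, newline="", encoding="utf-8-sig")` also strips the byte order mark that some spreadsheet exports put before the first header.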

## Step 5 — Compute and sanity-check

Compute every metric named in the spec. Then check the results before showing them. Read `reference/gotchas.md` for the failure modes that actually happen.

The checks that catch real errors:

- **Period boundaries.** A partial current month compared against a full prior month always looks like a collapse. Either compare like-for-like or label the partial period explicitly.
- **Double-counting.** A Shopify order and its Stripe settlement are one sale. If both sources are connected, pick one as the revenue source and note which.
- **Empty groups.** A location with no sales this period should appear with a zero, not vanish. A disappearing row reads as a data problem.
- **Totals that don't tie.** If the grouped rows don't sum to the total, say so rather than publishing a number you can't defend.
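
The four checks can be sketched as small functions. The function names, row shape, and figures are hypothetical, and the period helper assumes the window sits inside one calendar month.

```python
from datetime import date, timedelta
from decimal import Decimal


def like_for_like_prior(start, end):
    """Period boundaries: the same days of the previous month, clamped to its length."""
    last = start.replace(day=1) - timedelta(days=1)
    return (last.replace(day=min(start.day, last.day)),
            last.replace(day=min(end.day, last.day)))


def revenue_rows(rows, revenue_source):
    """Double-counting: keep rows from the one chosen revenue source."""
    return [row for row in rows if row["source"] == revenue_source]


def group_totals(rows, known_groups):
    """Empty groups: seed every known group with zero before summing."""
    totals = {group: Decimal("0") for group in known_groups}
    for row in rows:
        key = row["location"]
        totals[key] = totals.get(key, Decimal("0")) + row["amount"]
    return totals


def tie_out_gap(totals, reported_total):
    """Totals that don't tie: a nonzero result has to be disclosed."""
    return reported_total - sum(totals.values())


# Made-up rows: the Stripe line settles the same sale as the first Shopify order.
rows = [
    {"source": "shopify", "location": "Portland", "amount": Decimal("100")},
    {"source": "stripe", "location": "Portland", "amount": Decimal("97")},
    {"source": "shopify", "location": "Seattle", "amount": Decimal("250")},
]
totals = group_totals(revenue_rows(rows, "shopify"), ["Portland", "Seattle", "Boise"])
print({name: str(value) for name, value in totals.items()})
# {'Portland': '100', 'Seattle': '250', 'Boise': '0'}
print(tie_out_gap(totals, Decimal("400")))  # 50
print(*like_for_like_prior(date(2025, 3, 1), date(2025, 3, 10)))  # 2025-02-01 2025-02-10
```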

## Step 6 — Deliver

Two artifacts, always, in this order.

**The chat summary comes first.** Follow `reference/output_template.md`. Lead with what changed and what it means, not with a table dump. The owner asked for a report because they want a decision, not a spreadsheet.

Writing rules, same as every reporting skill in this plugin:

- Numbers lead, words follow. Write "USD 43,200, up 8% versus last year," not "sales were strong."
- Every number carries its comparison. A figure with no baseline is a missed insight.
- Name the outlier. "Portland is down 22%, the only location below last year" beats "results were mixed."
- Three findings maximum in the summary. The workbook holds everything else.
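
A minimal sketch of the first two rules as a formatter. `format_finding` is hypothetical, and the 40,000 baseline is an assumed figure chosen to reproduce the 8% example; `reference/output_template.md` governs the real wording.

```python
def format_finding(value, baseline, baseline_label, source, currency="USD"):
    """Lead with the number and attach its comparison. Hypothetical helper."""
    if value is None:
        return f"n/a ({source} returned nothing)"  # never substitute a guess
    head = f"{currency} {value:,.0f}"
    if not baseline:
        # A missing or zero baseline has no meaningful percent change.
        return f"{head}, no comparable figure for {baseline_label}"
    change = round((value - baseline) / abs(baseline) * 100)
    if change == 0:
        return f"{head}, flat versus {baseline_label}"
    direction = "up" if change > 0 else "down"
    return f"{head}, {direction} {abs(change)}% versus {baseline_label}"


# 40,000 is an assumed prior-year figure.
print(format_finding(43_200, 40_000, "last year", "ledger"))
# USD 43,200, up 8% versus last year
print(format_finding(None, 40_000, "last year", "Shopify"))
# n/a (Shopify returned nothing)
```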

**Then the XLSX.** A summary tab first, then one tab per metric group, then the raw pulled data on a final tab so the owner can check your math. Build it with a script rather than by hand.
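
A sketch of such a script, assuming `openpyxl` is available (the skill does not prescribe a library). The helper names, tab names, and sample rows are hypothetical.

```python
import re


def sheet_title(name, used):
    """Make a unique tab name within Excel's 31-character limit."""
    base = re.sub(r"[\\/*?:\[\]]", "-", name)[:31] or "Sheet"  # replace banned characters
    title, n = base, 2
    while title.lower() in used:  # Excel compares tab names case-insensitively
        suffix = f" {n}"
        title = base[:31 - len(suffix)] + suffix
        n += 1
    used.add(title.lower())
    return title


def plan_tabs(summary, groups, raw):
    """Order the tabs: summary, one per metric group, raw data last."""
    used = {"summary", "raw data"}  # reserve the two fixed names
    tabs = [("Summary", summary)]
    tabs += [(sheet_title(name, used), rows) for name, rows in groups.items()]
    tabs.append(("Raw data", raw))
    return tabs


def write_workbook(path, tabs):
    """Write each (title, rows) pair to its own sheet; row one is the header."""
    from openpyxl import Workbook  # assumed dependency

    workbook = Workbook()
    workbook.remove(workbook.active)  # drop the default empty sheet
    for title, rows in tabs:
        sheet = workbook.create_sheet(title=title)
        for row in rows:
            sheet.append(row)
        sheet.freeze_panes = "A2"  # keep the header visible while scrolling
    workbook.save(path)


tabs = plan_tabs(
    summary=[["Metric", "Value"]],
    groups={"Sales by location": [["Location", "Sales"]], "A/R aging": [["Bucket", "Open"]]},
    raw=[["Source", "Row"]],
)
print([title for title, _ in tabs])
# ['Summary', 'Sales by location', 'A-R aging', 'Raw data']
```

Calling `write_workbook("report.xlsx", tabs)` then produces the file.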

**Then the report page, in the owner's stored output format. Never default to a markdown file.** Check `Output preference` in the `## Business context` block (shared style guide rule, `../../shared/artifact-style.md`):

- **Visual artifact (the default):** render the report as an HTML page in the house style. The three findings open the page in their own panel. Each headline metric is a stat tile with its comparison as the context line. The grouped rows (by location, product, rep) are a table with right-aligned tabular-nums. Any metric measured against a target carries a status pill (good when on target, warn when slipping, critical when missed). "n/a" sources go in one quiet footer line. The page adds to the chat summary and the workbook; it never replaces them.
- **docx / md / notion / canva preference:** deliver the same content in that form: a DOCX or markdown file, a Notion page created via the connector (named destination, never overwriting), or a Canva Doc created via the Canva connector (a new design each run, named with the date; tables become lists). If Notion or Canva is not connected, fall back to the visual artifact and say why. The XLSX still ships alongside.
- **Best for skill:** use the visual artifact, because a report is read on screen and compared week to week.
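
The format routing can be sketched as follows. The function name is hypothetical; `../../shared/artifact-style.md` is the authority on the real rules.

```python
def choose_format(preference, connected):
    """Return (format, note for the owner or None). Hypothetical helper."""
    if preference in ("docx", "md"):
        return preference, None
    if preference in ("notion", "canva"):
        if preference in connected:
            return preference, None
        note = f"{preference.title()} is not connected, so this is the visual report."
        return "visual", note
    # Unset, "visual", and "best for skill" all resolve to the visual artifact.
    return "visual", None


print(choose_format("notion", connected=set()))
# ('visual', 'Notion is not connected, so this is the visual report.')
```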

## Step 7 — Save the definition

Append the spec to `reference/saved_reports.md` with the date it was created and the cadence. This is what makes the report recurring instead of one-off.

If that file can't be written (the skill folder is read-only in most installed runtimes), write the definition to `report-definitions.md` in the owner's working directory instead and say where it went. A definition that silently fails to save is the same bug as never saving it.
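
A minimal sketch of the append-with-fallback logic. `save_definition` is a hypothetical helper; the entry layout (heading, `Created`, `Last run`, `Cadence`, spec, `Revisions`) follows the entry format in `saved_reports.md`.

```python
from datetime import date
from pathlib import Path


def save_definition(name, spec_text, cadence, skill_dir, work_dir, today=None):
    """Append a definition and return the path it landed in. Hypothetical helper."""
    created = (today or date.today()).isoformat()
    # Entry format from saved_reports.md.
    entry = (f"\n### {name}\n\nCreated:   {created}\nLast run:  {created}\n"
             f"Cadence:   {cadence}\n\n{spec_text.strip()}\n\nRevisions:\n")
    targets = [
        Path(skill_dir) / "reference" / "saved_reports.md",
        Path(work_dir) / "report-definitions.md",
    ]
    last_error = None
    for path in targets:
        try:
            with path.open("a", encoding="utf-8") as handle:
                handle.write(entry)
            return path
        except OSError as exc:  # read-only folder, no permission, missing directory
            last_error = exc
    # Both writes failed: raise instead of losing the definition silently.
    raise RuntimeError("definition could not be saved") from last_error
```

Returning the path gives you the location to report back to the owner.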

If the owner asked for a cadence, confirm it in one line: "Saved. I'll run this the first Monday of each month." Scheduling is built into this skill, so no separate command is needed.
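
For a cadence like "the first Monday of each month," the next run date can be worked out as in this sketch. Both function names are hypothetical, and it only computes the date; it does not schedule anything.

```python
from datetime import date, timedelta


def first_monday(year, month):
    """Return the first Monday of a month (date.weekday() is 0 for Monday)."""
    first = date(year, month, 1)
    return first + timedelta(days=(7 - first.weekday()) % 7)


def next_run(after):
    """Return the earliest first-Monday date strictly later than `after`."""
    candidate = first_monday(after.year, after.month)
    if candidate > after:
        return candidate
    if after.month == 12:  # roll over into January of the next year
        return first_monday(after.year + 1, 1)
    return first_monday(after.year, after.month + 1)


print(next_run(date(2025, 3, 10)))   # 2025-04-07
print(next_run(date(2025, 12, 15)))  # 2026-01-05
```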

## After the run

Close with one line saying the report ran and the definition is saved. Then offer the single most relevant next step, with at most two alternatives:

- "The weekly pack, on schedule" runs `/report-pack` to wrap this in context on a cadence.
- "How's the business doing?" runs `business-pulse` for the picture around these numbers.
- "Cash forecast" runs `cash-flow-snapshot` when the report raised a cash question.

Max three offers. Never repeat an offer the owner declined this session.

## What not to do

- **Do not interview the owner about a report they already defined.** Check `saved_reports.md` and `report-definitions.md` first, every time.
- **Do not ask permission to pull data.** The skill was invoked. Run it.
- **Do not invent a number.** If a source returned nothing, write "n/a" and name the source. A plausible-looking guess in a report the owner forwards to their bank is a serious failure.
- **Do not lead with the table.** The summary is the product; the workbook is the appendix.
- **Do not treat "no connectors" as a blocker.** The CSV path is a first-class mode.

## Reference files

- `reference/report_spec.md` — the spec format, with worked examples
- `reference/data_sources.md` — metric to connector mapping, with fallbacks
- `reference/output_template.md` — exact structure for the chat summary and the workbook
- `reference/saved_reports.md` — stored report definitions, appended to over time
- `reference/gotchas.md` — the failure modes that produce confidently wrong reports

## Using a tool that isn't listed

The connectors named in this skill are the tested paths, not a hard limit. If the owner wants this flow to use a tool that isn't connected or listed, offer `build-connector`. It checks the connector directory first, connects through Zapier otherwise, and never hand-builds against a raw API. Once the connection exists, the tool joins this skill like any other optional connector, under the same approval gates.
