# Data Sources

Metric-to-connector mapping. Pull everything in one parallel batch; never serially.

---

## The ledger — the spine of most reports

Most SMB reports resolve to the accounting ledger. Whichever is connected — MYOB, NetSuite, QuickBooks, Xero, or Zoho Books — is the source; they are peers (`../../../shared/connector-neutrality.md`). The metric families below are written against QuickBooks report names; the NetSuite, Xero, MYOB, and Zoho Books sections say where each family comes from there. Amounts carry the business's currency code (`../../../shared/currency-and-locale.md`).

### QuickBooks

| Metric family | Where it comes from |
|---|---|
| Revenue, expenses, net income | Profit and Loss report — from the rows or `monthlyBreakdown`, never the summary's `totalExpenses` / `grossProfit` / `grossProfitMargin`, which report 0 / 100% against real rows (Trap 2) |
| Revenue by location or class | P&L with class or location split |
| AR aging | AR aging summary, always constrained — see below |
| AP aging | AP aging **detail** (`qbo_accounting_get_ap_aging_detail`), constrained by `vendor_name` or `due_before`; bucket the rows yourself. Never the AP aging summary: it nets vendor credits into the buckets and reports negative overdue totals (a defect in that tool, `../../../shared/quickbooks-report-traps.md` Trap 6) |
| Cash position | Balance sheet |
| Sales by customer | Sales by customer summary, rollup rows filtered — see below |
| Sales by product | Sales by product summary |
| Payroll expense | P&L payroll lines |
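
A minimal sketch of the P&L rule in the table: rebuild the totals from the rows and ignore the summary fields. The `section` and `amount` keys, the helper name, and the figures are illustrative assumptions, not the QuickBooks response schema.

```python
from decimal import Decimal

# Hypothetical row shape and made-up figures, for illustration only.
rows = [
    {"section": "income", "amount": Decimal("12000")},
    {"section": "cogs", "amount": Decimal("4500")},
    {"section": "expense", "amount": Decimal("3000")},
    {"section": "expense", "amount": Decimal("1500")},
]


def pnl_from_rows(rows):
    """Recompute P&L totals by summing detail rows per section."""
    def total(section):
        return sum((r["amount"] for r in rows if r["section"] == section), Decimal(0))

    revenue = total("income")
    gross_profit = revenue - total("cogs")
    expenses = total("expense")
    return {
        "revenue": revenue,
        "expenses": expenses,
        "gross_profit": gross_profit,
        # Margin is undefined when there is no revenue.
        "gross_margin": gross_profit / revenue if revenue else None,
        "net_income": gross_profit - expenses,
    }


pnl = pnl_from_rows(rows)
```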

**Fallback:** if QuickBooks returns empty, a sync-in-progress state, or an auth error, mark the affected metrics "n/a — QuickBooks unavailable" and continue with other sources. Do not retry in a loop and do not ask the owner to reconnect mid-report.
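
The fallback can be sketched as a single check with no retry. The `status` values, the `metrics` key, and the function name are hypothetical stand-ins for whatever the connector actually returns.

```python
UNAVAILABLE = "n/a \u2014 QuickBooks unavailable"

# Hypothetical status strings; map these to the connector's real states.
FAILED_STATES = {"sync_in_progress", "auth_error"}


def quickbooks_metrics(response, wanted):
    """Return one value per wanted metric, marking all of them n/a on failure."""
    failed = (
        not response
        or response.get("status") in FAILED_STATES
        or not response.get("metrics")
    )
    if failed:
        # One look, no retry: the report carries on with other sources.
        return {name: UNAVAILABLE for name in wanted}
    return {name: response["metrics"].get(name, UNAVAILABLE) for name in wanted}


syncing = quickbooks_metrics({"status": "sync_in_progress"}, ["revenue", "cash"])
```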

### Aging reports must be constrained, every time

An unconstrained aging call fails on any real book. On a mid-size ledger the AR aging summary runs to well over a hundred thousand characters, overflows the tool output limit, and returns nothing usable. This is not an edge case; it is the normal result for a business with a few hundred customers.

Always pass narrowing arguments. The three that matter:

- a top-N cap, so only the biggest balances come back
- a minimum days-overdue threshold, which drops the current bucket entirely
- a minimum amount threshold in the business's currency, which drops the long tail of small balances

For a report, "the twenty largest balances at least one day overdue" is the useful shape and it always fits. If the owner genuinely needs every line, pull the detail report per customer rather than asking for the whole book at once.
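
A minimal sketch of what the three narrowing arguments select, assuming the thresholds apply before the cap. `top_n` is the tool's own argument name; the other parameter names, the row keys, and the figures are hypothetical.

```python
from decimal import Decimal


def narrow(balances, top_n=20, min_days_overdue=1, min_amount=Decimal(0)):
    """Keep the top_n largest balances that clear both thresholds."""
    # Hypothetical keys: "days_overdue" and "amount".
    kept = [
        b for b in balances
        if b["days_overdue"] >= min_days_overdue and b["amount"] >= min_amount
    ]
    kept.sort(key=lambda b: b["amount"], reverse=True)
    return kept[:top_n]


# Made-up balances for illustration.
balances = [
    {"customer": "A", "days_overdue": 0, "amount": Decimal("9000")},   # current bucket
    {"customer": "B", "days_overdue": 12, "amount": Decimal("4000")},
    {"customer": "C", "days_overdue": 45, "amount": Decimal("6500")},
    {"customer": "D", "days_overdue": 70, "amount": Decimal("40")},    # long tail
]
shortlist = narrow(balances, min_amount=Decimal("100"))
```

The sketch only shows the selection. On a live run the narrowing has to travel with the call, because an overflowed response leaves nothing to filter afterwards.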

The same rule applies to AP aging, which comes from the detail report: narrow it by vendor or due date. It is the smaller report of the two, but it grows the same way.
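
A minimal sketch of bucketing AP detail rows while holding vendor credits apart, so no overdue bucket can go negative. The 30-day bucket edges, the row keys, and the convention that credits carry a negative balance are assumptions.

```python
from datetime import date
from decimal import Decimal

# Assumed bucket edges: (label, last day overdue that falls in the bucket).
EDGES = [("current", 0), ("1-30", 30), ("31-60", 60), ("61-90", 90)]


def bucket_ap(rows, as_of):
    """Return (totals per aging bucket, total vendor credits)."""
    buckets = {label: Decimal(0) for label, _ in EDGES}
    buckets["91+"] = Decimal(0)
    credits = Decimal(0)
    for row in rows:
        balance = row["open_balance"]  # hypothetical key
        if balance < 0:
            # Assumed vendor credit: report it separately, never net it.
            credits -= balance
            continue
        days = (as_of - row["due_date"]).days
        label = next((name for name, last in EDGES if days <= last), "91+")
        buckets[label] += balance
    return buckets, credits


# Made-up rows for illustration.
ap_rows = [
    {"due_date": date(2024, 7, 10), "open_balance": Decimal("200")},
    {"due_date": date(2024, 6, 15), "open_balance": Decimal("500")},
    {"due_date": date(2024, 3, 1), "open_balance": Decimal("300")},
    {"due_date": date(2024, 6, 20), "open_balance": Decimal("-900")},
]
buckets, credits = bucket_ap(ap_rows, as_of=date(2024, 6, 30))
```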

### Sales by customer double-counts parent customers

The sales-by-customer summary returns two rows for any customer with sub-customers or jobs underneath it: a summary row for the parent, and a separate total row for the same parent. They carry the same figure. The report's own top-customer list contains both.

Read naively, this puts a customer in your rankings twice — once under its own name and once as "Total for" that name — and overstates every concentration figure you compute from it.

Drop rows whose metadata type marks them as a total before you rank, sum, or compute concentration. Keep the parent summary row; it is the real one. Concentration built on unfiltered rows is wrong every time, not occasionally.
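
A minimal sketch of the filter, assuming top-level customer rows whose type sits at `metadata["type"]` with the value `"total"`. Those key names and the figures are illustrative; check them against the actual response.

```python
from decimal import Decimal

# Made-up rows; the metadata keys and values are assumptions.
sales = [
    {"name": "Acme", "amount": Decimal("600"), "metadata": {"type": "summary"}},
    {"name": "Total for Acme", "amount": Decimal("600"), "metadata": {"type": "total"}},
    {"name": "Birch", "amount": Decimal("300"), "metadata": {"type": "data"}},
    {"name": "Cedar", "amount": Decimal("100"), "metadata": {"type": "data"}},
]


def concentration(rows):
    """Rank customers by share of sales after dropping rollup total rows."""
    real = [r for r in rows if r["metadata"]["type"] != "total"]
    grand_total = sum((r["amount"] for r in real), Decimal(0))
    if not grand_total:
        return []
    ranked = sorted(real, key=lambda r: r["amount"], reverse=True)
    return [(r["name"], r["amount"] / grand_total) for r in ranked]


shares = concentration(sales)
```

Filtered, Acme holds 600 of 1,000, or 60%. Unfiltered, its two rows hold 1,200 of 1,600, or 75%.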

---

## HubSpot — pipeline and customers

| Metric family | Where it comes from |
|---|---|
| Deal counts by stage | CRM deals search |
| Win rate, cycle time | Deals with close dates and outcomes |
| Weighted pipeline | Deal value times stage probability |
| New contacts, lead sources | Contacts with create date and source property |
| Deal owner performance | Deals grouped by owner |

**Watch out:** CRM deal values are forecasts. When a report mixes CRM and accounting data, revenue always comes from the books. Say which source each number came from.
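
A minimal sketch of the three computed pipeline metrics. Win rate is won over all closed deals and cycle time is the median days from create to close on won deals. The stage names, probabilities, field names, and deals are hypothetical, not HubSpot properties.

```python
from datetime import date
from decimal import Decimal
from statistics import median

# Hypothetical stage probabilities; use the ones configured in the CRM.
STAGE_PROBABILITY = {"qualified": Decimal("0.2"), "proposal": Decimal("0.5")}

# Made-up deals for illustration.
deals = [
    {"stage": "qualified", "amount": Decimal("10000")},
    {"stage": "proposal", "amount": Decimal("4000")},
    {"stage": "won", "amount": Decimal("3000"),
     "created": date(2024, 1, 1), "closed": date(2024, 1, 31)},
    {"stage": "lost", "amount": Decimal("2000"),
     "created": date(2024, 1, 5), "closed": date(2024, 2, 1)},
]


def pipeline_metrics(deals):
    won = [d for d in deals if d["stage"] == "won"]
    lost = [d for d in deals if d["stage"] == "lost"]
    closed = len(won) + len(lost)
    # Weighted pipeline covers open stages only and is a forecast, not revenue.
    weighted = sum(
        (d["amount"] * STAGE_PROBABILITY[d["stage"]]
         for d in deals if d["stage"] in STAGE_PROBABILITY),
        Decimal(0),
    )
    cycle_days = [(d["closed"] - d["created"]).days for d in won]
    return {
        "weighted_pipeline": weighted,
        "win_rate": len(won) / closed if closed else None,
        "median_cycle_days": median(cycle_days) if cycle_days else None,
    }


metrics = pipeline_metrics(deals)
```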

---

## Payment processors

| Source | What it's good for |
|---|---|
| PayPal | Settlements, fees, disputes, transaction detail |
| Stripe | Settlements, fees, refunds, subscription revenue |
| Square | In-person sales, per-location splits, tips |

**Double-count risk.** A Shopify order settled through Stripe appears in both. Pick one system as the revenue source per report, state the choice in the summary, and use the other only for fees and timing.
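
A minimal sketch of the rule, assuming Shopify is chosen for revenue and Stripe supplies fees only. The record shapes and amounts are hypothetical.

```python
from decimal import Decimal

# Made-up records: the same two orders, seen once by each system.
shopify_orders = [{"total": Decimal("120")}, {"total": Decimal("80")}]
stripe_charges = [
    {"gross": Decimal("120"), "fee": Decimal("3.78")},
    {"gross": Decimal("80"), "fee": Decimal("2.62")},
]


def sales_summary(orders, charges):
    """Take revenue from one system and fees from the other."""
    revenue = sum((o["total"] for o in orders), Decimal(0))
    # The processor's gross is deliberately ignored: it repeats the orders.
    fees = sum((c["fee"] for c in charges), Decimal(0))
    return {"revenue": revenue, "fees": fees, "revenue_source": "Shopify"}


summary = sales_summary(shopify_orders, stripe_charges)
```

Adding Stripe's gross to the Shopify total would report 400 for 200 of real sales.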

---

## Shopify

Orders, SKU-level revenue, variant performance, fulfillment status, refunds. Best source for anything grouped by product.

COGS usually is not in Shopify. Margin metrics need QuickBooks or an uploaded cost file.
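
A minimal sketch of joining SKU revenue to an outside cost source, leaving margin empty where no cost exists rather than treating the cost as zero. The field names, SKUs, and figures are assumptions.

```python
from decimal import Decimal

# Made-up SKU sales and unit costs; the keys are hypothetical.
sku_sales = [
    {"sku": "MUG-1", "units": 10, "revenue": Decimal("200")},
    {"sku": "HAT-2", "units": 5, "revenue": Decimal("150")},
]
unit_costs = {"MUG-1": Decimal("8")}  # no cost on file for HAT-2


def margin_by_sku(sales, costs):
    """Return gross margin per SKU, or None when it cannot be computed."""
    margins = {}
    for row in sales:
        cost = costs.get(row["sku"])
        if cost is None or not row["revenue"]:
            margins[row["sku"]] = None
            continue
        cogs = cost * row["units"]
        margins[row["sku"]] = (row["revenue"] - cogs) / row["revenue"]
    return margins


margins = margin_by_sku(sku_sales, unit_costs)
```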

---

## NetSuite

Common at the larger end of the segment. Same metric families as the QuickBooks section via `ns_runReport` and `ns_runCustomSuiteQL`, plus item-level COGS and inventory valuation.

---

## Xero

Same metric families as the QuickBooks section, from `get_profit_and_loss` (revenue, expenses, net income, by period), `get_aged_receivables` (AR aging, same aging-constraint rules), and `get_bills` (AP). The organisation record supplies the base currency and financial year, so period references resolve against the business's year end.

---

## Ramp and Expensify

Card spend, expense categories, receipts, reimbursements. Useful for expense-side reports and for catching spend that has not yet hit the books.

**Ramp** also carries real business and treasury account balances with history, plus vendor bill detail and natural-language spend analytics. Its write actions (approve or reject a bill, mark a bill ready to sync) belong to `ap-processor`, never to a report. A report only reads from Ramp.

**Expensify is read-only search.** Expense reports, individual expenses, invoices, trips, category-grouped totals, and approval-state statuses. Receipt substantiation is a first-class filter: "expenses over USD 75 with no receipt attached" is a real query and a genuinely useful report.
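
A minimal sketch of what that receipt query selects, written as a local filter. The field names and expenses are hypothetical, not Expensify's search syntax.

```python
from decimal import Decimal

# Made-up expenses; the keys are assumptions.
expenses = [
    {"id": 1, "amount": Decimal("120"), "currency": "USD", "has_receipt": False},
    {"id": 2, "amount": Decimal("75"), "currency": "USD", "has_receipt": False},
    {"id": 3, "amount": Decimal("300"), "currency": "USD", "has_receipt": True},
]


def missing_receipts(expenses, threshold=Decimal("75"), currency="USD"):
    """Expenses strictly over the threshold with no receipt attached."""
    return [
        e for e in expenses
        if e["currency"] == currency and e["amount"] > threshold and not e["has_receipt"]
    ]


flagged = missing_receipts(expenses)
```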

**Reimbursements appear in both Ramp and Expensify.** Pick one as the reimbursement source per report, say which, and use the other only for detail it uniquely holds. This is the same rule the payment processors follow.

---

## MYOB

The ledger for MYOB shops. **Read-only.** Same P&L and receivables shape as QuickBooks, with three hard limits and one period rule, listed under the table. State the limits in the report rather than discovering them mid-run.

| Metric family | Where it comes from |
|---|---|
| Revenue, expenses, net profit | P&L, with monthly or quarterly breakdown and prior-year comparison |
| AR aging by customer | Outstanding customer balances, with at-risk flags |
| AP | Outstanding payables |
| Sales totals | Sales invoice totals |
| Payment terms | Standard payment terms |

- **No bank or cash balances.** MYOB gives the AR and AP legs, never cash on hand. A cash-position metric sourced from MYOB is not available — say so rather than substituting AR.
- **No customer contact detail.** Names and balances only.
- **Three financial years.** Reporting covers the current and prior two financial years. A four-year comparison is not available; say so instead of returning a short series that looks complete.
- Any period reference — "last quarter", "FYTD" — means the *business financial year* unless the owner says calendar. Resolve the financial-year dates once and reuse them across the run.
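
A minimal sketch of resolving those dates once per run, assuming the financial year starts on the first of a known month and "last quarter" means the last completed financial quarter. The helper names and the July start are illustrative.

```python
from datetime import date, timedelta


def add_months(first_of_month, n):
    """Shift a first-of-month date by n months (n may be negative)."""
    index = first_of_month.year * 12 + first_of_month.month - 1 + n
    return date(index // 12, index % 12 + 1, 1)


def resolve_periods(today, fy_start_month):
    """Resolve period references against the business financial year."""
    year = today.year if today.month >= fy_start_month else today.year - 1
    fy_start = date(year, fy_start_month, 1)
    months_in = (today.month - fy_start_month) % 12
    quarter_start = add_months(fy_start, months_in // 3 * 3)
    return {
        "fytd": (fy_start, today),
        "last_quarter": (add_months(quarter_start, -3), quarter_start - timedelta(days=1)),
        # Current plus two prior financial years.
        "earliest_available": add_months(fy_start, -24),
    }


# Hypothetical business with a July year start.
periods = resolve_periods(date(2024, 8, 15), fy_start_month=7)
```

A request that starts before `earliest_available` is the four-year case: say it is not available.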

---

## Zoho Books

The ledger for Zoho shops. Document-level reads, no report endpoints; the metric families are assembled from lists, and the report says so.

| Metric family | Where it comes from |
|---|---|
| Revenue (invoiced) | `list_invoices` by date range with `response_option=3` for the summed total; by customer via `customer_id`, by item via `item_id` |
| Expenses | `list_expenses` by date range, grouped on `account_name` or `vendor_name` |
| AR aging | `list_invoices` with `status=overdue`, bucketed on `due_date`; `list_contacts` with `filter_by=Invoice.OverDue` for per-customer `outstanding_receivable_amount` |
| AP (open commitments) | `list_purchase_orders` open, plus `list_expenses` with `status=unbilled` |
| Cash position | `list_bank_accounts` — `current_balance` per active account |
| Sales by customer / product | `list_invoices` grouped by `customer_name` or by line `item_name`; `list_sales_orders` for orders not yet invoiced |
| Payroll expense | Not available — no P&L. Take it from the payroll connector (`month-end-prep` Step 5a) or an export |

- **No P&L, cash-flow, or aging report endpoints.** "Net income" is invoiced revenue minus recorded expenses, labelled as such; a true P&L comes from the Reports export.
- **No bill object and no vendor payments.** AP is purchase orders and expenses only.
- **No bank-transaction feed.** Balances only, with an `uncategorized_transactions` count per account.
- The organisation record (`get_organization`) supplies `country_code`, `currency_code`, and `fiscal_year_start_month`, so period references resolve against the business's year end.
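
A minimal sketch of assembling the "net income" stand-in from list results, with the label attached so it cannot pass as a true P&L figure. `account_name` comes from the table above, `total` is the field that `list_expenses` results are summed on, and the figures are made up.

```python
from collections import defaultdict
from decimal import Decimal


def zoho_net_income(invoiced_total, expenses):
    """Invoiced revenue minus recorded expenses, grouped by account."""
    by_account = defaultdict(Decimal)
    for expense in expenses:
        by_account[expense["account_name"]] += expense["total"]
    spent = sum(by_account.values(), Decimal(0))
    return {
        "label": "invoiced minus recorded, not a P&L",
        "value": invoiced_total - spent,
        "expenses_by_account": dict(by_account),
    }


# Made-up figures for illustration.
result = zoho_net_income(
    Decimal("9000"),
    [
        {"account_name": "Rent", "total": Decimal("2000")},
        {"account_name": "Supplies", "total": Decimal("300")},
        {"account_name": "Supplies", "total": Decimal("200")},
    ],
)
```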

---

## The uploaded-file path

**This is a first-class mode, not a degraded one.** A large share of owners have tool sprawl and no clean connector.

When no connector covers a metric:

1. Say plainly what you need: "Export your sales report for the period and drop it here."
2. Accept CSV or XLSX. Read the header row and map columns to the spec's metrics.
3. If a needed column is absent, name it specifically — "there's no cost column, so I can't compute margin" — rather than silently dropping the metric.
4. Record the file's column mapping in the saved spec so the next run can reuse it.
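
Steps 2 to 4 can be sketched for a CSV as follows. The alias table, field names, and sample file are hypothetical; an XLSX upload would need a spreadsheet reader in place of `csv`.

```python
import csv
import io

# Hypothetical header aliases for each field the spec needs.
ALIASES = {
    "date": {"date", "order date"},
    "revenue": {"revenue", "net sales", "total"},
    "cost": {"cost", "cogs", "unit cost"},
}


def map_columns(text, needed):
    """Return (field -> file header, fields with no matching column)."""
    header = next(csv.reader(io.StringIO(text)), [])
    mapping, missing = {}, []
    for field in needed:
        match = next((h for h in header if h.strip().lower() in ALIASES[field]), None)
        if match is None:
            missing.append(field)  # name these to the owner, never drop silently
        else:
            mapping[field] = match
    return mapping, missing


# Made-up upload with no cost column.
upload = "Order Date,Net Sales\n2024-05-01,120.00\n"
mapping, missing = map_columns(upload, ["date", "revenue", "cost"])
```

`mapping` is what goes into the saved spec; `missing` is what the owner hears about.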

A report built from a file is a real report. Deliver the same chat summary and the same workbook.

---

## Parallel-pull rule

Every source call goes out in one batch. Reports commonly touch four or five systems, and serial pulls turn a thirty-second skill into a two-minute wait that owners will not sit through twice.

Record failures internally. Surface them in the report appendix, never mid-stream.
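
A minimal sketch of the rule using a thread pool: submit every pull first, then collect results, and keep failures aside for the appendix. The source functions are hypothetical stand-ins for connector calls.

```python
from concurrent.futures import ThreadPoolExecutor


def pull_all(sources):
    """Run every pull concurrently; return (results, failures) by source name."""
    results, failures = {}, {}
    with ThreadPoolExecutor(max_workers=max(1, len(sources))) as pool:
        # All calls are submitted before any result is awaited.
        futures = {name: pool.submit(fn) for name, fn in sources.items()}
        for name, future in futures.items():
            try:
                results[name] = future.result()
            except Exception as exc:
                failures[name] = str(exc)  # held for the appendix
    return results, failures


# Hypothetical stand-ins for real connector calls.
def pull_ledger():
    return {"revenue": 1000}


def pull_crm():
    raise ConnectionError("auth error")


results, failures = pull_all({"ledger": pull_ledger, "crm": pull_crm})
```

Total wait is roughly the slowest single source rather than the sum of all of them, and one failed source does not block the rest.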
