# Gotchas

Failure modes that produce a report that looks right and is quietly wrong. These are the dangerous ones, because owners forward these reports to banks, boards, and accountants.

---

## Gotcha: partial period compared against a full one

**Why it matters:** On July 27, month-to-date sales set against the last full month look like a collapse of nearly 20%. They aren't one. Owners have made staffing decisions off this mistake.

### Bad

```
Sales — USD 21,400, down 19% vs. June
```

June was a full 30 days. July so far is 27, three days fewer. The comparison is meaningless, and the owner reads it as a crisis.

### Good

```
Sales — USD 21,400 month-to-date through Jul 27
        (June through the 27th: USD 19,800, up 8%)
```

Same data, honest comparison, opposite conclusion.
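
A minimal sketch of the like-for-like comparison, assuming sales arrive as `(date, amount)` pairs in whole dollars. The function names, the year, the individual sale dates, and the USD 6,600 late-June amount are hypothetical, chosen so the totals match the example.

```python
import calendar
from datetime import date


def prior_month_window(as_of):
    """Return (first day, matching cutoff day) of the month before as_of."""
    if as_of.month > 1:
        year, month = as_of.year, as_of.month - 1
    else:
        year, month = as_of.year - 1, 12
    last_day = calendar.monthrange(year, month)[1]
    # Clamp the cutoff so that Mar 30 maps to the last day of February.
    return date(year, month, 1), date(year, month, min(as_of.day, last_day))


def total_between(sales, start, end):
    """Sum the amounts dated from start through end, inclusive."""
    return sum(amount for day, amount in sales if start <= day <= end)


def month_to_date_change(sales, as_of):
    """Return (current, prior, percent change); percent is None with no baseline."""
    current = total_between(sales, as_of.replace(day=1), as_of)
    prior = total_between(sales, *prior_month_window(as_of))
    change = (current - prior) / prior * 100 if prior else None
    return current, prior, change


# Hypothetical rows: dates, year, and the late-June amount are assumptions.
sales = [
    (date(2026, 6, 10), 19_800),
    (date(2026, 6, 30), 6_600),  # after the cutoff, so it is excluded
    (date(2026, 7, 15), 21_400),
]
current, prior, change = month_to_date_change(sales, date(2026, 7, 27))
print(current, prior, round(change))  # 21400 19800 8
```

This is for partial periods only. Once the month closes, compare full month to full month.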

---

## Gotcha: the same sale counted twice

**Why it matters:** A Shopify order settled through Stripe and recorded in QuickBooks exists in three systems. Summing across connected sources counts it once per system, which can double or triple reported revenue.

### Bad

```
Pull revenue from QuickBooks + Shopify + Stripe, sum all three.
Report shows USD 129,000. Actual revenue was USD 43,000.
```

### Good

```
Pick one system as the revenue source. Say which:

Revenue — USD 43,000 (source: QuickBooks; Shopify and Stripe used for
          fulfillment and fee detail only)
```

Rule of thumb: the books are the revenue source when connected. Processors supply fees and timing. Storefronts supply product-level splits.
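
One way to sketch that rule, assuming each connected system has already returned a revenue total for the period. `pick_revenue` is a hypothetical helper, and refusing to guess when the books aren't connected is an assumption, not something the rule spells out.

```python
def pick_revenue(totals, books="QuickBooks"):
    """Return (source, revenue) from exactly one system. Never sums sources."""
    if books in totals:
        return books, totals[books]
    if len(totals) == 1:
        # Only one system is connected, so nothing can be double counted.
        return next(iter(totals.items()))
    # Assumption: with no books and no single candidate, stop rather than guess.
    raise ValueError("no single revenue source; choose one explicitly")


# Illustrative totals: the same USD 43,000 of sales as seen by three systems.
totals = {"QuickBooks": 43_000, "Shopify": 43_000, "Stripe": 43_000}
source, revenue = pick_revenue(totals)
print(f"Revenue: USD {revenue:,} (source: {source})")
# Revenue: USD 43,000 (source: QuickBooks)
```

Returning the source name alongside the figure keeps the label from getting lost before it reaches the report.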

---

## Gotcha: a group disappears instead of showing zero

**Why it matters:** If Portland sold nothing this week and the row vanishes, the owner assumes the data is broken and goes looking. A zero is information; a missing row is noise.

### Bad

```
Sales by location:
  Salem      USD 18,200
  Eugene     USD 19,000
```

Portland existed last week. Where did it go?

### Good

```
Sales by location:
  Salem      USD 18,200
  Eugene     USD 19,000
  Portland   USD 0        (no sales recorded this period)
```
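
The row vanishes because grouping only sees locations that had a sale. A minimal sketch of the fix, assuming a list of known locations is available (from a prior run, for example) and sales arrive as `(location, amount)` pairs; `location_lines` is a hypothetical name.

```python
def location_lines(rows, known_locations):
    """Render one line per location, including locations with no rows."""
    # Seed every known location at zero so none can drop out of the grouping.
    totals = dict.fromkeys(known_locations, 0)
    seen = set()
    for location, amount in rows:
        # .get also admits a new location that is not on the known list.
        totals[location] = totals.get(location, 0) + amount
        seen.add(location)

    lines = ["Sales by location:"]
    for location, amount in totals.items():
        note = "" if location in seen else "(no sales recorded this period)"
        lines.append(f"  {location:<10} USD {amount:<8,} {note}".rstrip())
    return lines


# Assumption: the known-location list comes from outside this period's data.
lines = location_lines(
    [("Salem", 18_200), ("Eugene", 19_000)],
    ["Salem", "Eugene", "Portland"],
)
print("\n".join(lines))
```

A zero is only honest if the data source actually answered. If Portland's data failed to load, the row should say n/a instead.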

---

## Gotcha: grouped rows don't tie to the total

**Why it matters:** An owner who adds up your rows and gets a number different from your total stops trusting every report you produce after that.

### Bad

Publish the total and the breakdown without checking that they agree.

### Good

Check that the rows sum to the total before delivering. If they genuinely don't tie, say why:

```
Sales by location sums to USD 41,900. Total sales is USD 43,200.
The USD 1,300 gap is unallocated invoices with no location set.
```

Naming the gap builds more trust than hiding it.
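
A sketch of the tie-out check, assuming integer amounts and a separately queried total for invoices with no location. `tie_out_note` and the per-location split are hypothetical; only the sums come from the example.

```python
def tie_out_note(breakdown, total, unallocated):
    """Return None if the rows tie to the total, else a note naming the gap."""
    subtotal = sum(breakdown.values())
    gap = total - subtotal
    if gap == 0:
        return None
    head = f"Sales by location sums to USD {subtotal:,}. Total sales is USD {total:,}."
    if gap == unallocated:
        return f"{head} The USD {gap:,} gap is unallocated invoices with no location set."
    # The cause is not confirmed, so report the gap without inventing a reason.
    return f"{head} The USD {abs(gap):,} gap is unexplained."


# Hypothetical split that sums to 41,900.
breakdown = {"Salem": 18_200, "Eugene": 19_000, "Portland": 4_700}
note = tie_out_note(breakdown, total=43_200, unallocated=1_300)
print(note)
```

Integer amounts (whole dollars here, cents in practice) keep the equality checks exact, which floating-point sums would not guarantee.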

---

## Gotcha: re-interviewing about a saved report

**Why it matters:** The whole promise of this skill is "describe it once." Asking the same five questions every month breaks that promise, and the owner stops using the skill.

### Bad

```
Owner: "Run the Monday report."
Claude: "Sure — which metrics would you like, and what period should it cover?"
```

### Good

```
Owner: "Run the Monday report."
Claude: [reads saved_reports.md, finds it, runs it]
        "Monday operating pack — week of Jul 20..."
```

Always read `saved_reports.md` first.
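
A rough sketch of that lookup order. It starts from reports already read out of `saved_reports.md`; `next_step` is a hypothetical stand-in that matches on cadence only.

```python
def next_step(saved, keyword):
    """Return (action, matching report names) for a request keyword."""
    matches = [name for name, cadence in saved if keyword.lower() == cadence.lower()]
    if len(matches) == 1:
        return "run", matches
    if matches:
        # Several candidates: ask which one, not the full set of questions.
        return "confirm", matches
    return "interview", matches


# Hypothetical saved reports, as (name, cadence) pairs.
saved = [("Monday operating pack", "Monday")]
print(next_step(saved, "Monday"))  # ('run', ['Monday operating pack'])
```

The interview is the last branch, reached only when nothing saved matches.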

---

## Gotcha: a plausible number filled in for a missing one

**Why it matters:** This is the most serious failure in the skill. A report is a document owners act on and forward. An invented figure that looks reasonable can survive several hands before anyone catches it.

### Bad

```
Labor — approximately 30% of revenue
```

Where did that come from? Nowhere. Payroll accounts didn't return.

### Good

```
Labor — n/a (QuickBooks payroll accounts unavailable this run)
```

Never estimate, never round toward a guess, never carry last period's figure forward silently.
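
A minimal sketch of keeping "missing" distinct from "zero", assuming a failed pull is represented as `None`. `labor_line`, its arguments, and the wording of the no-revenue message are hypothetical.

```python
def labor_line(payroll, revenue):
    """Render labor as a share of revenue, or n/a with the reason."""
    # Assumption: None means the source did not return; 0 is a real value.
    if payroll is None:
        return "Labor: n/a (QuickBooks payroll accounts unavailable this run)"
    if not revenue:
        # Covers both missing and zero revenue: no ratio can be computed.
        return "Labor: n/a (no revenue figure to divide by)"
    return f"Labor: {payroll / revenue:.0%} of revenue"


print(labor_line(None, 43_000))
# Labor: n/a (QuickBooks payroll accounts unavailable this run)
```

There is deliberately no default value and no fallback to a prior period, so a gap has no path to becoming a number.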

---

## Gotcha: leading with the table

**Why it matters:** Owners ask for a report because they have a decision to make. A wall of numbers puts the analysis back on them, which is the job they were trying to hand off.

### Bad

Open with a 40-row table, then a summary underneath it.

### Good

Open with the one sentence that matters, then three headline metrics and three findings. Everything else goes in the workbook.
