# Output Template

Every run produces two artifacts: a chat summary, then an XLSX workbook. The summary is the product. The workbook is the appendix.

---

## The chat summary

```
## <Report name> — <period>

<One sentence: the single most important thing this report says.>

**<Metric 1>** — <value>, <delta versus comparison>
**<Metric 2>** — <value>, <delta versus comparison>
**<Metric 3>** — <value>, <delta versus comparison>

### What stands out

- <Finding, naming the specific record or group and the number>
- <Finding>
- <Finding>

### Worth a look

- <Anything that needs a decision, with the suggested next step>

<Workbook attached. Tabs: summary, one per metric group, raw data.>
```

Three findings maximum. A summary with nine bullets is a table with extra steps.
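
If the summary is assembled in code, the cap can be enforced rather than remembered. A minimal sketch, assuming values and deltas arrive as already formatted strings; `render_summary` and its parameters are hypothetical names.

```python
DASH = "\u2014"  # the separator the template puts between a label and its value
MAX_FINDINGS = 3


def render_summary(report, period, headline, metrics, findings, decisions, tabs):
    """Hypothetical helper: fill the chat summary template.

    metrics is a list of (name, value, delta) string triples.
    """
    if len(findings) > MAX_FINDINGS:
        # Fail loudly so the caller chooses what to cut, not the list order.
        raise ValueError(f"{len(findings)} findings, maximum is {MAX_FINDINGS}")

    lines = [f"## {report} {DASH} {period}", "", headline, ""]
    lines += [f"**{name}** {DASH} {value}, {delta}" for name, value, delta in metrics]
    lines += ["", "### What stands out", ""]
    lines += [f"- {finding}" for finding in findings]
    lines += ["", "### Worth a look", ""]
    lines += [f"- {decision}" for decision in decisions]
    lines += ["", f"Workbook attached. Tabs: {', '.join(tabs)}."]
    return "\n".join(lines)


summary = render_summary(
    report="Monday operating pack",
    period="week of Jul 20",
    headline="Portland is the only location below last year.",
    metrics=[("Sales", "USD 43,200", "up 2% vs. same week last year")],
    findings=["Portland did USD 6,100, down 22% year over year."],
    decisions=["Portland's drop is four weeks running now. Worth a look at staffing or local competition."],
    tabs=["summary", "sales by location", "raw data"],
)
print(summary)
```

Raising instead of slicing to the first three keeps the important finding from being dropped just because it was computed last.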

---

## Worked example

```
## Monday operating pack — week of Jul 20

Portland is the only location below last year, and it's the reason total sales are flat.

**Sales** — USD 43,200, up 2% vs. same week last year
**AR past 30 days** — USD 18,400 across 6 invoices
**Labor** — 31% of revenue, up from 28%

### What stands out

- Portland did USD 6,100, down 22% year over year. Every other location is up.
- Labor crossed 30% for the first time in nine weeks, driven by overtime at Salem.
- Acme Corp owes USD 4,200, now 47 days past due, with no payment since May 12.

### Worth a look

- Portland's drop has now run four weeks, so it is not a one-week blip. Check
  staffing and local competition before it becomes the quarter's story.

Workbook attached. Tabs: summary, sales by location, AR aging, labor detail, raw data.
```

Notice what the summary does: it names the location, gives the number, states the trend length, and proposes a next step. "Sales were mixed" would have said nothing.
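
The example also phrases two kinds of delta differently: amounts get a percent change, while a share such as labor shows both levels. A rough sketch of that split, with hypothetical helper names; the prior-year amounts (42,350 and 7,820) are made-up inputs chosen only to reproduce the stated percentages.

```python
def format_change(current, prior, label):
    """Hypothetical helper: percent change for an amount, rounded to a whole percent."""
    if prior == 0:
        return "n/a (prior value is zero)"  # percent change is undefined here
    pct = round((current - prior) / abs(prior) * 100)
    if pct == 0:
        return f"flat {label}"
    return f"{'up' if pct > 0 else 'down'} {abs(pct)}% {label}"


def format_share(current, prior, base):
    """Hypothetical helper: show both levels for a value that is already a ratio."""
    now, before = round(current * 100), round(prior * 100)
    if now == before:
        return f"{now}% of {base}, unchanged"
    return f"{now}% of {base}, {'up' if now > before else 'down'} from {before}%"


# Assumption: 42,350 and 7,820 are illustrative prior-year figures.
sales = format_change(43_200, 42_350, "vs. same week last year")
portland = format_change(6_100, 7_820, "year over year")
labor = format_share(0.31, 0.28, "revenue")
print(sales)     # up 2% vs. same week last year
print(portland)  # down 22% year over year
print(labor)     # 31% of revenue, up from 28%
```

Run through the percent-change formula, labor's move from 28% to 31% would read "up 11%", which is easy to mistake for 11 points.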

---

## The XLSX workbook

Tab order matters: owners open the first tab and often stop there.

1. **Summary** — the same metrics as the chat summary, as a clean table with comparisons
2. **One tab per metric group** — sales by location, AR aging, labor detail
3. **Raw data** — everything pulled, unmodified, so the owner or their accountant can check the math

Formatting rules that make a workbook usable:

- Header row bold and frozen
- Currency formatted as currency and percentages as percentages, never raw floats
- Deltas in their own column, not jammed into the value cell
- Negative numbers in parentheses or red, consistently
- A footer row on each tab naming the source and the pull timestamp

Build the workbook with a script rather than assembling cells by hand. It is faster, and next month's run produces the same layout.
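
One way to encode the tab order and formatting rules in such a script. A minimal sketch, assuming `openpyxl` as the writer (the library choice is an assumption) and parentheses for negatives; `Tab`, the helper names, the source label, and the timestamp are hypothetical.

```python
from dataclasses import dataclass
from datetime import datetime

# Excel number formats: positive section; negative section in parentheses.
CURRENCY = '"USD" #,##0;("USD" #,##0)'
PERCENT = "0%;(0%)"


@dataclass
class Tab:
    """Hypothetical tab description. A cell is a value or a (value, format) pair."""
    title: str
    header: list
    rows: list
    source: str


def order_tabs(summary, groups, raw):
    """Summary first, one tab per metric group, raw data last."""
    return [summary, *groups, raw]


def tab_rows(tab, pulled_at):
    """Header, data rows, then a footer naming the source and pull time."""
    footer = [f"Source: {tab.source}. Pulled {pulled_at:%Y-%m-%d %H:%M}."]
    return [tab.header, *tab.rows, footer]


def write_workbook(path, summary, groups, raw, pulled_at):
    # Assumption: openpyxl is installed. Imported here so the layout
    # helpers above work without it.
    from openpyxl import Workbook
    from openpyxl.styles import Font

    wb = Workbook()
    wb.remove(wb.active)  # drop the default empty sheet
    for tab in order_tabs(summary, groups, raw):
        ws = wb.create_sheet(tab.title)
        for r, row in enumerate(tab_rows(tab, pulled_at), start=1):
            for c, item in enumerate(row, start=1):
                value, fmt = item if isinstance(item, tuple) else (item, None)
                cell = ws.cell(row=r, column=c, value=value)
                if fmt:
                    cell.number_format = fmt  # the cell stays numeric
                if r == 1:
                    cell.font = Font(bold=True)
        ws.freeze_panes = "A2"  # freeze everything above row 2
    wb.save(path)


# The delta gets its own column. Source and timestamp are illustrative.
sales_tab = Tab(
    title="Sales by location",
    header=["Location", "Sales", "Delta vs. last year"],
    rows=[["Portland", (6100, CURRENCY), (-0.22, PERCENT)]],
    source="Square",
)
rows = tab_rows(sales_tab, datetime(2026, 7, 20, 8, 0))
```

Formats travel with each cell rather than each column because the summary tab mixes currency and percentages in one value column.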

---

## When data is missing

Never omit a metric silently. A missing row sends the owner hunting for a data problem. Keep the row, mark it n/a, and say why:

```
**Labor** — n/a (QuickBooks payroll accounts unavailable this run)
```

Then list every unavailable source once, at the bottom:

```
Not available this run: QuickBooks payroll accounts, Square (auth expired).
Everything else pulled clean.
```
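
Both pieces can come from one record of failed sources, so the rows and the closing note cannot disagree. A minimal sketch, assuming each metric depends on a single source; `render_metrics`, the `failures` mapping, and the "QuickBooks AR" source name are hypothetical.

```python
DASH = "\u2014"  # the separator the template puts between a label and its value


def render_metrics(metrics, failures):
    """Hypothetical helper: one line per metric, plus a note on failed sources.

    metrics is a list of (name, source, value) triples.
    failures maps each failed source to a short reason, or "" if none is known.
    """
    lines = []
    for name, source, value in metrics:
        if source in failures:  # keep the row and explain the gap
            value = f"n/a ({source} unavailable this run)"
        lines.append(f"**{name}** {DASH} {value}")
    if failures:
        # Dict keys are unique, so each source is listed exactly once.
        listed = ", ".join(
            f"{source} ({reason})" if reason else source
            for source, reason in failures.items()
        )
        lines += ["", f"Not available this run: {listed}.", "Everything else pulled clean."]
    return lines


# Assumption: the metric-to-source mapping below is illustrative.
lines = render_metrics(
    metrics=[
        ("Sales", "Square", None),
        ("AR past 30 days", "QuickBooks AR", "USD 18,400 across 6 invoices"),
        ("Labor", "QuickBooks payroll accounts", None),
    ],
    failures={"QuickBooks payroll accounts": "", "Square": "auth expired"},
)
print("\n".join(lines))
```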

---

## Partial periods

A month-to-date figure compared against a full prior month always looks like a collapse. Either compare like-for-like, or label it:

```
**Sales** — USD 21,400 month-to-date through Jul 27 (prior month same-day: USD 19,800, up 8%)
```

Never show a partial period against a full one without saying so. That single mistake has sent owners into a panic over a number that was fine.
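
The like-for-like comparison comes down to cutting the prior month at the same day. A minimal sketch, assuming whole-dollar daily totals keyed by date; the function names, the year, and the daily split are hypothetical, picked so the totals match the example line.

```python
import calendar
from datetime import date

DASH = "\u2014"  # the separator the template puts between a label and its value


def same_day_prior_month(day):
    """Same day number one month back, clamped to that month's last day."""
    year, month = (day.year - 1, 12) if day.month == 1 else (day.year, day.month - 1)
    last_day = calendar.monthrange(year, month)[1]
    return date(year, month, min(day.day, last_day))


def month_to_date(daily, through):
    """Sum from the first of the month through the given date, inclusive."""
    start = through.replace(day=1)
    return sum(amount for day, amount in daily.items() if start <= day <= through)


def mtd_line(name, daily, through):
    """Hypothetical helper: a labeled month-to-date line with a same-day comparison."""
    current = month_to_date(daily, through)
    prior = month_to_date(daily, same_day_prior_month(through))
    if prior == 0:
        delta = "change n/a"  # percent change is undefined
    else:
        pct = round((current - prior) / abs(prior) * 100)
        delta = "flat" if pct == 0 else f"{'up' if pct > 0 else 'down'} {abs(pct)}%"
    return (
        f"**{name}** {DASH} USD {current:,} month-to-date through "
        f"{through:%b} {through.day} (prior month same-day: USD {prior:,}, {delta})"
    )


# Assumption: illustrative data. Jun 30 falls after the cutoff and is excluded.
daily = {
    date(2026, 6, 10): 9_800,
    date(2026, 6, 27): 10_000,
    date(2026, 6, 30): 5_000,
    date(2026, 7, 10): 11_400,
    date(2026, 7, 27): 10_000,
}
line = mtd_line("Sales", daily, date(2026, 7, 27))
print(line)
```

Against all of June (USD 24,800 in this made-up data) the same July figure would read as a 14% drop. Clamping is one choice among several: Mar 30 maps to the end of February, so the two windows differ in length and the line should say so.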
