# Report Spec Format

Every report resolves to this structure before any data is pulled. The spec is what gets saved, and it's what makes a report repeatable.

---

## The format

```
Report name:  <short, owner-recognizable>
Cadence:      <one-off | weekly | monthly | quarterly>, <run day, if specified>
Period:       <the window each run covers>
Comparison:   <prior period | same period last year | target | none>
Grouping:     <dimension, or none>

Metrics:
  <name>  =  <formula>  [source]
  <name>  =  <formula>  [source]

Sources:      <connectors used, or "uploaded file">
Notes:        <anything the owner clarified>
```
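
One way to make a spec saveable is to mirror the template as a typed record. This is a minimal sketch; the class names, field names, and the choice of JSON are illustrative and not part of the format itself.

```python
import json
from dataclasses import asdict, dataclass


@dataclass
class Metric:
    # Hypothetical record for one "<name> = <formula> [source]" line.
    name: str
    formula: str
    source: str


@dataclass
class ReportSpec:
    # Hypothetical record with one field per line of the template.
    report_name: str
    cadence: str
    period: str
    comparison: str
    grouping: str
    metrics: list[Metric]
    sources: list[str]
    notes: str = ""

    def to_json(self) -> str:
        # asdict() also converts nested metrics.
        return json.dumps(asdict(self), indent=2)

    @classmethod
    def from_json(cls, text: str) -> "ReportSpec":
        data = json.loads(text)
        # Rebuild Metric objects from the plain dicts that JSON returns.
        data["metrics"] = [Metric(**m) for m in data["metrics"]]
        return cls(**data)


spec = ReportSpec(
    report_name="Monday operating pack",
    cadence="weekly, Monday",
    period="trailing 7 days",
    comparison="same 7 days last year",
    grouping="location",
    metrics=[Metric("Labor percent", "payroll expense / net revenue", "QuickBooks")],
    sources=["QuickBooks"],
    notes="Labor measured against revenue, not total costs (confirmed).",
)

restored = ReportSpec.from_json(spec.to_json())
print(restored == spec)  # True
```

The record holds definitions, not data, so the same saved spec can be rerun against each new period.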

---

## Worked example 1 — the classic

**Owner said:** "Every Monday: sales by location vs last year, AR aging, labor percent."

```
Report name:  Monday operating pack
Cadence:      weekly, Monday
Period:       trailing 7 days
Comparison:   same 7 days last year
Grouping:     location

Metrics:
  Sales          =  sum of invoice totals, excluding tax                     [QuickBooks]
  AR aging       =  open invoices bucketed 0-30 / 31-60 / 61+ days past due  [QuickBooks]
  Labor percent  =  payroll expense / net revenue                            [QuickBooks]

Sources:      QuickBooks
Notes:        Labor measured against revenue, not total costs (confirmed).
              AR aging is company-wide, not split by location.
```

Note what was inferred and what was asked. Metric, grouping, and comparison came straight from the sentence. Only the labor denominator and the AR grouping needed a question.
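
The Monday spec's windows and formulas can be sketched as plain functions. Three readings here are assumptions worth confirming with the owner: the trailing week ends the day before the run, "same 7 days last year" means 52 weeks back so weekdays line up, and invoices not yet due are shown separately. Function names, tuple layouts, and all figures are hypothetical, not QuickBooks output.

```python
from collections import defaultdict
from datetime import date, timedelta
from decimal import Decimal


def report_windows(run_day):
    """Return (current, last_year) as inclusive (start, end) date pairs."""
    end = run_day - timedelta(days=1)  # Assumption: the window ends the day before the run.
    start = end - timedelta(days=6)
    shift = timedelta(weeks=52)  # Assumption: align by weekday, not by calendar date.
    return (start, end), (start - shift, end - shift)


def sales_by_location(invoices, window):
    """Sum invoice totals net of tax; rows are (location, date, total, tax)."""
    start, end = window
    sales = defaultdict(Decimal)
    for location, day, total, tax in invoices:
        if start <= day <= end:
            sales[location] += total - tax
    return dict(sales)


def ar_aging(open_invoices, as_of):
    """Bucket open balances company-wide; rows are (due_date, balance)."""
    buckets = dict.fromkeys(["not yet due", "0-30", "31-60", "61+"], Decimal(0))
    for due, balance in open_invoices:
        days = (as_of - due).days
        if days < 0:
            key = "not yet due"  # Assumption: the spec defines no bucket for these.
        elif days <= 30:
            key = "0-30"
        elif days <= 60:
            key = "31-60"
        else:
            key = "61+"
        buckets[key] += balance
    return buckets


def labor_percent(payroll, net_revenue):
    """Payroll expense / net revenue; None when there is no revenue to divide by."""
    return payroll / net_revenue if net_revenue else None


# Illustrative data only.
monday = date(2024, 6, 10)
current, last_year = report_windows(monday)
invoices = [
    ("North", date(2024, 6, 4), Decimal(110), Decimal(10)),
    ("North", date(2023, 6, 6), Decimal(88), Decimal(8)),
]
sales_now = sales_by_location(invoices, current)
sales_then = sales_by_location(invoices, last_year)
aging = ar_aging(
    [
        (date(2024, 6, 20), Decimal(100)),
        (date(2024, 5, 11), Decimal(200)),  # 30 days past due
        (date(2024, 5, 10), Decimal(300)),  # 31 days past due
        (date(2024, 3, 1), Decimal(400)),
    ],
    monday,
)
print(labor_percent(Decimal(2500), Decimal(10000)))  # 0.25
```

`ar_aging` takes no location argument, which reflects the clarification recorded in Notes.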

---

## Worked example 2 — no connectors

**Owner said:** "I need a monthly report showing which products make the most money."

```
Report name:  Monthly product profitability
Cadence:      monthly, first business day
Period:       prior calendar month
Comparison:   prior month
Grouping:     product

Metrics:
  Revenue       =  sum of line totals by SKU        [uploaded sales CSV]
  Units         =  sum of quantity by SKU           [uploaded sales CSV]
  Gross margin  =  (revenue - COGS) / revenue       [uploaded sales CSV]

Sources:      uploaded file — monthly sales export
Notes:        COGS column must be present in the export. If absent, report
              revenue and units only and say margin is unavailable.
```

The no-connector path produces exactly the same shape of spec. Nothing about the report is degraded except where the data itself is missing.
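
The COGS fallback in Notes can be sketched as a single column check. The column names (`sku`, `quantity`, `line_total`, `cogs`) are assumptions about the export, as is treating `cogs` as the total cost per line rather than per unit; the sample rows are made up.

```python
import csv
import io
from collections import defaultdict
from decimal import Decimal


def product_report(csv_text):
    """Revenue, units, and gross margin by SKU; margin is None when unavailable."""
    reader = csv.DictReader(io.StringIO(csv_text))
    has_cogs = "cogs" in (reader.fieldnames or [])  # Assumed column name.

    totals = defaultdict(lambda: {"revenue": Decimal(0), "units": 0, "cogs": Decimal(0)})
    for row in reader:
        t = totals[row["sku"]]
        t["revenue"] += Decimal(row["line_total"])
        t["units"] += int(row["quantity"])
        if has_cogs:
            t["cogs"] += Decimal(row["cogs"])  # Assumption: cost per line, not per unit.

    report = {}
    for sku, t in totals.items():
        margin = None
        if has_cogs and t["revenue"]:
            margin = (t["revenue"] - t["cogs"]) / t["revenue"]
        report[sku] = {"revenue": t["revenue"], "units": t["units"], "gross_margin": margin}
    return report


# Illustrative exports, with and without the COGS column.
with_cogs = product_report(
    "sku,quantity,line_total,cogs\nA,2,100,60\nA,1,50,30\nB,4,200,50\n"
)
without_cogs = product_report("sku,quantity,line_total\nA,2,100\nA,1,50\n")

print(with_cogs["A"]["gross_margin"])     # 0.4
print(without_cogs["A"]["gross_margin"])  # None
```

Returning `None` rather than assuming zero cost matters: a missing COGS column treated as zero would report a 100% margin on every product.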

---

## Worked example 3 — pipeline, cross-source

**Owner said:** "Show me every month how the pipeline is converting and what it's actually worth."

```
Report name:  Monthly pipeline conversion
Cadence:      monthly
Period:       prior calendar month
Comparison:   prior month
Grouping:     deal stage

Metrics:
  Deals entered     =  count of deals created in period       [HubSpot]
  Deals won         =  count of deals closed-won in period    [HubSpot]
  Win rate          =  deals won / deals resolved             [HubSpot]
  Weighted pipeline =  sum of (deal value x stage probability) [HubSpot]
  Revenue realized  =  invoices paid in period                [QuickBooks]

Sources:      HubSpot, QuickBooks
Notes:        Revenue realized is deliberately from the books, not the CRM.
              CRM deal values are forecasts; invoices are facts.
```
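
A rough sketch of how the five metrics might be computed while keeping the two sources apart. It assumes the win-rate denominator is deals closed-won plus closed-lost within the period, that only open deals count toward the weighted pipeline, and that only the weighted pipeline is split by stage. The `Deal` record, stage names, probabilities, and figures are hypothetical, not HubSpot or QuickBooks fields.

```python
from collections import defaultdict
from dataclasses import dataclass
from datetime import date
from decimal import Decimal
from typing import Optional


@dataclass
class Deal:
    # Hypothetical CRM record.
    value: Decimal
    stage: str
    created: date
    closed: Optional[date] = None


# Hypothetical stage probabilities; real values would come from the CRM.
STAGE_PROBABILITY = {"qualified": Decimal("0.25"), "proposal": Decimal("0.5")}


def pipeline_report(deals, paid_invoices, start, end):
    """deals come from the CRM; paid_invoices are (paid_date, amount) from the books."""

    def in_period(day):
        return day is not None and start <= day <= end

    resolved = [d for d in deals if in_period(d.closed)]  # Assumption: won + lost in period.
    won = sum(1 for d in resolved if d.stage == "closed-won")

    weighted = defaultdict(Decimal)
    for d in deals:
        if d.closed is None:  # Assumption: only open deals are weighted.
            weighted[d.stage] += d.value * STAGE_PROBABILITY[d.stage]

    return {
        "deals_entered": sum(1 for d in deals if in_period(d.created)),
        "deals_won": won,
        "win_rate": won / len(resolved) if resolved else None,
        "weighted_pipeline": dict(weighted),
        # Uses invoices only; deal values never enter this figure.
        "revenue_realized": sum(
            (amount for paid, amount in paid_invoices if in_period(paid)), Decimal(0)
        ),
    }


# Illustrative data only.
deals = [
    Deal(Decimal(10000), "proposal", date(2024, 5, 3)),
    Deal(Decimal(4000), "qualified", date(2024, 4, 20)),
    Deal(Decimal(6000), "closed-won", date(2024, 5, 2), date(2024, 5, 28)),
    Deal(Decimal(5000), "closed-lost", date(2024, 4, 10), date(2024, 5, 15)),
    Deal(Decimal(8000), "closed-won", date(2024, 3, 1), date(2024, 4, 30)),
]
paid = [(date(2024, 5, 20), Decimal(3000)), (date(2024, 6, 2), Decimal(6000))]

may = pipeline_report(deals, paid, date(2024, 5, 1), date(2024, 5, 31))
print(may["win_rate"], may["revenue_realized"])  # 0.5 3000
```

In the sample, 6,000 of deal value closes in May while only 3,000 is paid that month, which is the gap the note about forecasts and facts is protecting.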

---

## Rules that keep specs honest

**Every metric names its source.** A metric without a source is a metric nobody can reproduce next month.

**Formulas are written out, not implied.** "Labor percent" means nothing on its own. "Payroll expense divided by net revenue" can be checked.

**Ambiguity gets recorded in Notes, not silently resolved.** When the owner clarifies something, write down what they said. Six months later that note is the only record of why the number is calculated the way it is.

**One report, one purpose.** If an owner describes eight unrelated metrics, that is probably two reports. Suggest the split rather than building one unreadable pack.
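
Parts of these rules can be checked mechanically before a spec is saved. The following is a sketch, assuming the spec is held as a dict; the key names, the `clarifications` argument, and the use of a metric count as a stand-in for "unrelated" are all assumptions.

```python
def check_spec(spec, clarifications=(), max_metrics=7):
    """Return a list of warnings; an empty list means no check fired."""
    warnings = []

    for metric in spec["metrics"]:  # Hypothetical key names throughout.
        name = metric["name"]
        if not metric.get("source", "").strip():
            warnings.append(f"{name}: no source")
        formula = metric.get("formula", "").strip()
        # A formula that is empty or only repeats the name is implied, not written out.
        if not formula or formula.lower() == name.lower():
            warnings.append(f"{name}: formula not written out")

    # Each thing the owner clarified should appear verbatim in Notes.
    notes = spec.get("notes", "").lower()
    for said in clarifications:
        if said.lower() not in notes:
            warnings.append(f"not recorded in Notes: {said}")

    # Assumption: count is only a rough proxy for unrelated metrics.
    if len(spec["metrics"]) > max_metrics:
        warnings.append("consider splitting into two reports")

    return warnings


draft = {
    "metrics": [
        {"name": "Sales", "formula": "sum of invoice totals, excluding tax"},
        {"name": "Labor percent", "formula": "labor percent", "source": "QuickBooks"},
    ],
    "notes": "",
}
problems = check_spec(draft, clarifications=["AR aging is company-wide"])
print(len(problems))  # 3
```

The checks return warnings rather than errors because whether metrics share a purpose is still a judgment call to make with the owner.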
