# Saved Reports

Report definitions the owner has already built. **Read this file before asking any questions.** Re-interviewing someone about a report they defined last month is the fastest way to make this skill feel broken.

Append a new entry after each Step 7. Never overwrite an entry; if a report changes, add a dated line under that entry's `Revisions:` instead.

**When this file can't be written to, save the definition next to the owner's work instead.** In an installed runtime the skill folder is often read-only, so appending here fails. Don't drop the definition and don't pretend it saved. Write it to `report-definitions.md` in the working directory, and tell the owner exactly where it went and what to do with it:

> "Saved the definition to report-definitions.md in this folder. Keep that file with your reports — drop it back in the chat next time and I'll rerun this without asking you anything."
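
A minimal sketch of this fallback, assuming the definition is already rendered as text and that a failed write surfaces as an `OSError`. The function and parameter names (`save_definition`, `primary`, `workdir`) are hypothetical; only the `report-definitions.md` filename comes from this file.

```python
from pathlib import Path

FALLBACK_NAME = "report-definitions.md"


def _append(path: Path, entry: str) -> None:
    # Append mode leaves existing entries untouched.
    with path.open("a", encoding="utf-8") as f:
        f.write("\n" + entry.rstrip("\n") + "\n")


def save_definition(entry: str, primary: Path, workdir: Path) -> Path:
    """Hypothetical helper: append the entry and return the file it landed in."""
    try:
        _append(primary, entry)
        return primary
    except OSError:
        # Assumption: any OSError here means the skill folder is not writable.
        fallback = workdir / FALLBACK_NAME
        # If this write fails too, the error propagates, so nothing pretends it saved.
        _append(fallback, entry)
        return fallback
```

Returning the path is what makes the message to the owner honest: report the file that was actually written, not the one that was attempted first.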

On the next run, check all three places in order: this file first, then `report-definitions.md` in the working directory, then anything the owner attached.
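
That lookup order can be sketched as follows, assuming every entry starts with a `### <Report name>` heading and that specs contain no `###` headings of their own. The name `load_definitions` and the rule that the earlier source wins on a duplicate name are assumptions.

```python
import re
from pathlib import Path
from typing import Iterable

HEADING = re.compile(r"^### (.+)$", re.MULTILINE)


def load_definitions(
    saved_reports: Path, workdir: Path, attachments: Iterable[Path] = ()
) -> dict[str, str]:
    """Hypothetical helper: map report name to entry body across all sources."""
    found: dict[str, str] = {}
    for path in (saved_reports, workdir / "report-definitions.md", *attachments):
        if not path.is_file():
            continue  # A missing source is normal, e.g. no fallback file yet.
        # Splitting on one capture group gives [preamble, name, body, name, body, ...].
        parts = HEADING.split(path.read_text(encoding="utf-8"))
        for name, body in zip(parts[1::2], parts[2::2]):
            name = name.strip()
            if name.startswith("<"):
                continue  # Skip the "<Report name>" template heading.
            # Assumption: the first source checked wins on a duplicate name.
            found.setdefault(name, body.strip())
    return found
```

First-wins is only one option. If this file is read-only, a later revision may exist only in the fallback copy, so comparing revision dates could be the safer tie-break.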

---

## How to match a request to a saved report

Owners rarely use the report's exact name. Match on intent:

| Owner says | Match to |
|---|---|
| "run the weekly one" | Report with weekly cadence; if there are several, ask which |
| "same as last time" | Most recently run report |
| "the Monday numbers" | Report that runs on Mondays |
| "my sales report" | Report whose primary metric is sales |

If two or more reports plausibly match, list them by name and ask which one. Keep it to one short question, not a re-interview.

If nothing matches, treat it as a new report and go to Step 2.
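
A rough sketch of the run / ask / new decision, assuming the owner's phrase has already been interpreted into filters (for example, "run the weekly one" becomes `cadence="weekly"`). `Report`, `match_report`, and the `metric` and `weekday` fields are hypothetical; the last two are not header fields in the entry format.

```python
from dataclasses import dataclass
from datetime import date
from typing import Optional


@dataclass(frozen=True)
class Report:
    name: str
    cadence: str
    last_run: date
    metric: str  # Primary metric.
    weekday: Optional[str] = None  # Run day.


def match_report(
    reports: list[Report],
    *,
    cadence: Optional[str] = None,
    weekday: Optional[str] = None,
    metric: Optional[str] = None,
    most_recent: bool = False,
) -> tuple[str, list[Report]]:
    """Hypothetical helper: return ("run" | "ask" | "new", candidates)."""
    # A filter left as None matches every report.
    hits = [
        r
        for r in reports
        if (cadence is None or r.cadence == cadence)
        and (weekday is None or r.weekday == weekday)
        and (metric is None or r.metric == metric)
    ]
    if most_recent and hits:
        # Keep ties so two reports run on the same day trigger a question.
        latest = max(r.last_run for r in hits)
        hits = [r for r in hits if r.last_run == latest]
    if not hits:
        return "new", []  # Go to Step 2.
    if len(hits) == 1:
        return "run", hits
    return "ask", hits  # List these by name in one short question.
```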

---

## Entry format

```
### <Report name>
Created:   <YYYY-MM-DD>
Last run:  <YYYY-MM-DD>
Cadence:   <one-off | weekly | monthly | quarterly>

<the full spec, in the format from report_spec.md>

Revisions:
  <YYYY-MM-DD> — <what changed and why>
```
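
A minimal sketch of producing this format and adding a revision without touching existing text, assuming the spec is already a string and `Revisions:` is the last block of the entry. `render_entry` and `add_revision` are hypothetical names.

```python
from datetime import date

CADENCES = ("one-off", "weekly", "monthly", "quarterly")


def render_entry(
    name: str, created: date, last_run: date, cadence: str, spec: str
) -> str:
    """Hypothetical helper: build a new entry with an empty Revisions block."""
    if cadence not in CADENCES:
        raise ValueError(f"unknown cadence: {cadence!r}")
    lines = [
        f"### {name}",
        f"Created:   {created.isoformat()}",  # isoformat() gives YYYY-MM-DD.
        f"Last run:  {last_run.isoformat()}",
        f"Cadence:   {cadence}",
        "",
        spec.strip(),
        "",
        "Revisions:",
    ]
    return "\n".join(lines) + "\n"


def add_revision(entry: str, day: date, change: str) -> str:
    """Hypothetical helper: append one dated line and keep earlier lines intact."""
    # Assumption: Revisions is the last block, so appending lands beneath it.
    # \u2014 is the dash separator used in the entry format.
    return entry.rstrip("\n") + f"\n  {day.isoformat()} \u2014 {change}\n"
```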

---

## Reports

*No saved reports yet. The first one gets appended here after its first run.*
