---
name: report-pack
description: Delivers the owner's custom recurring report pack on a set cadence — runs the saved report definition from report-builder, wraps it in a business-pulse snapshot so the numbers have context, and hands over one chat summary plus the workbook. Defined once, then delivered on schedule without being asked again. Runs on any single connected data source, or entirely from an uploaded CSV or XLSX. Use it when the owner asks for their report pack, their weekly or monthly numbers, "send me the usual report," "run my report pack," "set this up to come every Monday," or "I want these numbers on a schedule."
---

# Report Pack

Chain two skills so the owner's recurring numbers arrive on their own, with enough context to act on: `report-builder` for the pack itself, `business-pulse` for the surrounding picture.

Owners already know the report they want. What they lack is that report showing up on Monday without having to chase it. That is the whole job here.

## Step 1 — The report pack (report-builder)

Invoke `report-builder`. It owns the spec, the data pull, the math, and the workbook; do not rebuild any of that here.

- **Goes in:** the owner's description of the pack, or the name of a saved one.
- **Comes out:** a chat summary, an XLSX workbook, and a saved definition.

`report-builder` checks its saved definitions first. If the pack already exists, it reruns it without re-interviewing the owner. If not, it builds the spec and confirms it with the owner once.

**Gate: spec confirmation.** A brand-new pack gets one confirmation from the owner before it runs. A pack that already has a saved definition does not. Re-asking someone to describe a report they defined last month is the fastest way to make this skill feel broken.
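
The gate comes down to one lookup. This is a minimal sketch of the behavior to expect from `report-builder`, not logic to rebuild here and not its real interface. `resolve_spec`, the `saved` dict, and both callbacks are hypothetical.

```python
from typing import Callable, Optional


def resolve_spec(
    name: str,
    saved: dict,  # hypothetical store: pack name -> saved spec
    build_spec: Callable[[str], dict],  # hypothetical: interviews the owner
    confirm: Callable[[dict], bool],  # hypothetical: the one-time gate
) -> Optional[dict]:
    """Return the spec to run, asking the owner only when the pack is new."""
    if name in saved:
        return saved[name]  # saved pack: no interview, no confirmation
    spec = build_spec(name)
    if not confirm(spec):
        return None  # a brand-new pack needs the owner's confirmation before it runs
    saved[name] = spec  # the next run takes the early return above
    return spec
```

The saved definition is what makes the gate fire once: the second call for the same name never reaches `confirm`.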

## Step 2 — The context snapshot (business-pulse)

After the pack runs, invoke `business-pulse` for the same period.

- **Goes in:** the period the pack covered.
- **Comes out:** cash, sales trend, pipeline, watch list, and the one thing needing attention.

The pulse is context, not a second report. It answers the question the pack always raises: the numbers moved, but is the business fine?

**No gate here.** Both steps only read the owner's business data. Nothing is sent, posted, or written to a ledger, so there is nothing for the owner to approve between them.
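
The handoff between the two skills carries one value: the period. A minimal sketch, with each skill modeled as a function that returns a dict; `run_chain` and all three callables are hypothetical.

```python
from typing import Callable


def run_chain(
    pack_name: str,
    report_builder: Callable[[str], dict],  # hypothetical stand-in for the skill
    business_pulse: Callable[[str], dict],  # hypothetical stand-in for the skill
    period_covered: Callable[[dict], str],  # hypothetical: the period the pack covered
) -> dict:
    """Run the pack, then the pulse for the same period, with no gate between."""
    pack = report_builder(pack_name)
    pulse = business_pulse(period_covered(pack))
    # Both results pass through untouched, so no figure is recomputed here.
    return {"pack": pack, "pulse": pulse}
```

Passing the period the pack covered keeps the two halves of the briefing on the same dates.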

## Step 3 — Deliver as one thing

One message, in this order: the pack summary, then the pulse in two or three lines, then the workbook.

Ray Okonkwo at Okonkwo Mechanical gets his Monday pack (revenue by crew versus last year, AR aging, labor as a percent of revenue) and under it: cash at USD 61,400, two invoices past 60 days, one van still down. He reads both in ninety seconds and knows what Monday needs from him.

Never send two separate deliverables. A pack and a pulse arriving apart are two things to read; together they are one briefing.
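
The fixed order can be sketched as a single function that returns a single message. `compose_briefing` and its arguments are hypothetical.

```python
def compose_briefing(summary: str, pulse_lines: list, workbook: str) -> str:
    """Join pack summary, pulse, and workbook reference into one message."""
    pulse = "\n".join(pulse_lines[:3])  # the pulse is capped at three lines
    # Fixed order: summary, then pulse, then workbook, separated by blank lines.
    return "\n\n".join([summary, pulse, f"Workbook: {workbook}"])


message = compose_briefing(
    "Monday pack: revenue by crew, AR aging, labor as a percent of revenue.",
    ["Cash at USD 61,400.", "Two invoices past 60 days.", "One van still down."],
    "report-pack.xlsx",  # hypothetical file name
)
print(message)
```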

Render that briefing as one HTML artifact using the house artifact style (`../../shared/artifact-style.md`). The artifact is in addition to the chat summary and workbook, never a replacement for them.

- **Headline metrics:** stat tiles, with their comparisons as context lines.
- **Grouped report rows:** a table with `tabular-nums`.
- **Pulse context:** its own panel below the table, with a status pill (warn or critical) on each watch-list item.
- **Down sources:** named in one quiet footer line.
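
A minimal sketch of that layout, to show the order of the regions. The function, its arguments, and every CSS class name are hypothetical; the house artifact style file decides the real markup and styling.

```python
from html import escape


def render_briefing(tiles, header, rows, pulse, watch, down):
    """Build the briefing body: tiles, table, pulse panel, optional footer."""
    parts = []
    # Stat tiles: (label, value, comparison). Class names are hypothetical.
    for label, value, context in tiles:
        parts.append(
            f'<div class="tile"><span>{escape(label)}</span>'
            f"<strong>{escape(value)}</strong><small>{escape(context)}</small></div>"
        )

    # tabular-nums gives digits equal width so number columns line up.
    head = "".join(f"<th>{escape(cell)}</th>" for cell in header)
    body = "".join(
        "<tr>" + "".join(f"<td>{escape(cell)}</td>" for cell in row) + "</tr>"
        for row in rows
    )
    parts.append(
        '<table style="font-variant-numeric: tabular-nums">'
        f"<thead><tr>{head}</tr></thead><tbody>{body}</tbody></table>"
    )

    # Watch list: (level, text). Assumption: anything not critical shows as warn.
    items = ""
    for level, text in watch:
        pill = "critical" if level == "critical" else "warn"
        items += f'<li><span class="pill {pill}">{pill}</span> {escape(text)}</li>'
    parts.append(
        f'<section class="pulse"><p>{escape(pulse)}</p><ul>{items}</ul></section>'
    )

    # The footer appears only when at least one source was down.
    if down:
        names = escape(", ".join(down))
        parts.append(f"<footer>Unavailable: {names}</footer>")
    return "\n".join(parts)
```

All values are passed as preformatted strings and escaped, since customer and crew names can contain characters such as `&`.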

## Step 4 — Set the cadence, once

**Offer the schedule one time, after a run the owner found useful.** Not before: a cadence offered on a pack nobody has seen yet is a subscription pitch.

Ask it plainly: "Want this every Monday morning?" On a yes, save the cadence with the report definition in `report-builder` and confirm in one line: "Saved. This runs every Monday morning."

Then honor it. Every scheduled run repeats Steps 1 through 3 with no questions, no re-confirmation, and no cadence offer. A scheduled report that asks the owner anything has stopped being scheduled.

On a no, or on silence, drop it and never ask again.
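
The offer rules need only two pieces of state per pack. A minimal sketch, assuming that state is stored with the saved definition so it survives between sessions; `PackState`, its fields, and both functions are hypothetical.

```python
from dataclasses import dataclass
from typing import Optional


@dataclass
class PackState:
    """Hypothetical state, assumed to persist with the report definition."""
    cadence: Optional[str] = None
    offered: bool = False


def should_offer_cadence(state: PackState, scheduled: bool, useful: bool) -> bool:
    """True only after a useful interactive run of a pack never offered before."""
    return useful and not scheduled and not state.offered and state.cadence is None


def record_answer(state: PackState, answer: Optional[bool], cadence: str) -> Optional[str]:
    """Store the outcome; answer is True (yes), False (no), or None (silence)."""
    state.offered = True  # set for every outcome, so the offer never repeats
    if answer:
        state.cadence = cadence
        return f"Saved. This runs {cadence}."  # the one-line confirmation
    return None  # no or silence: drop it without comment
```

Silence takes the same branch as a no, which is why `offered` is set before the answer is checked.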

On an interactive run only (never a scheduled one), close with one line on what was delivered, then offer the single most relevant next step and at most two related ones:

- If the pack raised a cash question: "cash forecast" runs `cash-flow-snapshot`.
- If the pulse flagged overdue AR: "who owes me money" runs `invoice-chase`.
- To change what the pack tracks: "build me a report" runs `report-builder`.

Make at most three offers. Never repeat an offer the owner declined this session.
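
The closing-offer rules can be sketched as a filter. The phrases and skill names come from this step; `closing_offers` is hypothetical, and the sketch assumes the relevance ranking is a judgment made beforehand and passed in as `ranked`.

```python
# Skill name -> the phrase that triggers it.
OFFERS = {
    "cash-flow-snapshot": "cash forecast",
    "invoice-chase": "who owes me money",
    "report-builder": "build me a report",
}


def closing_offers(scheduled: bool, ranked: list, declined: set) -> list:
    """Return up to three offers, most relevant first; none on a scheduled run."""
    if scheduled:
        return []
    # Assumption: ranked lists skill names, most relevant first.
    # dict.fromkeys drops duplicates while preserving that order.
    eligible = [
        skill
        for skill in dict.fromkeys(ranked)
        if skill in OFFERS and skill not in declined
    ]
    return [f'"{OFFERS[skill]}" runs {skill}' for skill in eligible[:3]]
```

The `declined` set only needs to last for the session.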

## Step 5 — Handle a thin run without stopping it

A scheduled run happens whether or not every connector is healthy. If a source is down, `report-builder` marks that metric "n/a" and names the source; the pack still ships.

**Never skip a scheduled delivery because data was incomplete.** A pack with one gap and a note is useful. A silent Monday reads as the plugin being broken, and the owner stops expecting it.
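
A minimal sketch of the behavior to expect on a thin run: failures are contained per metric, so one dead source cannot stop the pack. `report-builder` owns this logic. `collect_metrics`, `SourceDown`, and the fetch callables are hypothetical.

```python
class SourceDown(Exception):
    """Hypothetical: raised by a fetch function when its source is down."""


def collect_metrics(metrics: dict) -> tuple:
    """Fetch each metric; mark failures "n/a" and list the sources that were down.

    metrics maps metric name -> (source name, zero-argument fetch function).
    """
    values, down = {}, []
    for name, (source, fetch) in metrics.items():
        try:
            values[name] = fetch()
        except SourceDown:
            values[name] = "n/a"  # keep the row so the gap is visible
            if source not in down:
                down.append(source)  # name each source once
    return values, down
```

Writing "n/a" instead of zero matters: a zero reads as a real figure, while "n/a" plus the source name tells the owner what to reconnect.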

If the owner has no connectors at all, the pack runs from an uploaded CSV or XLSX. Ask once for the export (on an interactive run, since a scheduled run asks nothing), run the identical report from the file, and keep the cadence.

## What not to do

- **Do not re-interview the owner about a saved pack.** Check the saved definition first, every run.
- **Do not rebuild the report logic here.** `report-builder` owns the spec, the math, and the workbook.
- **Do not recompute the pulse numbers.** `business-pulse` owns them, so there is one set of figures.
- **Do not offer the cadence twice.** Once, after a useful run, then never again.
- **Do not ask anything on a scheduled run.** Scheduled means it arrives without the owner in the loop.
- **Do not skip a run because a connector failed.** Ship it with the gap named.
- **Do not deliver the pack and the pulse as two messages.** One briefing, one read.

## Using a tool that isn't listed

The connectors named in this skill are the tested paths, not the only ones allowed. If the owner wants this flow to use a tool that isn't connected or listed, offer `build-connector`. It checks the connector directory first, connects through Zapier otherwise, and never hand-builds against a raw API. Once the connection exists, the tool joins this skill like any other optional connector, under the same approval gates.
