---
name: restock
description: Turns what is actually selling into a reorder decision and carries it all the way into the books. Computes sales velocity and conservative stockout dates per item, sizes the reorder, drafts the purchase order and the vendor email, and then stages a coded record so the bill can be matched against the PO when it arrives. Also flags the money sitting still, so dead stock gets cleared instead of reordered. Runs on Shopify, Square, or an uploaded sales and stock CSV, and deepens with QuickBooks, Gmail or M365, Calendar, and NetSuite. No PO is sent and no vendor is emailed without approval. Use it when the owner says "what do I need to reorder," "am I going to run out," "restock," "we keep running out of filters," "draft a PO for my supplier," or "how much cash is sitting in the warehouse."
---

# Restock

Chain two skills so reordering ends in the books rather than in a forgotten email: `inventory-planner` decides what to buy, and `ap-processor` stages a record of what it will cost.

The gap this closes is small but expensive. The reorder gets figured out, the PO gets drafted, the email gets sent, and then nothing is recorded anywhere. When the bill lands six weeks later, nobody can tell whether the price or the quantity was right.

## Step 1 — Work out what to buy (inventory-planner)

Invoke `inventory-planner`.

- **Goes in:** sales history and stock on hand from Shopify, Square, or NetSuite, or an uploaded CSV of both.
- **Comes out:** 7-day and 28-day velocity per item, conservative stockout dates, a sized 60-day reorder with dollar costs, and a separate slow-mover list.

`inventory-planner` owns all of the math: the two velocity windows, the distortion handling, the lead-time comparison, and the seasonality rule. Do not redo any of it here.

Two of its rules matter enough to name in the chain:

- **Zero-velocity items are never reorder candidates.** They come through as slow movers with the cash tied up in them. No sales means stop buying, not buy more.
- **An out-of-stock period is not zero demand.** It is suppressed demand, and treating it as zero under-orders the item forever.
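
To see why the two rules matter, here is a minimal sketch with made-up numbers. It is an illustration only, not `inventory-planner`'s code: like `inventory-planner`, it drops out-of-stock days from the denominator to avoid counting them as zero demand, and every name below is hypothetical.

```python
from dataclasses import dataclass
from decimal import Decimal
from typing import Optional


@dataclass(frozen=True)
class ItemWindow:
    """Hypothetical shape: one item over one sales window."""
    units_sold: int
    window_days: int
    days_out_of_stock: int
    on_hand: int
    unit_cost: Decimal


def velocity(item: ItemWindow) -> Optional[float]:
    """Units per day over in-stock days only."""
    in_stock_days = item.window_days - item.days_out_of_stock
    if in_stock_days <= 0:
        return None  # Never on the shelf: demand is unknown, not zero.
    return item.units_sold / in_stock_days


def triage(item: ItemWindow) -> str:
    rate = velocity(item)
    if rate is None:
        return "too little history"
    if rate == 0:
        # In stock but unsold: report the cash tied up, never reorder.
        return f"slow mover, ${item.unit_cost * item.on_hand:,.2f} tied up"
    return "reorder candidate"


# Made-up items: one ran out for half the window, one never sold.
filter_item = ItemWindow(28, 28, 14, 0, Decimal("4.50"))
belt_item = ItemWindow(0, 28, 0, 40, Decimal("12.50"))

print(velocity(filter_item))  # 2.0
print(triage(belt_item))      # slow mover, $500.00 tied up
```

Dividing the same 28 filters by all 28 calendar days would give 1.0 per day, half the in-stock rate, and the next order would run out again.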

**Gate: the buy list.** Show the total dollars and the count of items about to stock out before anything is drafted. The owner approves the list, trims it, or changes quantities. Every line carries its velocity, days of cover, lead time, quantity, and cost, so the owner can decide in a minute without rebuilding the numbers.
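
A rough sketch of what the owner might see at this gate, headline numbers first. The `BuyLine` fields, the `stockout_risk` flag, the layout, and the sample items are all assumptions; the values are taken as given from `inventory-planner` and only totaled here.

```python
from dataclasses import dataclass
from decimal import Decimal


@dataclass(frozen=True)
class BuyLine:
    """Hypothetical shape for one line handed over by inventory-planner."""
    sku: str
    velocity: float       # units per day
    days_of_cover: int
    lead_time_days: int
    quantity: int
    unit_cost: Decimal
    stockout_risk: bool   # assumed to be decided upstream, not recomputed

    @property
    def cost(self) -> Decimal:
        return self.unit_cost * self.quantity


def gate_summary(lines: list[BuyLine]) -> str:
    """Dollars and at-risk count first, then one row per item."""
    total = sum((line.cost for line in lines), Decimal("0"))
    at_risk = sum(1 for line in lines if line.stockout_risk)
    rows = [f"Total ${total:,.2f}, about to stock out: {at_risk}"]
    for line in lines:
        rows.append(
            f"{line.sku}: {line.velocity}/day, {line.days_of_cover}d cover, "
            f"{line.lead_time_days}d lead, qty {line.quantity}, ${line.cost:,.2f}"
        )
    return "\n".join(rows)


# Made-up sample data.
buy_list = [
    BuyLine("FILTER-A", 2.0, 6, 10, 108, Decimal("4.50"), True),
    BuyLine("BELT-B", 0.5, 30, 7, 15, Decimal("14.00"), False),
]
print(gate_summary(buy_list))
```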

## Step 2 — Draft the PO and the vendor email (inventory-planner)

For the approved lines, `inventory-planner` drafts a purchase order per vendor and the email to go with it, written in the owner's voice.

**Gate: the PO and the email wait for an explicit yes, separate from Step 1.** Approving the buy list agrees on what to order. Sending the PO commits the money and draws on the vendor relationship. State the vendor, the line items, and the total before asking.

Without a mail connector (Gmail or Microsoft 365), the PO and the email are files the owner sends by hand. That is a complete outcome.
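
One way to picture the two gates is as two independent flags, sketched here with hypothetical names.

```python
from dataclasses import dataclass


@dataclass
class VendorOrder:
    """Hypothetical per-vendor state; each flag is a separate owner decision."""
    vendor: str
    buy_list_approved: bool = False
    send_approved: bool = False


def next_action(order: VendorOrder, mail_connected: bool) -> str:
    if not order.buy_list_approved:
        return "show the buy list"
    if not order.send_approved:
        # The first yes never implies the second.
        return "draft the PO and email, then ask"
    return "send" if mail_connected else "hand over the files"


order = VendorOrder("Example Supply", buy_list_approved=True)  # made-up vendor
print(next_action(order, mail_connected=True))  # draft the PO and email, then ask
```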

## Step 3 — Leave a record the future bill can match against

Two different things happen here, and it matters which skill owns which.

**`inventory-planner` keeps the purchase order itself.** The approved PO is its document: vendor, line items, quantities, prices, and expected date. It is saved and handed to the owner in Step 2, and it is the record of what was ordered.

**`ap-processor` owns the coded memo, not the PO.** Hand it the vendor, the PO number, the total, the expected date, and the account, class, and job the spend belongs to. `ap-processor` does not create purchase orders in the ledger. It reads them when a bill arrives, to run the three-way match of bill against PO against receiving ticket. What it needs from this step is a coded record sitting where that match will look for it.

- **Goes in:** vendor, PO number, total, expected date, and the coding.
- **Comes out:** a coded memo filed against the vendor, so when the bill lands in six weeks the price and the quantity can be checked against what was actually approved.
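
For context, a minimal sketch of the later three-way match this record feeds. It is not `ap-processor`'s implementation: the dictionary shapes and the sample figures are made up, and the comparisons use `ap-processor`'s default per-line tolerances for an owner with no policy.

```python
from decimal import Decimal

# Hypothetical shapes: PO and bill map SKU -> (quantity, unit price),
# and the receiving ticket maps SKU -> quantity received.
Lines = dict[str, tuple[int, Decimal]]


def three_way_match(po: Lines, received: dict[str, int], bill: Lines) -> list[str]:
    """Return one message per discrepancy; an empty list means a clean match."""
    problems = []
    for sku, (billed_qty, billed_price) in bill.items():
        if sku not in po:
            problems.append(f"{sku}: billed but not on the PO")
            continue
        ordered_qty, po_price = po[sku]
        # Price: flag above 2% or USD 25 per line, whichever is larger.
        # Quantity: flag any overage at all.
        over = (billed_price - po_price) * billed_qty
        if over > max(po_price * billed_qty * Decimal("0.02"), Decimal("25")):
            problems.append(f"{sku}: billed at {billed_price}, PO price {po_price}, USD {over} over")
        if billed_qty > ordered_qty:
            problems.append(f"{sku}: billed {billed_qty}, ordered {ordered_qty}")
        received_qty = received.get(sku, 0)
        if billed_qty > received_qty:
            problems.append(f"{sku}: billed {billed_qty}, received {received_qty}")
    return problems


# Made-up case: short shipment billed in full at a higher price.
issues = three_way_match(
    po={"FILTER-A": (100, Decimal("4.50"))},
    received={"FILTER-A": 90},
    bill={"FILTER-A": (100, Decimal("4.90"))},
)
print(issues)
```

Neither discrepancy is visible from the bill alone, which is why the approved figures have to be on file first.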

**Gate: the coding approval.** This is `ap-processor`'s own gate, and it holds here. Nothing is written to the ledger until the owner says yes, and what lands is a coded memo, never a bill and never a payment. **No money moves in this command at all.** Paying for what arrives is `/pay-the-bills`.

If a code is uncertain on a new vendor, `ap-processor` asks rather than guessing. One question now beats a miscoded year.

Without a ledger connector, the coded memo comes out as an import file and a summary alongside the PO. The three-way match still happens later, by hand, against a record that exists.
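
A small sketch of that no-ledger path, assuming a CSV import file. The column names, the function names, and the sample values are hypothetical, and a real ledger will expect its own layout. It shows the order of checks: ask about uncertain codes, wait for the yes, then write.

```python
import csv
import io

# Hypothetical columns; not any ledger's actual import format.
FIELDS = ["vendor", "po_number", "total", "expected_date", "account", "class", "job"]
CODING = ["account", "class", "job"]


def open_questions(memo: dict[str, str]) -> list[str]:
    """Coding fields that are missing or blank and must be asked about."""
    return [field for field in CODING if not memo.get(field)]


def to_import_file(memo: dict[str, str], owner_approved: bool) -> str:
    missing = open_questions(memo)
    if missing:
        raise ValueError(f"ask the owner about: {', '.join(missing)}")
    if not owner_approved:
        raise PermissionError("coding not approved")
    out = io.StringIO()
    writer = csv.DictWriter(out, fieldnames=FIELDS, lineterminator="\n")
    writer.writeheader()
    writer.writerow(memo)
    return out.getvalue()


# Made-up memo.
memo = {
    "vendor": "Example Supply", "po_number": "PO-1001", "total": "696.00",
    "expected_date": "2024-06-14", "account": "Inventory",
    "class": "Service", "job": "Shop stock",
}
print(to_import_file(memo, owner_approved=True))
```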

## Step 4 — Make it a rhythm

Ray Okonkwo runs Okonkwo Mechanical off a parts shelf he checks only when something is missing, which is always too late. With Google Calendar connected, and after a restock the owner found useful, offer to put a recurring block on the calendar for the reorder decision.

Reordering works far better as a rhythm than as a fire drill. Offer it once. On a no or on silence, drop it.

## Fallback path

A sales CSV plus a stock count is a fully supported input. Many businesses count on a clipboard, and that is legitimate data. Velocity, stockout dates, reorder sizing, the PO, and the vendor email all come out the same. The books entry becomes an import file.
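
A minimal sketch of lining the two files up before they go to `inventory-planner`. The column names and rows are assumptions, since every export and clipboard count looks different. The point is that an item with sales but no count gets surfaced by SKU instead of being given an invented stock level.

```python
import csv
import io
from collections import defaultdict

# Made-up files with assumed column names.
SALES_CSV = """date,sku,units
2024-05-01,FILTER-A,3
2024-05-02,FILTER-A,2
2024-05-02,BELT-B,1
"""
STOCK_CSV = """sku,on_hand
FILTER-A,12
VALVE-C,40
"""


def join_inputs(sales_text: str, stock_text: str):
    """Return (per-SKU stock and sales, SKUs that sold but were not counted)."""
    sales = defaultdict(list)
    for row in csv.DictReader(io.StringIO(sales_text)):
        sales[row["sku"]].append((row["date"], int(row["units"])))
    stock = {
        row["sku"]: int(row["on_hand"])
        for row in csv.DictReader(io.StringIO(stock_text))
    }
    # Counted items with no sales stay in, so they can surface as slow movers.
    joined = {
        sku: {"on_hand": count, "sales": sales.get(sku, [])}
        for sku, count in stock.items()
    }
    uncounted = sorted(set(sales) - set(stock))
    return joined, uncounted


joined, uncounted = join_inputs(SALES_CSV, STOCK_CSV)
print(uncounted)  # ['BELT-B']
```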

## What not to do

- **Do not send a PO or a vendor email without approval.** One spends money, the other spends goodwill.
- **Do not treat the buy-list approval as approval to send.** Two gates, two decisions.
- **Do not reorder a zero-velocity item.**
- **Do not size a reorder without subtracting what is already inbound.** Double-ordering a slow item buries cash for years.
- **Do not invent a velocity, a lead time, or a stockout date.** When a SKU has too little history, say so for that SKU.
- **Do not pay anything here.** This flow stages a record of the order and stops. Payment is `/pay-the-bills`.
- **Do not report units without dollars.** The owner is deciding about cash, not pieces.
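
The inbound rule is easiest to see in dollars. This sketch uses `inventory-planner`'s sizing target (60 days plus lead time of demand), minus on hand, minus inbound; `inventory-planner`'s real sizing also weighs seasonality. The function name and the numbers are hypothetical.

```python
import math
from decimal import Decimal


def reorder_quantity(velocity: float, on_hand: int, inbound: int, lead_time_days: int, days: int = 60) -> int:
    """Demand over 60 days plus lead time, minus what is here or on the way."""
    demand = math.ceil(velocity * (days + lead_time_days))
    return max(0, demand - on_hand - inbound)


# Made-up item: 2 per day, 3-day lead time, 12 on the shelf, 48 already on an open PO.
unit_cost = Decimal("4.50")
with_inbound = reorder_quantity(2.0, on_hand=12, inbound=48, lead_time_days=3)
ignoring_inbound = reorder_quantity(2.0, on_hand=12, inbound=0, lead_time_days=3)
overspend = (ignoring_inbound - with_inbound) * unit_cost

print(with_inbound, ignoring_inbound, overspend)  # 66 114 216.00
```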

## Output

**Deliver the reorder plan per the owner's stored output preference. Never default to a markdown file.** Check the `## Business context` block's `Output preference` (shared style guide rule, `../../shared/artifact-style.md`):

- **Visual artifact (the default):** render the plan as an HTML page in the house style, with total dollars committed as the lead stat tile, each SKU as a row with velocity, stockout date, and reorder size in tabular-nums, and a pill on anything already inbound. The PO documents and any import file ride along as working files, not second deliverables.
- **docx / md / notion / canva preference:** deliver the same content in that form: a DOCX or markdown file, a Notion page created via the connector (named destination, never overwriting), or a Canva Doc created via the Canva connector (a new design each run, named with the date; tables become lists). If Notion or Canva is not connected, fall back to the visual artifact and say why.
- **Best for skill:** use the visual artifact, because this output is a buy decision, not prose.
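
The routing above can be sketched as follows, using the six stored preference values: `visual artifacts`, `docx`, `md`, `notion`, `canva`, and `best for skill`. The function name and the set of connector names are hypothetical.

```python
from typing import Optional


def pick_format(preference: Optional[str], connected: set[str]) -> tuple[str, Optional[str]]:
    """Return (format, note for the owner). Function and connector names are hypothetical."""
    pref = (preference or "").strip().lower()
    if pref in {"docx", "md"}:
        return pref, None  # Plain files need no connector.
    if pref in {"notion", "canva"}:
        if pref in connected:
            return pref, None
        return "html", f"{pref.title()} is not connected, so this is the visual artifact."
    # "visual artifacts" (the default), "best for skill", or no preference: visual artifact.
    return "html", None


print(pick_format("notion", connected=set()))
```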

## After the run

The POs are sent, or in the owner's hands to send, and a coded record is waiting for the bills to match against. When those bills land, the natural next step is "pay the bills" (`/pay-the-bills`), which runs the match, the cash check, and the payment gate. Also nearby: "cash forecast" (`cash-flow-snapshot`) to see what the committed orders do to the next 60 days, and "close the month" (`/close-month`) when the period ends. Offer at most three, and skip any offer the owner already declined this session.

## Using a tool that isn't listed

The connectors named in this skill are the tested paths, not a wall. If the owner wants this flow to use a tool that isn't connected or listed, offer `build-connector`. It checks the connector directory first, falls back to Zapier otherwise, and never hand-builds against a raw API. Once the connection exists, the tool joins this skill like any other optional connector, under the same approval gates.
