# Quiet customers and win-backs

Most customers do not complain before they leave. They just stop. Finding them
is a data job, not a sentiment job.

---

## Set the rhythm per customer, not per business

A customer is quiet when their gap has stretched well past *their own* normal
interval. Comparing everyone to a single company-wide average produces a list
full of annual customers who are perfectly happy.

For each customer with three or more orders or jobs:

```
their normal interval = median gap between their own orders
current gap           = time since their most recent order
quiet                 = current gap > 2× their normal interval
gone                  = current gap > 3× their normal interval
```

With fewer than three orders there is no rhythm to measure. Compare those
customers to the business's median interval instead, and label their status
as an estimate in the report.

| Customer | Normal interval | Current gap | Read |
|---|---|---|---|
| Dana R. | 3 months | 7 months | Quiet — worth a call |
| Kirby St. LLC | 12 months | 13 months | Normal — leave alone |
| M. Alvarez | 6 weeks | 5 months | Gone — win-back |
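
A minimal sketch of the rule, assuming each customer arrives as a non-empty
list of order dates. The function name, its parameters, and the sample dates
are hypothetical, and counting same-day orders as one visit is an assumption.

```python
from datetime import date
from statistics import median


def classify(order_dates, today, business_median_days):
    """Hypothetical helper: return (status, is_estimate) for one customer."""
    # Assumption: several orders on one day count as a single visit,
    # so they cannot drag the median gap down to zero.
    dates = sorted(set(order_dates))

    if len(dates) >= 3:
        gaps = [(later - earlier).days for earlier, later in zip(dates, dates[1:])]
        normal, is_estimate = median(gaps), False
    else:
        # No personal rhythm yet: borrow the business median and say so.
        normal, is_estimate = business_median_days, True

    current_gap = (today - dates[-1]).days
    # Check the wider threshold first, since every "gone" gap also exceeds 2x.
    if current_gap > 3 * normal:
        return "gone", is_estimate
    if current_gap > 2 * normal:
        return "quiet", is_estimate
    return "normal", is_estimate


# Made-up quarterly customer: 91-day rhythm, silent for 215 days.
quarterly = [date(2024, 1, 1), date(2024, 4, 1), date(2024, 7, 1)]
print(classify(quarterly, date(2025, 2, 1), 60))  # ('quiet', False)
```

The median matters here: one unusually long gap in a customer's history would
pull a mean upward and hide the next silence.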

---

## Rank by what the relationship was worth

Sort the quiet list by past value, not by length of silence. The owner has
time for fifteen conversations, not two hundred, and the fifteen should be the
ones that mattered.

Measures of value, in order of usefulness: lifetime spend, then order
frequency, then most recent order size. Use whichever one the connected data
actually supports and say which you used.

**The strongest signal is a pairing:** a customer who left a negative review
and then stopped ordering. Flag those at the top regardless of value. They
told the business exactly what was wrong before they left, and they are the
most winnable because the fix is already known.
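
One way to sketch the ranking, assuming each quiet customer is a record with
the hypothetical fields below. Picking the best measure that is present for
every customer on the list is an assumption; it keeps the comparison like for
like. The names and amounts are made up.

```python
# Hypothetical field names, most useful measure of value first.
VALUE_FIELDS = ["lifetime_spend", "orders_per_year", "last_order_size"]


def rank_quiet(customers, limit=15):
    """Hypothetical helper: return (shortlist, name of the measure used)."""
    # Assumption: use the first measure that every customer has.
    field = next(
        (f for f in VALUE_FIELDS if all(c.get(f) is not None for c in customers)),
        None,
    )
    if field is None:
        raise ValueError("no value measure is available for every customer")

    # False sorts before True, so review-then-stopped customers come first;
    # within each group, higher value comes first.
    ranked = sorted(
        customers,
        key=lambda c: (not c["bad_review_then_stopped"], -c[field]),
    )
    return ranked[:limit], field


quiet = [
    {"name": "A", "lifetime_spend": 9000, "bad_review_then_stopped": False},
    {"name": "B", "lifetime_spend": 400, "bad_review_then_stopped": True},
    {"name": "C", "lifetime_spend": 2500, "bad_review_then_stopped": False},
]
shortlist, measure = rank_quiet(quiet)
print([c["name"] for c in shortlist], measure)  # ['B', 'A', 'C'] lifetime_spend
```

Returning the measure alongside the list makes it easy to state in the report
which one was used.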

---

## Shopify order patterns as sentiment

Behavior leads reviews by weeks. Reading it early is the only chance to fix
something before it becomes public.

Worth surfacing:

- **Fulfillment time drifting up** across a period. Compare the window to the
  prior one and report both numbers.
- **Repeat refunds against one product** or one date range. Three refunds on
  the same SKU point to a product problem, not three unhappy people.
- **Partial or split shipments** rising. These generate "where is the rest of
  my order" contacts a week or two later.
- **First-order customers who never came back,** as a share of the window.
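
These four signals can be sketched together, assuming orders have already been
flattened into simple records and both windows contain at least one order. The
field names are hypothetical and are not Shopify's own. Using the median for
fulfillment time and first-order customers as the denominator are assumptions,
and refunds are grouped by product only.

```python
from collections import Counter
from statistics import median


def split_share(orders):
    """Fraction of orders that went out in more than one shipment."""
    return sum(o["shipments"] > 1 for o in orders) / len(orders)


def window_signals(prior, current, repeat_customers):
    """Hypothetical helper. Pairs are reported as (prior, current)."""
    refunds = Counter(sku for o in current for sku in o["refunded_skus"])
    first_timers = {o["customer"] for o in current if o["first_order"]}
    # repeat_customers: everyone known to have placed more than one order.
    never_returned = first_timers - repeat_customers
    return {
        # Assumption: median, so one lost parcel does not skew the figure.
        "fulfillment_days": (
            median(o["fulfillment_days"] for o in prior),
            median(o["fulfillment_days"] for o in current),
        ),
        "repeat_refund_skus": {s: n for s, n in refunds.items() if n >= 3},
        "split_share": (split_share(prior), split_share(current)),
        # Assumption: the denominator is first-order customers in the window.
        "never_returned_share": (
            len(never_returned) / len(first_timers) if first_timers else None
        ),
    }


def order(customer, days, shipments, refunded, first):
    """Build one made-up order record with the hypothetical fields."""
    return {
        "customer": customer,
        "fulfillment_days": days,
        "shipments": shipments,
        "refunded_skus": refunded,
        "first_order": first,
    }


prior = [order("a", 2, 1, [], False), order("b", 2, 1, [], False)]
current = [
    order("c", 4, 2, ["SKU-1"], True),
    order("d", 5, 1, ["SKU-1"], True),
    order("a", 3, 2, ["SKU-1"], False),
    order("e", 4, 1, [], False),
]
signals = window_signals(prior, current, repeat_customers={"a", "b", "c", "e"})
print(signals)
```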

Report what the data shows and nothing beyond it. If refund reasons are not
recorded in the data, say they are unavailable rather than inferring why
people asked for money back.
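
A small sketch of that rule, assuming each refund record may carry a
hypothetical `reason` field. The wording of the output lines is also an
assumption.

```python
from collections import Counter


def refund_reason_summary(refunds):
    """Hypothetical helper: report recorded reasons, never inferred ones."""
    if not refunds:
        return "No refunds in this window"

    # Assumption: a missing, None, or empty "reason" means not recorded.
    reasons = Counter(r["reason"] for r in refunds if r.get("reason"))
    if not reasons:
        return "Refund reasons: unavailable"

    parts = [f"{reason} ({n})" for reason, n in reasons.most_common()]
    missing = len(refunds) - sum(reasons.values())
    if missing:
        # Show the gap instead of folding it into a known reason.
        parts.append(f"not recorded ({missing})")
    return "Refund reasons: " + ", ".join(parts)


print(refund_reason_summary([{}, {"reason": None}]))
# Refund reasons: unavailable
```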

---

## Designing the win-back

One message per customer, referencing something real: what they bought, what
was fixed, the season their equipment gets serviced. Generic "we miss you"
mail is exactly what they already delete.

Confirm what the owner can actually honor before drafting. Never invent a
discount, credit, free service, or priority slot. Ask:

```
Before I draft these — what's actually on the table for a win-back?

  Something like a discount or a free check-up
  A straight personal note with no offer
  A call from you rather than an email

For the four highest-value names I'd suggest the call. An email to someone
who spent USD 9,000 with you reads as a mailing list.
```

**Offer strength by segment:**

| Segment | What usually works |
|---|---|
| High value, left a bad review | A personal call. No offer up front — the apology is the offer |
| High value, no complaint | A note from the owner, naming the last job |
| Mid value, seasonal business | A timely reminder, no discount needed |
| Low value, one-time buyer | A single low-cost offer, then stop |
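
The table can be read as a lookup. A minimal sketch, assuming the value tier
has already been assigned (no cutoffs are set here) and that no bad review
means no complaint. The function and flag names are hypothetical.

```python
def win_back_approach(tier, bad_review=False, seasonal=False, one_time=False):
    """Hypothetical helper: map a customer to a row of the segment table."""
    if tier == "high":
        # Assumption: no bad review is treated as "no complaint".
        if bad_review:
            return "personal call, no offer up front"
        return "note from the owner, naming the last job"
    if tier == "mid" and seasonal:
        return "timely reminder, no discount"
    if tier == "low" and one_time:
        return "single low-cost offer, then stop"
    # No row covers this combination, so there is no default to apply.
    return None


print(win_back_approach("high", bad_review=True))
# personal call, no offer up front
```

A `None` result is a question for the owner, not a cue to invent an offer.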

**Stop after one.** A second or third win-back attempt to someone who has not
replied damages the brand and, for email, hurts deliverability to everyone
else on the list. One good message, then leave them alone.

---

## Approval

Every win-back is drafted for approval and sent one at a time. The owner
approves the message and the offer inside it. An offer that goes out before
the owner has agreed to honor it turns a churn problem into a refund problem.
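
A minimal sketch of that gate, combined with the stop-after-one rule. It
assumes the owner's agreed offers and the customers already contacted are
tracked as sets. `Draft`, `can_send`, and the sample values are hypothetical.

```python
from dataclasses import dataclass
from typing import Optional


@dataclass
class Draft:
    """Hypothetical record for one win-back message."""
    customer: str
    offer: Optional[str] = None  # None means a personal note with no offer
    message_approved: bool = False  # nothing starts out approved


def can_send(draft, approved_offers, already_contacted):
    """Hypothetical helper: return (allowed, reason) for a single draft."""
    if draft.customer in already_contacted:
        return False, "already had one win-back"
    if not draft.message_approved:
        return False, "message not approved"
    # The offer needs its own yes, separate from the wording around it.
    if draft.offer is not None and draft.offer not in approved_offers:
        return False, "offer not approved"
    return True, "ok"


draft = Draft("A", offer="10% off", message_approved=True)
print(can_send(draft, approved_offers={"free check-up"}, already_contacted=set()))
# (False, 'offer not approved')
```

Checking one draft per call keeps sending one at a time, with no batch path
that could skip the owner.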
