# Worked example — Okonkwo Mechanical

Ray Okonkwo asks: *"What are people saying about us? Our Google rating dropped
and I don't know why."*

HubSpot, PayPal, and Gmail are connected; Shopify is not.
Google reviews came from an export Ray downloaded; Yelp was read from the web.

---

## Review and Reputation — Apr 28 to Jul 27, 2026

**Google rating: 4.3 (34 reviews), down from 4.6 in the prior 90 days.**
Yelp shows 4.0 across 11 visible reviews. These are separate populations and
are not averaged together.
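
A rough check on what that drop implies. This assumes the 34 is a running
total, that the earlier 4.6 covered the 20 reviews posted before the window
(34 minus the 14 in the export), and that both rounded ratings are close to
exact:

$$
\bar{x}_{\text{window}} = \frac{4.3 \times 34 - 4.6 \times 20}{14} = \frac{146.2 - 92}{14} \approx 3.9
$$

Under those assumptions the new reviews average closer to 3.9, so the headline
number understates how far recent sentiment moved.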

### Sources pulled

```
Google reviews (export)      14 in window
Yelp (web, partial)           6   — page shows most recent only
PayPal disputes               2
HubSpot tickets               9
Gmail threads                11
Shopify orders                —   not connected
```

Yelp is partial: the public page paginates and older reviews were not
readable. The Google export is complete for the window.

---

### Themes

**1. Parts waits with no updates (11 signals)**

> "Waited nine days for a part and had to call three times to get an update."
> — [Google, 1★, Jul 12]

> "Nobody told us the part was backordered. We found out when we called."
> — [HubSpot ticket, Jun 30]

> "Still no word on the blower. Third week." — [Gmail, Jul 3]

**2. Scheduling double-bookings (6 signals)**

> "They booked us Thursday, then called Thursday morning to move it."
> — [Google, 3★, Jun 18]

> "Great install, terrible scheduling. Two reschedules." — [Yelp, 3★, Jul 2]

**3. The techs themselves, consistently praised (9 signals)**

> "Marcus went into a crawlspace I wouldn't send anyone into. Runs perfect."
> — [Google, 5★, Jul 20]

> "Whoever came out actually explained what was wrong. Rare." — [Gmail, Jun 12]

The rating drop is not about the work. Every low review readable in the window
is about waiting or scheduling; the work itself is what people compliment.
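
One way to produce the per-theme counts is to tag each signal with a theme and
a source, then count both. A minimal sketch, using only the seven quotes above
rather than the full signal set; the `tally` helper and the short theme labels
are hypothetical.

```python
from collections import defaultdict

# Only the seven quoted signals, as (theme, source). Labels are hypothetical.
QUOTED = [
    ("parts waits", "Google"),
    ("parts waits", "HubSpot"),
    ("parts waits", "Gmail"),
    ("scheduling", "Google"),
    ("scheduling", "Yelp"),
    ("tech praise", "Google"),
    ("tech praise", "Gmail"),
]


def tally(signals):
    """Hypothetical helper: map theme -> (signal count, distinct sources)."""
    counts = defaultdict(int)
    sources = defaultdict(set)
    for theme, source in signals:
        counts[theme] += 1
        sources[theme].add(source)
    return {theme: (counts[theme], len(sources[theme])) for theme in counts}


print(tally(QUOTED)["parts waits"])  # (3, 3)
```

Counting distinct sources matters because a complaint that shows up in
reviews, tickets, and email is harder to dismiss as one loud customer.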

---

### Reviews needing a response

Three unanswered, oldest first.

```
★★★☆☆  Google · Jun 18 · T. Whitfield
"They booked us Thursday, then called Thursday morning to move it."

Draft reply:
  Moving a Thursday job on Thursday morning isn't good enough, and that
  one's on us. We've gone to confirmation calls the day before so it
  doesn't happen again. Thanks for the honest note. — Ray

Post this, edit it, or skip it?
```

```
★☆☆☆☆  Google · Jul 12 · Dana R.
"Waited nine days for a part and had to call three times to get an update."

Draft reply:
  Nine days for a blower motor is too long, and you shouldn't have had to
  chase us for updates. We've changed how we order parts so this doesn't
  repeat. Call me at 555-0142 and I'll make the wait right. — Ray

Post this, edit it, or skip it?
```

```
★★★★★  Google · Jul 20 · L. Okafor
"Marcus went into a crawlspace I wouldn't send anyone into. Runs perfect."

Draft reply:
  Thanks — I'll pass that to Marcus. He mentioned that crawlspace. Give us
  a shout when it's time for the fall check. — Ray

Post this, edit it, or skip it?
```

Ray approves all three, one at a time. He edits the Jul 12 reply before
approving it, changing "we've changed how we order parts" to "we now order the
part before the tech leaves," because that is what actually changed. That
correction goes into the voice profile notes.
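
The post, edit, or skip step amounts to a gate where no reply goes out without
its own decision. A minimal sketch, assuming a hypothetical `decide` callback
that stands in for Ray; the drafts are shortened and nothing is actually
posted.

```python
from datetime import date


def collect_approved(drafts, decide):
    """Hypothetical gate: ask about each draft, oldest first."""
    approved = []
    for review_date, text in sorted(drafts):
        action, edited = decide(review_date, text)
        if action == "post":
            approved.append((review_date, text))
        elif action == "edit":
            approved.append((review_date, edited))
        # Any other answer counts as a skip, so the default is to not post.
    return approved


# Shortened versions of the three draft replies.
drafts = [
    (date(2026, 7, 12), "We've changed how we order parts so this doesn't repeat."),
    (date(2026, 6, 18), "Thanks for the honest note."),
    (date(2026, 7, 20), "I'll pass that to Marcus."),
]


def ray(review_date, text):
    """Hypothetical stand-in for Ray: edit Jul 12, post the rest."""
    if review_date == date(2026, 7, 12):
        old = "We've changed how we order parts"
        new = "We now order the part before the tech leaves"
        return "edit", text.replace(old, new)
    return "post", None


approved = collect_approved(drafts, ray)
```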

---

### Quiet customers

Ranked by lifetime spend. "Normal" is each customer's own median gap between
jobs. A customer counts as quiet only against that rhythm, so annual customers
who are simply between visits are not on this list.

| Customer | Normal | Current gap | Lifetime | Note |
|---|---|---|---|---|
| Dana R. | 3 months | 7 months | USD 9,140 | Left the Jul 12 one-star |
| M. Alvarez | 6 weeks | 5 months | USD 4,300 | Last job was a reschedule |
| Bellhaven Apts | 4 months | 9 months | USD 3,880 | No complaint on file |

Dana would be first even without the highest spend: she told the business what
was wrong and she has stopped booking. That pairing is the clearest churn
signal in the data.
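
The flag-and-rank logic can be sketched as follows. The 2x cutoff comes from
the skill's churn-signals reference. The 30-day month, the field and function
names, and the annual customer are all assumptions for illustration; the other
figures come from the table.

```python
from dataclasses import dataclass
from statistics import median

QUIET_RATIO = 2.0  # quiet means more than twice the normal gap
MONTH = 30         # assumption: days per month


def normal_gap_days(job_dates):
    """Median number of days between consecutive jobs (needs 3+ jobs)."""
    ordered = sorted(job_dates)
    return median((b - a).days for a, b in zip(ordered, ordered[1:]))


@dataclass
class Customer:
    name: str
    normal_days: float  # would come from normal_gap_days(job history)
    gap_days: float
    lifetime_usd: int
    left_low_review: bool


def quiet_list(customers):
    quiet = [c for c in customers if c.gap_days > QUIET_RATIO * c.normal_days]
    # Low reviewers sort first; within each group, higher spend sorts first.
    return sorted(quiet, key=lambda c: (not c.left_low_review, -c.lifetime_usd))


customers = [
    Customer("Bellhaven Apts", 4 * MONTH, 9 * MONTH, 3880, False),
    Customer("M. Alvarez", 6 * 7, 5 * MONTH, 4300, False),
    Customer("Dana R.", 3 * MONTH, 7 * MONTH, 9140, True),
    Customer("Hypothetical annual", 365, 7 * MONTH, 12000, False),
]

print([c.name for c in quiet_list(customers)])
# ['Dana R.', 'M. Alvarez', 'Bellhaven Apts']
```

The hypothetical annual customer has the same seven-month gap as Dana but
drops out, because seven months is well inside a yearly rhythm.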

Before drafting anything:

```
What's on the table for a win-back?

  Something like a discount or a free check-up
  A straight personal note with no offer
  A call from you

For Dana I'd suggest the call rather than an email. She spent USD 9,000 with
you and just left a one-star — an email reads as a mailing list.
```

Ray picks the call for Dana, a note for the other two, and authorizes a free
fall check-up for Bellhaven. Nothing is drafted until he says so, and nothing
sends until he approves each message.

---

### Do these three things this week

1. **Call Dana R.** She is the highest-value quiet customer and the parts wait
   is why. Her review is also the one dragging the Google average.
2. **Order parts before the tech leaves.** Eleven signals across three sources
   trace to the same gap, and it is the whole reason the rating moved.
3. **Confirm every job the day before.** Six scheduling signals, all
   preventable with one phone call per job.
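
To size the first item, a rough estimate of the Google average without Dana's
review, assuming her one-star is among the 34 and treating the rounded 4.3 as
exact:

$$
\frac{4.3 \times 34 - 1}{33} = \frac{145.2}{33} = 4.4
$$

On those assumptions her review accounts for about 0.1 of the 0.3 drop, which
is why the two process fixes belong on the list alongside the call.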
