# Gotchas — review-reputation

## Gotcha: Posting a public response without approval

**Why it matters:** A review response is permanent, public, and attributed to
the owner by name. It is read by every future customer who finds the review.
There is no version of "we'll fix it next run" that undoes it.

### ✗ Bad

Draft eight responses, post them all, then show the owner what went out.

### ✓ Good

Present each draft next to the review it answers and get a yes on that one
before posting it. Ask for approval one response at a time: a batch approval on
eight public responses is how the wrong one goes live.
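
A minimal sketch of the one-at-a-time gate, assuming two hypothetical
callbacks: `ask_owner` shows a review beside its draft and returns the answer,
and `post` publishes to whichever platform the review came from.

```python
from typing import Callable


def post_with_approval(
    pairs: list[tuple[str, str]],
    ask_owner: Callable[[str, str], bool],  # hypothetical approval prompt
    post: Callable[[str, str], None],       # hypothetical platform call
) -> list[str]:
    """Post each draft only after its own yes; return the reviews held back."""
    held = []
    for review, draft in pairs:
        # One question per draft. Anything other than an explicit True is a no.
        if ask_owner(review, draft) is True:
            post(review, draft)
        else:
            held.append(review)
    return held
```

The question sits inside the loop, so there is no path where one answer covers
several drafts.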

---

## Gotcha: Blending rating averages across platforms

**Why it matters:** Google's 4.3 and Yelp's 4.0 describe different populations
of reviewers. An average of the two is a number that exists nowhere, and the
owner will repeat it to a customer or put it on a truck.

### ✗ Bad

> Your overall rating is 4.2 across 45 reviews.

### ✓ Good

> Google: 4.3 (34 reviews), down from 4.6 last quarter.
>
> Yelp: 4.0 (11 visible). Different reviewer pools; not averaged.
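
One way to keep the numbers apart is to format each platform on its own and
never compute a total. This is a sketch; `PlatformRating`, its fields, and
`rating_line` are hypothetical names.

```python
from dataclasses import dataclass
from typing import Optional


@dataclass
class PlatformRating:  # hypothetical record, one per platform
    platform: str
    average: float
    count: int
    complete: bool                    # False when only some reviews were visible
    previous: Optional[float] = None  # last quarter's average, if known


def rating_line(r: PlatformRating) -> str:
    """Describe a single platform; there is deliberately no combined version."""
    noun = "reviews" if r.complete else "visible"
    line = f"{r.platform}: {r.average:.1f} ({r.count} {noun})"
    # Mention a trend only when it is visible at one decimal place.
    if r.previous is not None and round(r.previous, 1) != round(r.average, 1):
        direction = "down" if r.average < r.previous else "up"
        line += f", {direction} from {r.previous:.1f} last quarter"
    return line + "."


print(rating_line(PlatformRating("Google", 4.3, 34, True, previous=4.6)))
print(rating_line(PlatformRating("Yelp", 4.0, 11, False)))
```

Weighting by count does not rescue the blend: (4.3 × 34 + 4.0 × 11) / 45 is
about 4.2, a rating neither platform shows.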

---

## Gotcha: Treating a partial web scrape as a complete pull

**Why it matters:** Public review pages paginate, truncate, and reorder. A
report built on the first page reads as the whole picture, so the owner
concludes there are no new complaints when there are three on page two.

### ✗ Bad

> Yelp reviews: 6

### ✓ Good

> Yelp (web, partial): 6 — page shows most recent only

Then ask the owner, once, for an export from the platform. It takes two minutes
and fixes every run afterward.
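
A rough sketch of the labelling rule: a web pull counts as partial.
`source_line` is hypothetical.

```python
def source_line(platform: str, count: int, via: str) -> str:
    """Label a review count by how it was obtained ("export" or "web")."""
    complete = via == "export"
    if complete:
        return f"{platform} ({via}): {count}"
    return f"{platform} ({via}, partial): {count} \u2014 page shows most recent only"


print(source_line("Yelp", 6, via="web"))
```

A web pull is labelled "partial" because a missing caveat hides the complaints
on page two.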

---

## Gotcha: Ranking quiet customers by silence alone

**Why it matters:** A list sorted by longest gap fills with annual customers
who are perfectly happy and one-time buyers who were never coming back. The
owner works the top of the list, finds it worthless, and stops using it.

### ✗ Bad

Sort every customer by days since last order and hand over 200 names.

### ✓ Good

Measure each customer's silence against their own median interval between
orders, then rank the overdue ones by past value. Fifteen names the owner will
actually call beat two hundred they won't. Put anyone who left a bad review and
then went quiet at the top regardless of value: they said what was wrong, and
then they left.
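
A minimal sketch of that ranking. The `Customer` fields and function names are
hypothetical.

```python
from dataclasses import dataclass
from datetime import date
from statistics import median


@dataclass
class Customer:  # hypothetical record
    name: str
    orders: list[date]
    past_value: float
    left_bad_review: bool = False


def is_quiet(c: Customer, today: date) -> bool:
    """True if the current gap exceeds 2x this customer's median gap."""
    days = sorted(set(c.orders))  # same-day orders count once
    if len(days) < 3:
        # No rhythm to measure. Compare these to the business's median instead
        # and label them as an estimate (not shown here).
        return False
    gaps = [(later - earlier).days for earlier, later in zip(days, days[1:])]
    return (today - days[-1]).days > 2 * median(gaps)


def call_list(customers: list[Customer], today: date,
              limit: int = 15) -> list[Customer]:
    """Quiet customers only: bad reviewers first, then by past value."""
    quiet = [c for c in customers if is_quiet(c, today)]
    quiet.sort(key=lambda c: (not c.left_bad_review, -c.past_value))
    return quiet[:limit]
```

An annual customer ten months after their last order is still on schedule and
drops out; a monthly customer four months out does not.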

---

## Gotcha: Offering a discount the owner never authorized

**Why it matters:** A win-back message that promises 20% off is a commitment
the owner has to honor once it lands. Drafting it before asking turns a churn
problem into a margin problem, and the owner finds out when the customer
redeems it.

### ✗ Bad

> Hi Dana — we've missed you. Here's 20% off your next service.

Nobody agreed to 20%.

### ✓ Good

Ask what is on the table before drafting: an offer, a plain note, or a call
from the owner. Draft only inside that answer, and say plainly when a call
beats a coupon. To someone who spent USD 9,000, an email reads like a
mailing-list blast.
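
One way to enforce this is to make the owner's answer a required input, so no
offer text exists unless they supplied it. `draft_win_back`, its parameters, and
the message wording are hypothetical.

```python
from typing import Optional


def draft_win_back(name: str, approach: Optional[str],
                   owner_offer: Optional[str] = None) -> str:
    """Draft inside the owner's answer: "offer", "note", or "call"."""
    if approach == "offer":
        if not owner_offer:
            raise ValueError("Owner chose an offer but has not said what it is")
        # The offer is the owner's wording; nothing is filled in by default.
        return f"Hi {name}, we've missed you. {owner_offer}"
    if approach == "note":
        return f"Hi {name}, we've missed you. Is there anything we can help with?"
    if approach == "call":
        # A reminder for the owner, not a message to the customer.
        return f"Owner to call {name}; no message drafted."
    raise ValueError("Ask the owner first: offer, note, or call")
```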

---

## Gotcha: Arguing with a reviewer in public

**Why it matters:** The audience is not the reviewer. It is the next customer
reading the exchange, deciding how this business behaves when provoked. A
correct, well-evidenced rebuttal still loses that reader.

### ✗ Bad

> Our records show the technician arrived within the scheduled window and our
> policy clearly states parts orders take 5-7 business days.

### ✓ Good

Correct one factual point, offer a real contact route, and stop. Keep it under
60 words. If the review breaks platform rules, explain the removal path to the
owner honestly, including that most requests are declined, rather than
promising it will come down.
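
The length and contact rules are mechanical enough to check before a draft
reaches the owner. A small sketch, where `reply_problems` is a hypothetical name
and `contact` is assumed to be a phone number or email the owner has confirmed.

```python
def reply_problems(draft: str, contact: str, limit: int = 60) -> list[str]:
    """List the mechanical rules a public reply breaks (empty list = passes)."""
    problems = []
    words = len(draft.split())  # whitespace-separated count, a rough measure
    if words >= limit:
        problems.append(f"{words} words; keep it under {limit}")
    if contact not in draft:  # contact: assumed owner-confirmed route
        problems.append("no contact route")
    return problems
```

A pass here says nothing about tone. Whether the reply argues still needs a
read.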

---

## Gotcha: PayPal rate limits on dispute queries

**Why it matters:** PayPal's disputes API throttles aggressively on date windows
with many disputes. Silent retries burn the owner's time and tell them nothing.

### ✗ Bad

Retry 3× automatically with no feedback. The owner watches a spinner for 30+
seconds and then gets an error.

### ✓ Good

On the first rate-limit error, skip PayPal, add
`PayPal: rate-limited — not included` to the Sources section, and continue with
the remaining connectors. Mention that the owner can try again with a narrower
date window.
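
A minimal sketch of skip-and-continue, assuming each connector is wrapped in a
zero-argument function and signals throttling with a hypothetical `RateLimited`
exception (for example, raised by the wrapper on an HTTP 429).

```python
from typing import Callable


class RateLimited(Exception):
    """Hypothetical: raised by a connector wrapper when it is throttled."""


def collect_signals(
    connectors: dict[str, Callable[[], list[str]]],
) -> tuple[list[str], list[str]]:
    """Call each connector once; return (signals, Sources section lines)."""
    signals, sources = [], []
    for name, fetch in connectors.items():
        try:
            items = fetch()
        except RateLimited:
            # No retry: record the gap and move on to the next connector.
            sources.append(f"{name}: rate-limited \u2014 not included")
            continue
        signals.extend(items)
        sources.append(f"{name}: {len(items)}")
    return signals, sources
```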

---

## Gotcha: Verbatim quotes paraphrased or summarized

**Why it matters:** The owner needs to see the customer's actual words, not
Claude's interpretation of them. Paraphrase destroys the credibility of the
report.

### ✗ Bad

**Theme: Slow shipping** (8 signals)

> Customers reported that deliveries arrived later than expected.

### ✓ Good

**Theme: Slow shipping** (8 signals)

> "Ordered 2 weeks ago and still nothing — this is unacceptable." — [Gmail]
>
> "Package was 10 days late and support never responded." — [Zoho Desk]
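
One guard is to refuse any quote that does not appear in the source message. A
sketch, assuming the raw message text is still at hand; `format_quote` is a
hypothetical helper.

```python
def format_quote(excerpt: str, message: str, source: str) -> str:
    """Return a blockquote line only if the excerpt is verbatim."""
    # Collapse whitespace so line-wrapped emails still match; words are untouched.
    quote = " ".join(excerpt.split())
    if not quote or quote not in " ".join(message.split()):
        raise ValueError("Not a verbatim excerpt of the source message")
    return f'> "{quote}" \u2014 [{source}]'
```

The match is case-sensitive on purpose: tidying a customer's capitalization is
already a small paraphrase.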

---

## Gotcha: HubSpot returning 0 tickets treated as an error

**Why it matters:** Test portals and new accounts legitimately have 0 tickets.
Surfacing a warning creates noise and erodes trust.

### ✗ Bad

> ⚠️ HubSpot returned 0 tickets. Check your connection or permissions.

### ✓ Good

Record `HubSpot tickets: 0` in the Sources section and continue. Only flag a
connector issue if authentication itself fails.
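
A minimal sketch of the distinction: the warning depends on an authentication
failure, never on the count. `fetch_tickets`, `AuthError`, and the failure
wording are hypothetical stand-ins for whatever the connector provides.

```python
from typing import Callable


class AuthError(Exception):
    """Hypothetical: raised when the connector cannot authenticate."""


def hubspot_source_line(fetch_tickets: Callable[[], list]) -> tuple[str, bool]:
    """Return (Sources section line, whether to flag a connector issue)."""
    try:
        tickets = fetch_tickets()  # hypothetical connector call
    except AuthError:
        return "HubSpot: authentication failed", True
    # An empty list is a valid answer and takes the same path as any other count.
    return f"HubSpot tickets: {len(tickets)}", False
```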

---

## Gotcha: Gmail keyword list too narrow

**Why it matters:** Customers often skip the standard complaint keywords. A
1-star experience tends to surface as "took forever" or "never again," not
"disappointed."

### ✗ Bad

Search only for: `refund cancel unhappy`

### ✓ Good

Use the full seed list in `sources.md`, which includes phrasings like "took
forever" and "never again." Let theme extraction separate signal from noise:
over-inclusion is cheaper than a missed theme.
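
A small sketch of the loose first pass, run locally over message text. `SEEDS`
holds only the terms named in this section as a stand-in for the real list in
`sources.md`, and `candidates` is a hypothetical name.

```python
# Stand-in only: the full seed list lives in sources.md.
SEEDS = ["refund", "cancel", "unhappy", "disappointed",
         "took forever", "never again"]


def candidates(messages: list[str], seeds: list[str] = SEEDS) -> list[str]:
    """Keep any message containing any seed, ignoring case."""
    # Substring matching is deliberately loose: "cancel" also catches "cancelled".
    return [m for m in messages if any(s.lower() in m.lower() for s in seeds)]


inbox = ["The repair took forever.", "Thanks, see you Tuesday!"]
print(candidates(inbox, ["refund", "cancel", "unhappy"]))  # → []
print(candidates(inbox))  # → ['The repair took forever.']
```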
