# Review responses

Every response is drafted for approval and posted only after the owner has
read and approved it. A public response cannot be taken back.

Read `../../../shared/voice-profile.md` before drafting. These go out under the
owner's name, in public, permanently. A guessed voice is worse here than
anywhere else in the plugin.

**Keep every reply under 60 words.** A long reply reads as arguing, whatever
it says.
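
The limit is easy to check before a draft reaches the owner. A minimal sketch,
assuming words are counted by splitting on whitespace (so a phone number or a
signature counts toward the total); the function names are hypothetical.

```python
MAX_WORDS = 60  # "under 60" means 59 is the longest allowed reply


def word_count(reply: str) -> int:
    """Count words. Assumption: any whitespace-separated token is a word."""
    return len(reply.split())


def within_limit(reply: str) -> bool:
    """Hypothetical pre-check: True when the draft is short enough to present."""
    return word_count(reply) < MAX_WORDS


print(within_limit("Thanks Dana. Glad it's running right."))  # True
```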

---

## Negative review

Four parts, in order:

1. **Name the specific thing.** Write "You waited nine days for a part," not
   "we're sorry for your experience." The reviewer needs to see that their
   review was read.
2. **Say what changed,** if anything genuinely did. If nothing has, skip this
   part rather than inventing a policy.
3. **Move it offline with a real route.** A name and a number, not "please
   contact us."
4. **Stop.** No policy explanation, no context about how busy the season was.
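
The four parts above can be sketched as an assembly step. This is a minimal
sketch, assuming each sentence has already been written in the owner's voice;
the function, its parameters, and the closing "Call ..." wording are
hypothetical.

```python
from typing import Optional


def draft_negative_reply(
    specific_issue: str,
    contact_name: str,
    phone: str,
    what_changed: Optional[str] = None,
) -> str:
    """Hypothetical helper: join the parts in order and add nothing else."""
    # Part 3 needs a real route, so refuse to draft without a name and number.
    if not contact_name.strip() or not phone.strip():
        raise ValueError("an offline route needs a name and a number")

    parts = [specific_issue]          # 1. name the specific thing
    if what_changed:                  # 2. included only if something changed
        parts.append(what_changed)
    # 3. move it offline (assumed wording)
    parts.append(f"Call {contact_name} directly at {phone}.")
    return " ".join(parts)            # 4. stop


print(draft_negative_reply("You waited nine days for a part.", "Ray", "555-0142"))
```

`what_changed` defaults to nothing, so leaving part 2 out is the easy path and
a claimed change has to be supplied on purpose.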

### ✗ Bad

> We're sorry you feel this way. Our records show the technician arrived
> within the scheduled window and our policy clearly states that parts
> orders can take 5-7 business days. We pride ourselves on customer service
> and hope you'll give us another chance.

It is defensive, it cites policy at someone who is upset, and every future
customer who finds it will read it as a rebuttal.

### ✓ Good

> Nine days for a blower motor is too long, and you shouldn't have had to
> chase us for updates. We've changed how we order parts so this doesn't
> repeat. Call me directly at 555-0142 and I'll make the wait right.
> — Ray

---

## Positive review

Short, specific, and clearly written by a person. Thank them for the thing
they actually mentioned. A copy-pasted "Thanks for the 5 stars!" under
fourteen reviews in a row tells every reader the responses are automated.

### ✓ Good

> Thanks, Dana. Marcus said the crawlspace was a tight one. Glad it's running
> right. Give us a shout when it's time for the fall check.
> — Ray
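
Copy-pasted thanks can be caught before the drafts are presented. A minimal
sketch, assuming two replies count as the same once case and punctuation are
ignored; it will miss lightly reworded templates, and the names are
hypothetical.

```python
import re
from collections import Counter


def normalize(reply: str) -> str:
    """Lowercase and drop punctuation. Assumption: English-language replies."""
    return " ".join(re.findall(r"[a-z0-9']+", reply.lower()))


def repeated_replies(replies: list[str]) -> list[str]:
    """Hypothetical check: normalized texts that appear more than once."""
    counts = Counter(normalize(r) for r in replies)
    return [text for text, n in counts.items() if n > 1]


drafts = [
    "Thanks for the 5 stars!",
    "thanks for the 5 stars",
    "Glad it's running right.",
]
print(repeated_replies(drafts))  # ['thanks for the 5 stars']
```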

---

## Mixed review

Answer both halves honestly. Owners tend to reply only to the compliment,
which reads as ducking the complaint.

### ✓ Good

> Thanks for the kind words about the install. You're right about the
> scheduling: we double-booked that Thursday and you paid for it. We've
> moved to same-day confirmation calls since. — Ray

---

## Unfair or false review

Stay calm, correct the one factual point, and stop. The audience is not the
reviewer; it is the next customer reading the exchange, and they are watching
how the business behaves under provocation.

### ✓ Good

> We don't have a record of a service call at this address, so this may be a
> mix-up with another company. If we did work for you, call me at 555-0142
> and I'll sort it out. — Ray

**Escalation.** Removal is worth requesting only when a review clearly breaks
the platform's rules: wrong business, no actual transaction, personal attacks,
or an obvious conflict of interest. Tell the owner where the platform's bar
for removal sits, that most requests are declined, and that a calm public
reply usually does more good than a removal fight. Never tell the owner a
review will be removed; the platform decides.
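
The escalation rule can be sketched as a small decision. This assumes a person
has already judged which grounds clearly apply; the enum, the function, and
the message wording are hypothetical and do not mirror any platform's policy
categories.

```python
from enum import Enum


class Ground(Enum):
    """Hypothetical labels for the four grounds listed in this guide."""
    WRONG_BUSINESS = "wrong business"
    NO_TRANSACTION = "no actual transaction"
    PERSONAL_ATTACK = "personal attack"
    CONFLICT_OF_INTEREST = "conflict of interest"


def escalation_note(clear_grounds: set[Ground]) -> str:
    """Return a note for the owner (assumed wording). It never promises removal."""
    if not clear_grounds:
        return "No clear rule break. Reply calmly in public."
    # Sort so the note reads the same on every run.
    reasons = ", ".join(sorted(g.value for g in clear_grounds))
    return (
        f"Removal is worth requesting ({reasons}). "
        "Most requests are declined; the platform decides."
    )


print(escalation_note({Ground.WRONG_BUSINESS}))
```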

---

## Approval flow

Present each draft with the review it answers, so the owner judges them
together:

```
★☆☆☆☆  Google · Jul 12 · Dana R.
"Waited nine days for a part and had to call three times to get an update."

Draft reply:
  Nine days for a blower motor is too long, and you shouldn't have had to
  chase us for updates. We've changed how we order parts so this doesn't
  repeat. Call me directly at 555-0142 and I'll make the wait right. — Ray

Post this, edit it, or skip it?
```

Get approval one at a time. Batch-approving eight public responses is how a
wrong one goes live.
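
A minimal sketch of that loop, assuming `ask` shows a prompt to the owner and
returns their answer, and `post` publishes one reply. Both callables and the
`Draft` record are hypothetical stand-ins, not a platform API.

```python
from dataclasses import dataclass
from typing import Callable


@dataclass
class Draft:
    """Hypothetical record pairing a review with its drafted reply."""
    review_id: str
    review: str
    reply: str


def run_approvals(
    drafts: list[Draft],
    ask: Callable[[str], str],          # assumed: prompts the owner
    post: Callable[[str, str], None],   # assumed: publishes one reply
) -> list[str]:
    """Present each draft with its review; return the IDs that were posted."""
    posted = []
    for draft in drafts:
        reply = draft.reply
        while True:
            prompt = (
                f"{draft.review}\n\nDraft reply:\n  {reply}\n\n"
                "Post this, edit it, or skip it? "
            )
            choice = ask(prompt).strip().lower()
            if choice == "post":
                post(draft.review_id, reply)
                posted.append(draft.review_id)
                break
            if choice == "skip":
                break
            if choice == "edit":
                reply = ask("Revised reply: ")
            # After an edit or an unrecognized answer, show the draft again.
    return posted


# Scripted answers stand in for the owner; a dict stands in for the platform.
answers = iter(["edit", "New text.", "post", "skip"])
live: dict[str, str] = {}
queue = [Draft("r1", "Slow.", "Old text."), Draft("r2", "Fine.", "Thanks.")]
posted_ids = run_approvals(queue, lambda _: next(answers), live.__setitem__)
print(posted_ids, live)  # ['r1'] {'r1': 'New text.'}
```

There is no "post all" branch, and an edited reply is shown again before it
can go live.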

---

## Timing

Respond to negative reviews within about two days. A complaint answered
promptly reads as a business paying attention; the same words a month later
read as damage control.

Do not respond to a review the owner has already answered. Check for an
existing owner response before drafting anything.
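
Both timing rules can be applied when building the drafting queue. A minimal
sketch, assuming a two-day window and that one or two stars counts as
negative; the `Review` fields, function names, and sample dates are
hypothetical.

```python
from dataclasses import dataclass
from datetime import date, timedelta

NEGATIVE_MAX_STARS = 2                # assumption: 1-2 stars is negative
RESPONSE_WINDOW = timedelta(days=2)   # assumption: two-day target


@dataclass
class Review:
    """Hypothetical review record."""
    review_id: str
    stars: int
    posted: date
    owner_replied: bool


def drafting_queue(reviews: list[Review]) -> list[Review]:
    """Drop answered reviews, then order negatives first, oldest first."""
    unanswered = [r for r in reviews if not r.owner_replied]
    # False sorts before True, so negative reviews lead the queue.
    return sorted(unanswered, key=lambda r: (r.stars > NEGATIVE_MAX_STARS, r.posted))


def is_overdue(review: Review, today: date) -> bool:
    """True for an unanswered negative review older than the window."""
    return (
        not review.owner_replied
        and review.stars <= NEGATIVE_MAX_STARS
        and today - review.posted > RESPONSE_WINDOW
    )


reviews = [
    Review("a", 5, date(2024, 7, 10), False),
    Review("b", 1, date(2024, 7, 12), False),
    Review("c", 2, date(2024, 7, 9), True),
]
print([r.review_id for r in drafting_queue(reviews)])  # ['b', 'a']
```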
