# Sources

A full run needs one backbone source; everything else deepens it. With nothing
connected at all, the skill still works on day one from web research and
pasted or exported reviews.

| Source | Status | What it gives |
|---|---|---|
| A CRM (HubSpot, Monday.com, Salesforce, Zoho CRM), a payments connector (PayPal, Square, Stripe), **or** a storefront (Shopify, Square) | Required: one connector from any of the three categories | CRM: tickets and feedback. Payments: disputes and refunds. Storefront: order history (who bought what and when) plus fulfillment and refund patterns |
| Support desk (Zoho Desk) | Optional | Tickets by customer, priority, and status — complaints in the customer's own words |
| Gmail | Optional | Complaint and praise language in threads |
| Web research | Always available | Publicly visible reviews on Google, Yelp, Facebook |
| Pasted or exported reviews | Always available | The best source there is, with dates and ratings |

---

## Public reviews

**Preferred: an export.** Google Business Profile and Yelp both let the owner
download their reviews. An export carries the rating, date, reviewer name, and
full text, and it includes reviews the public page paginates away. Ask for one
the first time this skill runs; it takes the owner two minutes and improves
every run afterward.

**Fallback: what is visible on the web.** Fetch the business's public review
pages and read what renders. The result is useful but partial, because pages
truncate, paginate, and reorder reviews. Say so in the Sources block rather
than presenting a partial pull as a complete one.

**Also fine: pasted text.** The owner drops reviews into the chat. Tag them
`[Review]` like any other source and use them.

Never blend ratings from different sources into one average. Google's average
and Yelp's average describe different populations of reviewers, and an owner
who repeats a blended figure to a customer will be wrong.
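
A minimal sketch of per-source averaging, assuming each review has already
been parsed into a dict with `source` and `rating` keys. Those keys, the
function name, and the sample ratings are hypothetical.

```python
from collections import defaultdict


def averages_by_source(reviews):
    """Return {source: (count, average)}; no cross-source figure is computed."""
    ratings = defaultdict(list)
    for review in reviews:
        # Pasted reviews may have no star rating; leave those out of the average.
        if review.get("rating") is not None:
            ratings[review["source"]].append(review["rating"])
    return {
        source: (len(values), round(sum(values) / len(values), 1))
        for source, values in ratings.items()
    }


# Placeholder data for illustration only (hypothetical field names).
sample = [{"source": "Google", "rating": r} for r in (5, 5, 4, 4)]
sample += [{"source": "Yelp", "rating": r} for r in (2, 3)]

for source, (count, average) in averages_by_source(sample).items():
    print(f"{source}: {average} from {count} reviews")
# Google: 4.5 from 4 reviews
# Yelp: 2.5 from 2 reviews
```

With these placeholder ratings, a blended average would be about 3.8, a number
that appears on neither site.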

---

## Disputes and tickets

**PayPal disputes.** Fetch disputes opened in the window. PayPal throttles
aggressively on wide date windows. On the first rate-limit error, stop, record
`PayPal: rate-limited — not included` in Sources, and continue. Do not retry
silently; suggest a narrower window instead.
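
The stop-on-first-error rule can be sketched as follows. `fetch_disputes` and
`RateLimited` are hypothetical stand-ins for the PayPal connector and its
rate-limit error.

```python
class RateLimited(Exception):
    """Hypothetical error the connector raises on a rate-limit response."""


# \u2014 is the dash used in the Sources wording.
RATE_LIMITED_LINE = "PayPal: rate-limited \u2014 not included"


def pull_paypal_disputes(fetch_disputes):
    """Return (disputes, sources_line). Never retries after a rate limit."""
    try:
        disputes = fetch_disputes()
    except RateLimited:
        return [], RATE_LIMITED_LINE
    return disputes, f"PayPal disputes: {len(disputes)}"


def throttled_fetch():
    """Fake connector: raises a rate-limit error."""
    raise RateLimited()


disputes, line = pull_paypal_disputes(throttled_fetch)
print(len(disputes))  # 0
```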

**Stripe disputes and refunds.** Call `GET /v1/disputes` (via
`stripe_api_read`) for disputes created in the window, and keep each one's
`reason` and `status`. Call `GET /v1/refunds` for the same window, since a run
of refunds against one product shows up as a theme before anyone writes a
review about it. A dispute's `evidence_details.due_by` is a deadline, so
surface any open one in the "do these three things" list.
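
One way to pick out those deadlines from dispute objects already fetched. It
assumes `due_by` is a Unix timestamp that may be null, and it treats
`needs_response` and `warning_needs_response` as "open". The function name and
sample records are hypothetical.

```python
from datetime import datetime, timezone

# Assumption: these are the statuses where the owner still has to act.
OPEN_STATUSES = {"needs_response", "warning_needs_response"}


def open_deadlines(disputes):
    """Return (due_date, id, reason) for open disputes, soonest first."""
    found = []
    for dispute in disputes:
        due_by = (dispute.get("evidence_details") or {}).get("due_by")
        if dispute["status"] in OPEN_STATUSES and due_by:
            due = datetime.fromtimestamp(due_by, tz=timezone.utc).date()
            found.append((due, dispute["id"], dispute["reason"]))
    return sorted(found)


def stamp(year, month, day):
    """Hypothetical helper: build a UTC timestamp for the sample data."""
    return int(datetime(year, month, day, tzinfo=timezone.utc).timestamp())


# Placeholder records for illustration only.
sample = [
    {"id": "sample-a", "status": "needs_response", "reason": "duplicate",
     "evidence_details": {"due_by": stamp(2025, 8, 4)}},
    {"id": "sample-b", "status": "won", "reason": "fraudulent",
     "evidence_details": {"due_by": stamp(2025, 7, 1)}},
    {"id": "sample-c", "status": "needs_response", "reason": "fraudulent",
     "evidence_details": {"due_by": stamp(2025, 8, 1)}},
]

for due, dispute_id, reason in open_deadlines(sample):
    print(due, dispute_id, reason)
# 2025-08-01 sample-c fraudulent
# 2025-08-04 sample-a duplicate
```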

**Square disputes.** Call the disputes endpoint through `make_api_request` for
the window, and treat the results the same way as Stripe disputes.

**HubSpot tickets and feedback.** Fetch open and recently closed tickets, plus
any feedback submissions. Zero tickets is a legitimate state for a new or
small portal: record `HubSpot tickets: 0` and move on. Flag a connector
problem only when authentication itself fails.
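
A small sketch of the difference between an empty result and a broken
connector. `fetch_tickets`, `AuthError`, and the failure wording are
hypothetical.

```python
class AuthError(Exception):
    """Hypothetical error the connector raises when authentication fails."""


def hubspot_sources_line(fetch_tickets):
    """Return (sources_line, connector_problem)."""
    try:
        tickets = fetch_tickets()
    except AuthError:
        # The only case flagged as a connector problem (wording is assumed).
        return "HubSpot tickets: authentication failed, not included", True
    # An empty list is a valid answer and is reported as a count of 0.
    return f"HubSpot tickets: {len(tickets)}", False


print(hubspot_sources_line(lambda: []))  # ('HubSpot tickets: 0', False)
```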

**Zoho Desk tickets.** Call `getTickets` for the window (set `receivedInDays`
to 30 or 90 to match it; sort by `recentThread`), then call `getThreads` on
the tickets whose subject reads as a complaint to get the customer's verbatim
words. `getTicketsMetrics` gives the open, overdue, and on-hold counts for the
header. Open tickets with priority High belong in the Disputes and tickets
count, not only in the theme list. `getTickets` rejects an `include`
parameter; ask for extra fields with `fields` instead.
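
A sketch of building the `getTickets` arguments and picking out the tickets
that belong in the count. Both function names are hypothetical.

```python
def get_tickets_args(window_days, fields=None):
    """Build getTickets arguments; an `include` key is never added."""
    if window_days not in (30, 90):
        raise ValueError("window_days must be 30 or 90")
    args = {"receivedInDays": window_days, "sortBy": "recentThread"}
    if fields:
        args["fields"] = fields
    return args


def open_high_priority(tickets):
    """Tickets that go into the Disputes and tickets count."""
    return [
        t for t in tickets
        if t.get("status") == "Open" and t.get("priority") == "High"
    ]


print(get_tickets_args(90))
# {'receivedInDays': 90, 'sortBy': 'recentThread'}
```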

---

## Email

Search the window for threads containing complaint and praise language. Seed
list, deliberately wide:

```
refund  cancel  unhappy  issue  problem  disappointed  frustrated  broken
late  slow  wrong  missing  never again  took forever  thank you  lifesaver
recommend  great job
```

Customers rarely use the word "disappointed." They write "took forever" and
"never again." Over-inclusion is cheap here because theme extraction filters
the noise; a narrow keyword list silently loses whole themes.

From each matching thread, pull the subject line and one or two sentences of
the customer's own words, enough to quote verbatim later.
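
A minimal sketch of applying the seed list and keeping the matching sentences,
assuming the subject and body arrive as plain text. The function name, the
naive punctuation-based sentence split, and the sample message are
hypothetical.

```python
import re

SEEDS = [
    "refund", "cancel", "unhappy", "issue", "problem", "disappointed",
    "frustrated", "broken", "late", "slow", "wrong", "missing",
    "never again", "took forever", "thank you", "lifesaver",
    "recommend", "great job",
]
# Word boundary at the start only, so "refunded" and "cancelled" also match.
PATTERN = re.compile(
    r"\b(?:" + "|".join(re.escape(seed) for seed in SEEDS) + r")",
    re.IGNORECASE,
)


def excerpt(subject, body, limit=2):
    """Return the subject and up to `limit` sentences, or None if nothing matches."""
    text = " ".join(body.split())  # rejoin phrases broken across lines
    sentences = re.split(r"(?<=[.!?])\s+", text)
    hits = [s for s in sentences if PATTERN.search(s)]
    if not hits and not PATTERN.search(subject):
        return None
    # If only the subject matched, fall back to the opening sentences.
    return {"subject": subject, "quotes": (hits or sentences)[:limit]}


# Placeholder message for illustration only.
found = excerpt("My order", "Hi there. The delivery took\nforever. Never again!")
print(found["quotes"])  # ['The delivery took forever.', 'Never again!']
```

The sentences stay in a list so that two non-adjacent ones are never joined
into a quote the customer did not write. Prefix matching also lets "late"
catch "later", which is the cheap kind of over-inclusion.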

---

## Shopify

Covered in `churn-signals.md`. In short: orders, fulfillment times, and
refunds, read as behavior rather than opinion.

---

## Reporting what you got

Every run ends with an honest Sources block that lists counts and names any
failures:

```
Sources pulled — Apr 28 to Jul 27

  Google reviews (export)      14
  Yelp (web, partial)           6   — page shows most recent only
  Stripe disputes               3
  Stripe refunds                7
  HubSpot tickets               0
  Zoho Desk tickets            12   — 2 open, priority High
  Gmail threads                11
  Shopify orders              182
```

Name the connector that was actually read on each line (the example above is
a Stripe and Zoho Desk shop; a PayPal and HubSpot shop lists those). The dash
matters as much as the numbers. A source that is missing looks exactly like a
source with nothing bad in it unless it is named.
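
One way to make that hard to get wrong is to loop over the sources that were
attempted rather than the ones that returned data. In this sketch the function
name, the `(count, note)` result shape, and the "not read" default are
hypothetical; the column widths follow the example block.

```python
DASH = "\u2014"  # the dash used in the Sources block


def sources_block(window, attempted, results):
    """Render one line per attempted source, including any that failed."""
    lines = [f"Sources pulled {DASH} {window}", ""]
    for label in attempted:
        # A source with no recorded result is still named (assumed wording).
        count, note = results.get(label, (None, "not read"))
        shown = "" if count is None else str(count)  # 0 is printed, None is blank
        line = f"  {label:<28}{shown:>3}"
        if note:
            line += f"   {DASH} {note}"
        lines.append(line)
    return "\n".join(lines)


block = sources_block(
    "Apr 28 to Jul 27",
    ["Yelp (web, partial)", "HubSpot tickets", "Gmail threads"],
    {
        "Yelp (web, partial)": (6, "page shows most recent only"),
        "HubSpot tickets": (0, ""),
    },
)
print(block)
```

Here HubSpot prints a real `0`, while Gmail has no result and prints a blank
count with a note, so the two cases cannot be confused.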
