# Audit Checklist

Everything to check on a crawl, and how to rank what comes back.

The audit works on any public website and needs no connector. Fetch the pages, read the HTML, and record what is there.

---

## What to fetch

| Target | Why |
|---|---|
| Homepage | Titles, main claims, structured data, navigation |
| Each service or category page | The pages that should rank for what customers search |
| Location pages | Local search depends on these existing and being distinct |
| Contact and about | Where hours, address, service area, and credentials live |
| Blog or resources, recent items | Whether content is current and whether it answers real questions |
| `/robots.txt` | Crawler rules, including AI crawlers |
| `/sitemap.xml` | Whether pages are discoverable at all |
| `/llms.txt` | Usually absent, and its absence is a finding |

Name anything unreachable. A 404 on a page linked from the main menu is itself a finding.
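
A minimal sketch of the fetch step, assuming the page paths have already been collected from the site's navigation. The function names, user agent string, timeout, and `example.com` paths are hypothetical. Anything other than a 200 response is treated as unreachable, which is a simplification.

```python
from urllib.error import HTTPError
from urllib.parse import urljoin
from urllib.request import Request, urlopen

# The three fixed files from the table. Page paths vary per site.
FIXED_PATHS = ["/robots.txt", "/sitemap.xml", "/llms.txt"]


def http_status(url):
    """Return the HTTP status code, or None if no response arrived."""
    # Assumption: the user agent string and timeout are placeholders.
    request = Request(url, headers={"User-Agent": "site-audit-example"})
    try:
        with urlopen(request, timeout=10) as response:
            return response.status
    except HTTPError as error:
        return error.code
    except OSError:  # DNS failure, refused connection, timeout
        return None


def unreachable(base_url, page_paths, status_of=http_status):
    """List (url, status) for every target that did not return 200."""
    findings = []
    for path in ["/", *page_paths, *FIXED_PATHS]:
        url = urljoin(base_url, path)
        status = status_of(url)
        if status != 200:
            findings.append((url, status))
    return findings


# Hypothetical statuses stand in for the network so the example runs offline.
fake = {
    "https://example.com/services/boilers": 404,
    "https://example.com/llms.txt": 404,
}
print(unreachable("https://example.com", ["/services/boilers", "/contact"],
                  status_of=lambda url: fake.get(url, 200)))
# [('https://example.com/services/boilers', 404), ('https://example.com/llms.txt', 404)]
```

Leave out `status_of` to make real requests.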

---

## Technical checks

| Check | Pass looks like |
|---|---|
| Robots rules | No blanket disallow blocking search or AI crawlers by accident |
| Sitemap | Present, current, listing real URLs, referenced in robots.txt |
| HTTPS | Whole site, no mixed content |
| Renders without JavaScript | Main content present in the raw HTML response |
| Canonical tags | One per page, pointing at itself unless deliberately consolidating |
| Mobile layout | Readable and tappable at phone width |
| Page speed | Main content visible in a couple of seconds on a normal connection |
| Broken links | None in the main navigation or on money pages |
| Duplicate content | No paragraph repeated across location pages with only the town name swapped |
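
The robots, sitemap-reference, and duplicate-content rows can be checked mechanically. This is a sketch, assuming Python 3.8 or later and a crawler list chosen for illustration. The function names and towns are hypothetical. The standard library's robots parser may not resolve wildcard or overlapping rules the way each crawler does, so read the file as well.

```python
from collections import defaultdict
from urllib.robotparser import RobotFileParser

# Assumption: an illustrative list, not a complete one.
CRAWLERS = ["Googlebot", "Bingbot", "GPTBot", "ClaudeBot"]


def robots_findings(robots_txt, url):
    """Report crawlers blocked from url and a missing Sitemap line."""
    parser = RobotFileParser()
    parser.parse(robots_txt.splitlines())
    findings = [f"{bot} blocked" for bot in CRAWLERS
                if not parser.can_fetch(bot, url)]
    if not parser.site_maps():
        findings.append("no Sitemap line")
    return findings


def town_swapped_duplicates(pages):
    """pages maps a town to its page's paragraphs. Return the shared ones."""
    seen = defaultdict(set)
    for town, paragraphs in pages.items():
        for paragraph in paragraphs:
            # Mask the town and collapse whitespace before comparing.
            masked = paragraph.lower().replace(town.lower(), "{town}")
            seen[" ".join(masked.split())].add(town)
    return {text: sorted(towns) for text, towns in seen.items()
            if len(towns) > 1}


robots = "User-agent: GPTBot\nDisallow: /\n\nUser-agent: *\nAllow: /\n"
print(robots_findings(robots, "https://example.com/"))
# ['GPTBot blocked', 'no Sitemap line']

# Hypothetical location pages.
locations = {
    "Ashford": ["Boiler repair in Ashford.", "Near the rail station."],
    "Brookside": ["Boiler repair in Brookside."],
}
print(town_swapped_duplicates(locations))
# {'boiler repair in {town}.': ['Ashford', 'Brookside']}
```

The duplicate check catches only exact matches after the swap. Lightly reworded copies still need a human read.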

---

## On-page checks, per page

| Check | Pass looks like |
|---|---|
| Title tag | Present, unique, under about 60 characters, says what the page is |
| Meta description | Present, unique, under about 155 characters, reads like a person wrote it |
| H1 | Exactly one, matching what the page is about |
| Heading order | H2s and H3s in a sensible nesting, not chosen for how they look |
| Image alt text | Descriptive of the image, not a keyword list |
| Internal links | Money pages reachable in two clicks from the homepage |
| Word count | Enough to answer the question. There is no target number: a thin page is a symptom, not the disease |
| Contact info | Consistent name, address, phone across every page |
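
A minimal sketch of the countable on-page checks, using the approximate 60 and 155 character limits from the table as hard cutoffs. The class and function names and the sample HTML are hypothetical. Uniqueness across pages and the quality of the wording are not covered.

```python
from html.parser import HTMLParser


class PageFacts(HTMLParser):
    """Collect the title, meta description, headings, and images without alt."""

    def __init__(self):
        super().__init__()
        self.title = ""
        self.description = ""
        self.levels = []
        self.no_alt = []
        self._in_title = False

    def handle_starttag(self, tag, attrs):
        attrs = dict(attrs)
        if tag == "title" and not self.title:  # ignore later SVG titles
            self._in_title = True
        elif tag == "meta" and (attrs.get("name") or "").lower() == "description":
            self.description = attrs.get("content") or ""
        elif tag in ("h1", "h2", "h3", "h4", "h5", "h6"):
            self.levels.append(int(tag[1]))
        elif tag == "img" and "alt" not in attrs:
            self.no_alt.append(attrs.get("src"))

    def handle_endtag(self, tag):
        if tag == "title":
            self._in_title = False

    def handle_data(self, data):
        if self._in_title:
            self.title += data


def on_page_findings(html):
    page = PageFacts()
    page.feed(html)
    page.close()
    findings = []
    # Assumption: the table's approximate limits are applied as exact ones.
    for label, text, limit in [("title", page.title.strip(), 60),
                               ("meta description", page.description.strip(), 155)]:
        if not text:
            findings.append(f"{label} missing")
        elif len(text) > limit:
            findings.append(f"{label} over {limit} characters")
    if page.levels.count(1) != 1:
        findings.append(f"{page.levels.count(1)} H1 tags")
    for previous, current in zip(page.levels, page.levels[1:]):
        if current > previous + 1:  # a level was skipped going down
            findings.append(f"heading jumps from H{previous} to H{current}")
    findings += [f"no alt attribute: {src}" for src in page.no_alt]
    return findings


sample = ('<title>Boiler Repair</title><h1>Boilers</h1>'
          '<h3>Prices</h3><img src="van.jpg">')
print(on_page_findings(sample))
# ['meta description missing', 'heading jumps from H1 to H3', 'no alt attribute: van.jpg']
```

An empty `alt=""` passes on purpose, since that is the standard way to mark a decorative image.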

---

## Content checks

- Does each page answer a question a customer would actually type or ask out loud?
- Are the facts a customer needs (price range, service area, hours, what is included) stated plainly, or buried in marketing prose?
- Is anything contradicted elsewhere on the site? Listing two different phone numbers is a common and costly example.
- Is anything out of date? Check prices, staff, service areas, and the copyright year.
- Is there a page for each real service, or one page listing everything?
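
Most of these questions need judgment, but conflicting phone numbers and a stale copyright year can be found by pattern. A sketch, assuming ten-digit North American numbers written with separators and page text already stripped of HTML. The function names, paths, and numbers are hypothetical.

```python
import re
from collections import defaultdict

# Assumption: formats like (212) 555-0100, 212-555-0100, or 212.555.0100.
PHONE = re.compile(r"\(?\b\d{3}\)?[\s.-]\d{3}[\s.-]\d{4}\b")
# Matches a copyright sign or word, then a year or the last year of a range.
COPYRIGHT = re.compile(
    r"(?:\u00a9|copyright)\s*(?:\d{4}\s*[-\u2013]\s*)?(\d{4})", re.IGNORECASE)


def phones_by_page(pages):
    """Map each distinct number (digits only) to the pages that show it."""
    found = defaultdict(set)
    for path, text in pages.items():
        for match in PHONE.findall(text):
            found[re.sub(r"\D", "", match)].add(path)
    return {number: sorted(paths) for number, paths in found.items()}


def stale_copyright(pages, current_year):
    """List pages with a copyright year earlier than current_year."""
    return [path for path, text in pages.items()
            if any(int(year) < current_year for year in COPYRIGHT.findall(text))]


# Hypothetical page text.
pages = {
    "/": "Call (212) 555-0100. Copyright 2019-2026",
    "/contact": "Phone: 212-555-0100",
    "/about": "Reach us on 212.555.0199. Copyright 2021",
}
print(phones_by_page(pages))
# {'2125550100': ['/', '/contact'], '2125550199': ['/about']}
print(stale_copyright(pages, 2026))
# ['/about']
```

A second number is a lead, not a verdict. It may be a legitimate fax or after-hours line, so confirm it with the owner before reporting it.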

---

## Off-site checks

| Source | What to check |
|---|---|
| Google Business Profile | Claimed, complete, hours correct, categories right |
| Industry directories | Listed in the trade-specific directories that assistants and search both read |
| Review platforms | Presence and recency, not just star count |
| Local citations | Name, address, phone matching the site exactly |

Mismatched details across listings are one of the most common causes of a business being described wrong by both search and assistants.
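
One way to record those mismatches, assuming each listing's details are copied by hand into a dictionary. The function names, labels, addresses, and phone numbers are hypothetical. The sketch separates a formatting difference from a different fact.

```python
import re


def squash(value):
    """Lowercase and drop everything except letters and digits."""
    return re.sub(r"[^a-z0-9]", "", value.lower())


def compare_listing(site, listing):
    """Label each name, address, or phone field that is not an exact match."""
    mismatches = {}
    for field in ("name", "address", "phone"):
        expected, actual = site[field], listing.get(field)
        if not actual:
            mismatches[field] = "missing"
        elif actual != expected:
            same = squash(actual) == squash(expected)
            mismatches[field] = "formatting only" if same else "different"
    return mismatches


# Hypothetical address and phone details.
site = {"name": "Okonkwo Mechanical", "address": "12 Example St",
        "phone": "(212) 555-0100"}
listing = {"name": "Okonkwo Mechanical", "address": "40 Sample Ave",
           "phone": "212-555-0100"}
print(compare_listing(site, listing))
# {'address': 'different', 'phone': 'formatting only'}
```

Abbreviations are not expanded, so "St" against "Street" comes back as `different` and needs a second look.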

---

## Scoring

Score every finding on two axes, impact and effort. Rank by impact first.

| Impact | Meaning |
|---|---|
| High | Blocks discovery entirely, or states something false about the business |
| Medium | Reduces how well a page performs or how accurately it is understood |
| Low | Real improvement, no urgency |

| Effort | Meaning |
|---|---|
| Small | One file, one field, under an hour |
| Medium | A page rewrite or a batch of edits |
| Large | Structural work: new pages, a template change, or anything that needs a developer |
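
The two scales translate into a sort key. A minimal sketch, assuming ties on impact go to the smaller effort, which this checklist does not state as a rule. The `Finding` type and the sample findings are hypothetical.

```python
from dataclasses import dataclass

# Lower numbers sort first.
IMPACT = {"High": 0, "Medium": 1, "Low": 2}
EFFORT = {"Small": 0, "Medium": 1, "Large": 2}


@dataclass(frozen=True)
class Finding:
    title: str
    impact: str
    effort: str


def rank(findings):
    # Impact decides the order. Assumption: smaller effort breaks ties.
    return sorted(findings, key=lambda f: (IMPACT[f.impact], EFFORT[f.effort]))


findings = [
    Finding("No llms.txt", "Medium", "Small"),
    Finding("Thin service pages", "High", "Large"),
    Finding("Crawlers blocked", "High", "Small"),
]
print([f.title for f in rank(findings)])
# ['Crawlers blocked', 'Thin service pages', 'No llms.txt']
```

Treat the sorted list as a starting point and adjust it by hand for the site.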

This order holds for most small sites. It is not a strict impact sort: two small-effort, medium-impact fixes (5 and 7) go ahead of slower high-impact ones (6 and 8).

1. Unblock crawlers that are accidentally disallowed (high impact, small effort)
2. Fix content that only renders with JavaScript (high impact, effort varies)
3. Correct wrong or contradictory facts (high impact, small effort)
4. Add schema.org structured data (high impact, small effort)
5. Publish llms.txt (medium impact, small effort)
6. Claim and complete business listings (high impact, medium effort)
7. Fix titles and meta descriptions (medium impact, small effort)
8. Rewrite content that is thin or does not answer the customer's question (high impact, large effort)
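
Whether items 2 and 4 apply can be read from the raw HTML response. A sketch, assuming you supply a few phrases that are visible in a browser and that structured data is embedded as JSON-LD (microdata and RDFa are not detected). The class and function names and the sample page are hypothetical.

```python
import json
from html.parser import HTMLParser


class RawPage(HTMLParser):
    """Separate page text from JSON-LD blocks, skipping other scripts and styles."""

    def __init__(self):
        super().__init__()
        self.text = []
        self.json_ld = []
        self._mode = "text"

    def handle_starttag(self, tag, attrs):
        if tag == "script" and dict(attrs).get("type") == "application/ld+json":
            self._mode = "json_ld"
            self.json_ld.append("")
        elif tag in ("script", "style"):
            self._mode = "skip"

    def handle_endtag(self, tag):
        if tag in ("script", "style"):
            self._mode = "text"

    def handle_data(self, data):
        if self._mode == "text":
            self.text.append(data)
        elif self._mode == "json_ld":
            self.json_ld[-1] += data


def raw_html_findings(html, expected_phrases):
    page = RawPage()
    page.feed(html)
    page.close()
    text = " ".join(" ".join(page.text).split()).lower()
    findings = [f"not in raw HTML: {phrase}" for phrase in expected_phrases
                if phrase.lower() not in text]
    # Assumption: only JSON-LD counts as structured data here.
    if not page.json_ld:
        findings.append("no JSON-LD block")
    for block in page.json_ld:
        try:
            json.loads(block)
        except json.JSONDecodeError:
            findings.append("JSON-LD block is not valid JSON")
    return findings


# Hypothetical page whose only content is written by a script.
shell = '<div id="app"></div><script>render("Boiler repair")</script>'
print(raw_html_findings(shell, ["Boiler repair"]))
# ['not in raw HTML: Boiler repair', 'no JSON-LD block']
```

Script bodies are skipped so that a phrase sitting inside JavaScript does not count as rendered content.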

---

## Reporting the audit

The five top-ranked findings go in the body. Everything else goes in an appendix.

```
Okonkwo Mechanical — Search and AI Visibility Audit
Crawled 2026-07-27 · 14 pages · okonkwomechanical.com

The one-line version: the site reads fine to people, but AI crawlers are
blocked by a line in robots.txt and there's no structured data anywhere, so
assistants can't confirm basic facts about the business.

Fix these five, in order:

1. robots.txt blocks GPTBot and ClaudeBot        High impact · 10 minutes
2. No schema.org markup on any page              High impact · 1 hour
3. Service area says "tri-state" — no towns      High impact · 30 minutes
4. Google Business Profile hours are wrong       High impact · 15 minutes
5. No llms.txt                                   Medium impact · 20 minutes

Nine more findings in the appendix, none urgent.

What I could not check: the customer portal at /account is behind a login.
```

**No overall score.** A single number invites comparison with a competitor's score, which does not exist, and it hides which fix matters.
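
A minimal sketch of the body and appendix split, assuming the findings arrive already ranked as (title, impact, time) tuples. The function name, column width, and placeholder findings are hypothetical. It computes no score, and it writes "none urgent" only when no high-impact finding landed in the appendix.

```python
def report_lines(ranked, unchecked, limit=5):
    """Format the top findings, the appendix count, and the unchecked areas."""
    body, appendix = ranked[:limit], ranked[limit:]
    # Assumption: 45 characters is wide enough for the title column.
    lines = [f"{n}. {title:<45} {impact} impact · {time}"
             for n, (title, impact, time) in enumerate(body, start=1)]
    if appendix:
        high = sum(1 for item in appendix if item[1] == "High")
        note = f"{high} high impact" if high else "none urgent"
        lines.append(f"{len(appendix)} more in the appendix, {note}.")
    lines += [f"What I could not check: {area}" for area in unchecked]
    return lines


# Hypothetical placeholders: five high-impact findings, then two low-impact ones.
ranked = [(f"Finding {n}", "High" if n <= 5 else "Low", "10 minutes")
          for n in range(1, 8)]
lines = report_lines(ranked, ["/account is behind a login."])
print(lines[-2])
# 2 more in the appendix, none urgent.
```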
