# Catalog Refresh

The bulk product pass for stores. Score every product, rewrite the failing ones in revenue order, and apply the changes in approved batches.

Shopify and Wix are the connected paths. Wix exposes a full read/write site API, so a bulk
catalog and site refresh applies directly there, just as it does on Shopify. The scoring,
the revenue ordering, and the batch gates below are identical on both.

Without either, work from a product CSV export and hand back a corrected CSV for import.
The scoring and the rewriting do not change.

---

## What gets scored

Four fields per product, each pass or fail with a reason.

| Field | Passes when |
|---|---|
| Title | Says what the product is in plain terms. Not a bare SKU, not a keyword pile. Under about 70 characters |
| Description | Answers what it is, what it fits, what is included, and what makes it different. At least a few real sentences (the scan flags anything under 40 words) |
| Image alt text | Present on every image and describes the image. Not the product title copied in |
| SEO title and description | Both present, unique across the catalog, under the length limits, and distinct from the product title |
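
The mechanical half of these checks can be sketched as below. The dictionary keys and the SKU pattern are this example's own, and the two SEO length limits are passed in by the caller; the 70-character and 40-word thresholds come from this page.

```python
import re

MAX_TITLE = 70        # from the table ("under about 70 characters")
MIN_DESC_WORDS = 40   # from the scan report ("under 40 words")
# Sample SKU shape: uppercase letters and digits joined by - or _
SKU_LIKE = re.compile(r"[A-Z0-9]+(?:[-_][A-Z0-9]+)*")


def score_product(p, max_seo_title, max_seo_desc):
    """Return {field: reason}. A reason of None means the field passed.

    Hypothetical keys: title, description, alt_texts (one per image),
    seo_title, seo_description.
    """
    title = p.get("title", "").strip()
    scores = dict.fromkeys(("title", "description", "alt_text", "seo"))

    if not title:
        scores["title"] = "missing"
    elif SKU_LIKE.fullmatch(title) and any(c.isdigit() for c in title):
        scores["title"] = "bare SKU"
    elif len(title) > MAX_TITLE:
        scores["title"] = "too long"

    if len(p.get("description", "").split()) < MIN_DESC_WORDS:
        scores["description"] = "under 40 words"

    alts = [a.strip() for a in p.get("alt_texts", [])]
    if any(not a for a in alts):
        scores["alt_text"] = "missing on at least one image"
    elif any(a.casefold() == title.casefold() for a in alts):
        scores["alt_text"] = "copies the product title"

    seo_title = p.get("seo_title", "").strip()
    seo_desc = p.get("seo_description", "").strip()
    if not seo_title or not seo_desc:
        scores["seo"] = "missing"
    elif len(seo_title) > max_seo_title or len(seo_desc) > max_seo_desc:
        scores["seo"] = "over the length limit"
    elif seo_title.casefold() == title.casefold():
        scores["seo"] = "same as the product title"
    return scores
```

This only catches what can be counted. Keyword piles, descriptions that say nothing, and alt text that does not match the image still need reading, and SEO uniqueness needs a comparison across the whole catalog.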

A fifth check worth running: **duplicate descriptions**. Stores routinely have the same paragraph on forty products. Flag the clusters.
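
One way to find the clusters is to group products on a normalized copy of the description. A minimal sketch, assuming hypothetical `handle` and `description` keys and descriptions that may contain simple HTML tags.

```python
import re
from collections import defaultdict


def duplicate_clusters(products):
    """Group product handles whose descriptions match after normalization."""
    groups = defaultdict(list)
    for p in products:
        # Rough tag strip (assumes simple HTML), then ignore case and spacing.
        text = re.sub(r"<[^>]+>", " ", p.get("description", ""))
        key = " ".join(text.lower().split())
        if key:  # empty descriptions fail the description check instead
            groups[key].append(p["handle"])
    clusters = [handles for handles in groups.values() if len(handles) > 1]
    return sorted(clusters, key=len, reverse=True)  # biggest cluster first
```

This matches whole descriptions only. To catch one shared paragraph inside otherwise different copy, split on paragraphs and group those instead.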

---

## The scoring pass

Run across the whole catalog first, before writing anything. The owner needs to see the size of the problem.

```
Catalog scan — 412 products

Missing SEO description        318   77%
Missing or duplicate alt text  287   70%
Description under 40 words     201   49%
Duplicate description text      94   23%  (11 clusters)
Title is a bare SKU             38    9%

Fully complete                  41   10%

Worst 25 by revenue: 19 have no SEO fields and 22 have no alt text. Those
are the ones losing money, so they go first.
```
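
The counts in a report like this can be tallied from the per-product results. A sketch, assuming a hypothetical mapping from each product handle to the set of checks it failed; the function name and layout are illustrative.

```python
from collections import Counter


def scan_report(failures):
    """failures: hypothetical {handle: set of failed check labels}."""
    total = len(failures)
    if total == 0:
        return ["Catalog scan: 0 products"]
    counts = Counter(check for checks in failures.values() for check in checks)
    rows = counts.most_common()  # most widespread problem first
    # A product is complete only when it failed nothing.
    rows.append(("Fully complete", sum(1 for c in failures.values() if not c)))
    width = max(len(label) for label, _ in rows)
    lines = [f"Catalog scan: {total} products"]
    lines += [f"{label:<{width}}  {n:>4}  {n / total:>4.0%}" for label, n in rows]
    return lines
```

The percentages add up to more than 100 because one product can fail several checks. Each is a share of the whole catalog.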

**Order by revenue, not by score.** Fixing a product that sells one unit a year wastes the time the owner has for approvals. Sort by units sold or revenue over the last 90 days and start at the top. Tell the owner this is the order you are using.
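
A minimal sketch of that ordering, assuming order lines are available with hypothetical `handle`, `date`, and `cents` keys. Summing a quantity field instead ranks by units sold.

```python
from collections import defaultdict
from datetime import date, timedelta


def rank_by_revenue(failing, order_lines, today, days=90):
    """Sort failing product handles by revenue in the window, highest first."""
    cutoff = today - timedelta(days=days)
    revenue = defaultdict(int)
    for line in order_lines:  # assumed keys: handle, date, cents
        if cutoff <= line["date"] <= today:
            revenue[line["handle"]] += line["cents"]
    # Products with no recent sales count as zero and sink to the bottom.
    # The handle breaks ties so batch boundaries stay stable between runs.
    return sorted(failing, key=lambda h: (-revenue[h], h))


orders = [
    {"handle": "filter", "date": date(2026, 7, 1), "cents": 4999},
    {"handle": "vent", "date": date(2025, 1, 5), "cents": 90000},  # too old
]
ranked = rank_by_revenue(["vent", "filter"], orders, today=date(2026, 7, 27))
```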

---

## Rewriting

Read [the shared voice profile](../../../shared/voice-profile.md). Product copy carries the store's voice as much as email does.

**Titles.** What it is, then the distinguishing detail. Brand, model, size, and material where they matter to a buyer.

```
Bad:   HVAC-FLT-2025-B
Bad:   Best Premium High Quality Air Filter Furnace AC HVAC MERV 13 Cheap
Good:  MERV 13 Pleated Furnace Filter — 20x25x1, 6-Pack
```
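
The pattern (what it is, then the details) can be sketched as a small helper that uses only details already on file. The function name, the comma separator, and the rule of dropping the last detail first are assumptions.

```python
def build_title(name, details, limit=70):
    """Join a plain product name with known details, most important first."""
    # Blank or missing details are skipped, never guessed.
    known = [d.strip() for d in details if d and d.strip()]
    while True:
        title = ", ".join([name] + known)
        if len(title) <= limit or not known:
            return title
        known.pop()  # assumption: the last detail matters least


title = build_title("MERV 13 Pleated Furnace Filter", ["20x25x1", None, "6-Pack"])
```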

**Descriptions.** The first sentence says what it is and who it is for. Then the specifics: dimensions, compatibility, what is in the box, how long it lasts. Then anything that sets it apart.

```
MERV 13 pleated filter for standard 20x25x1 furnace and AC returns. Catches
pollen, dust, pet dander, and smoke particles down to 0.3 microns — the
grade most allergy sufferers want. Six filters, about a year of coverage
at the recommended 60-day change. Fits most residential systems built
after 1995; measure your existing filter before ordering.
```

**Alt text.** Describe the image, for someone who cannot see it. This is an accessibility requirement first and a search benefit second.

```
Bad:   MERV 13 filter buy online best price
Good:  White pleated furnace filter, front view, showing the 20x25x1 size
       printed on the cardboard frame
```

**Never invent product facts.** Dimensions, materials, compatibility, certifications, and country of origin come from the existing product data or from the owner. When they are missing, write around the gap and flag it ("compatibility list needed for 14 products") rather than guessing. A wrong compatibility claim generates returns.
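
Those flags can be collected in one pass so the owner gets a single list of questions. A sketch, assuming each fact lives under a hypothetical key named after the list above.

```python
from collections import Counter

# Hypothetical keys, one per fact type that must never be invented.
FACT_FIELDS = ("dimensions", "materials", "compatibility",
               "certifications", "country_of_origin")


def facts_needed(products):
    """Return one flag line per fact type that is blank on some product."""
    missing = Counter()
    for p in products:
        for field in FACT_FIELDS:
            if not str(p.get(field) or "").strip():
                missing[field] += 1
    return [
        f"{field.replace('_', ' ')} needed for {n} product{'' if n == 1 else 's'}"
        for field, n in missing.most_common()  # biggest gap first
    ]
```

Not every fact applies to every product, so trim `FACT_FIELDS` per product type before sending the list.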

---

## Batch approval

**Batches of 20 to 25. Every batch gets its own yes.** A rewrite pattern that looks fine on three samples but is wrong across 400 products means a very long afternoon of undoing it.

Before the first batch, show three full before-and-after examples and get agreement on the pattern. Fixing the approach on three products costs nothing.

```
Batch 3 of 17 — products 51-75, ranked by 90-day revenue

Changing:  25 titles, 25 descriptions, 61 alt texts, 25 SEO descriptions
Sample:    <3 full before-and-after pairs>
Not touching: prices, inventory, variants, collections, publish status
Reversible: Yes — original values saved to catalog-backup-2026-07-27.csv

Apply these 25?
```
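
The batch numbers and ranges in that prompt come from slicing the ranked list. A minimal sketch; the function name and header wording are illustrative.

```python
def make_batches(ranked, size=25):
    """Split revenue-ranked products into (header, products) pairs."""
    if not 20 <= size <= 25:
        raise ValueError("batch size must be 20 to 25")
    chunks = [ranked[i:i + size] for i in range(0, len(ranked), size)]
    batches = []
    for n, chunk in enumerate(chunks, start=1):
        first = (n - 1) * size + 1       # 1-based rank of the first product
        last = first + len(chunk) - 1    # the final batch may be short
        header = f"Batch {n} of {len(chunks)}: products {first}-{last}"
        batches.append((header, chunk))
    return batches
```

At 25 per batch, 412 products make 17 batches: sixteen full ones and a last one of 12.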

Rules that keep this safe:

- **Save the originals before the first write.** A CSV of the current values, always, no exception.
- **Never touch price, inventory, variants, collections, or publish status.** This skill edits how products are described. Nothing else.
- **Stop on the first surprise.** If a write errors or a field comes back different from what was sent, stop the run and report rather than continuing through the remaining batches.
- **Report per batch.** Applied, skipped, failed, with product names.
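
The four rules can be sketched together as below. `read` and `write` are hypothetical stand-ins for the store connector, not Shopify or Wix calls, and the field names are assumptions.

```python
import csv

# Assumed field names. Anything outside this list is off limits.
EDITABLE = ("title", "description", "alt_text", "seo_title", "seo_description")


def save_originals(path, names, read):
    """Write current values to CSV. Mode "x" refuses to overwrite a backup."""
    with open(path, "x", newline="", encoding="utf-8") as f:
        writer = csv.DictWriter(f, fieldnames=("name",) + EDITABLE)
        writer.writeheader()
        for name in names:
            current = read(name)  # hypothetical connector call
            writer.writerow({"name": name, **{k: current.get(k, "") for k in EDITABLE}})


def apply_batch(changes, read, write):
    """Apply one approved batch ({name: {field: value}}), stopping on a surprise."""
    # Reject forbidden fields before anything is written.
    for name, fields in changes.items():
        forbidden = set(fields) - set(EDITABLE)
        if forbidden:
            raise ValueError(f"{name}: not editable: {sorted(forbidden)}")

    report = {"applied": [], "skipped": [], "failed": []}
    for name, fields in changes.items():
        if report["failed"]:  # already stopped: leave the rest untouched
            report["skipped"].append(name)
            continue
        try:
            write(name, fields)   # hypothetical connector call
            stored = read(name)   # read back what the store kept
        except Exception as exc:
            report["failed"].append((name, str(exc)))
            continue
        drifted = [k for k, v in fields.items() if stored.get(k) != v]
        if drifted:
            report["failed"].append((name, f"came back different: {drifted}"))
        else:
            report["applied"].append(name)
    return report
```

Call `save_originals` once before the first write. If a report has anything under `failed`, end the run there and show the owner the report instead of offering the next batch.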

---

## Structured data for products

Once descriptions are clean, add `Product` schema with `Offer`. Most store platforms already generate it, so check the page first and do not add a second, conflicting block.

Only mark up what is true and visible: price, availability, brand, SKU, and ratings that come from real reviews on the page.
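
A sketch of both steps using JSON-LD: look for an existing block, then build one from visible facts only. The types and properties are schema.org vocabulary; the input keys and function names are assumptions.

```python
import json
import re

LD_BLOCK = re.compile(
    r"<script[^>]*application/ld\+json[^>]*>(.*?)</script>", re.S | re.I
)


def has_product_schema(html):
    """Rough check for existing JSON-LD Product markup (ignores microdata)."""
    return any(re.search(r'"@type"\s*:\s*"Product"', block)
               for block in LD_BLOCK.findall(html))


def product_jsonld(p):
    """Build Product + Offer markup. Input keys are hypothetical."""
    status = "InStock" if p["in_stock"] else "OutOfStock"
    data = {
        "@context": "https://schema.org",
        "@type": "Product",
        "name": p["title"],
        "offers": {
            "@type": "Offer",
            "price": p["price"],
            "priceCurrency": p["currency"],
            "availability": f"https://schema.org/{status}",
        },
    }
    if p.get("sku"):
        data["sku"] = p["sku"]
    if p.get("brand"):
        data["brand"] = {"@type": "Brand", "name": p["brand"]}
    # Ratings only when real reviews are shown on the page.
    ratings = p.get("visible_ratings") or []
    if ratings:
        data["aggregateRating"] = {
            "@type": "AggregateRating",
            "ratingValue": round(sum(ratings) / len(ratings), 1),
            "reviewCount": len(ratings),
        }
    return json.dumps(data, indent=2)
```

Missing brand, SKU, or reviews are left out of the markup rather than filled with a placeholder.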

---

## Without Shopify or Wix

Ask for the product export (most platforms have one) and return a corrected file for import.

Say the path plainly: "Export your products to CSV, send me the file, and I'll send back a version with the titles, descriptions, alt text, and SEO fields rewritten. You import it and check the first few before letting it run."

Same scoring, same revenue ordering, same batched review. The only difference is that the owner runs the import.
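
A minimal sketch of the CSV round trip, assuming one row per product and hypothetical column names. Check both against the real export: some platforms spread variants or images across several rows.

```python
import csv

# Hypothetical column names; match them to the owner's export.
EDITABLE = {"Title", "Description", "Alt Text", "SEO Title", "SEO Description"}


def rewrite_export(src, dst, rewrites, key="Handle"):
    """Copy the export from src to dst, changing only descriptive columns.

    rewrites: {handle: {column: new value}}. Returns the number of rows matched.
    """
    reader = csv.DictReader(src)
    allowed = EDITABLE & set(reader.fieldnames)
    for handle, new in rewrites.items():
        if set(new) - allowed:
            raise ValueError(f"{handle}: cannot edit {sorted(set(new) - allowed)}")

    # Reuse the original header so the column order survives for import.
    writer = csv.DictWriter(dst, fieldnames=reader.fieldnames)
    writer.writeheader()
    matched = 0
    for row in reader:
        new = rewrites.get(row[key])
        if new:
            row.update(new)
            matched += 1
        writer.writerow(row)
    return matched
```

Open both files with `newline=""`, and keep the owner's original export untouched as the backup.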
