# Content Rewrite

How to write pages that read well to a customer and quote accurately when a machine reads them. The two goals are the same job more often than the SEO industry admits.

Read [the shared voice profile](../../../shared/voice-profile.md) before writing anything in the owner's name. A page that sounds like a marketing agency wrote it is exactly what the owner is trying to avoid.

---

## The structure

1. **Answer the question in the first two sentences.** Whatever the page is about, say it immediately. Machines quote openings; people read them and leave if the answer is not there.
2. **Then the specifics.** Prices, timelines, what is included, what is not, where you work.
3. **Then the context.** Why it matters, how the work is done, what to expect.
4. **One clear next step.** Call, book, ask.

Most small-business pages do this backwards: three paragraphs of company history, then the answer, then a phone number in the footer.
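
The first rule is easy to spot-check on a draft. A minimal sketch, assuming you can name the answer as a short phrase and that sentences end in `.`, `!`, or `?`. The function names and sample pages are hypothetical.

```python
import re


def opening(text: str, count: int = 2) -> str:
    """Return the first `count` sentences of a page body."""
    # Assumption: a sentence ends at . ! or ? followed by whitespace.
    # Abbreviations such as "St." will split early.
    sentences = re.split(r"(?<=[.!?])\s+", text.strip())
    return " ".join(sentences[:count])


def answers_up_front(text: str, answer: str) -> bool:
    """True if the answer phrase appears in the first two sentences."""
    return answer.lower() in opening(text).lower()


# Hypothetical drafts of the same tune-up page.
backwards = (
    "We have been family-owned since 2009. We care about every customer. "
    "Tune-ups start at USD 89."
)
direct = (
    "Tune-ups start at USD 89 and take about an hour. "
    "We have been family-owned since 2009."
)

print(answers_up_front(backwards, "USD 89"))  # False
print(answers_up_front(direct, "USD 89"))  # True
```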

---

## What makes a passage quotable

| Do | Instead of |
|---|---|
| "Tune-ups start at USD 89 and take about an hour." | "Competitive pricing on our comprehensive service." |
| "We work in Hackensack, Paramus, Teaneck, Englewood, and Fort Lee." | "Proudly serving the tri-state area." |
| "Emergency service, 7 days, usually on site within 2 hours." | "Fast, reliable response when you need us most." |
| "Family-owned since 2009. NJ HVACR license 19HC00123400." | "Decades of trusted experience." |

The pattern: a specific, checkable fact in a complete sentence. Adjectives are unquotable because they say nothing a machine can verify or a customer can act on.
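
A rough filter can surface the sentences worth a second look. This is a minimal sketch, assuming a checkable fact usually shows up as a number or a proper name. That heuristic and the function name are hypothetical, and the sample sentences come from the table.

```python
import re

# Assumption: a digit (price, time, year) or a capitalized word after the
# first word (town, license type) is a reasonable proxy for a checkable fact.
FACT_SIGNAL = re.compile(r"\d|\s[A-Z][A-Za-z]+")


def has_checkable_fact(sentence: str) -> bool:
    """True if a single sentence contains a number or a mid-sentence name."""
    return FACT_SIGNAL.search(sentence) is not None


draft = [
    "Tune-ups start at USD 89 and take about an hour.",
    "Proudly serving the tri-state area.",
    "We work in Hackensack, Paramus, Teaneck, Englewood, and Fort Lee.",
    "Decades of trusted experience.",
]

needs_rewrite = [s for s in draft if not has_checkable_fact(s)]
print(needs_rewrite)
# ['Proudly serving the tri-state area.', 'Decades of trusted experience.']
```

A pass only means a sentence looks specific. It says nothing about whether the fact is true.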

---

## Titles and meta descriptions

**Title:** under about 60 characters, unique to the page, says what the page is, and leads with the thing being searched for.

```
Bad:   Home | Okonkwo Mechanical | Your Trusted HVAC Partner Since 2009
Good:  Commercial HVAC Service in Bergen County NJ | Okonkwo Mechanical
```

**Meta description:** under about 155 characters, reads like a person wrote it, and contains a reason to click.

```
Bad:   Okonkwo Mechanical provides HVAC solutions to residential and
       commercial customers with quality service and competitive pricing.
Good:  HVAC repair, installation, and maintenance across Bergen County.
       Tune-ups from USD 89. Emergency service 7 days. Family-owned since 2009.
```
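
Length and uniqueness are the parts of these rules that can be checked mechanically across a whole site. A minimal sketch, assuming each page is available as a path, a title, and a description. The paths and the function name are hypothetical, and the sample strings are adapted from the examples above.

```python
from collections import Counter

# Approximate limits from the guidance above, not hard cutoffs.
TITLE_MAX = 60
DESCRIPTION_MAX = 155


def check_pages(pages: dict[str, tuple[str, str]]) -> list[str]:
    """Report long titles, long descriptions, and titles used more than once."""
    title_counts = Counter(title.lower() for title, _ in pages.values())
    problems = []
    for path, (title, description) in pages.items():
        if len(title) > TITLE_MAX:
            problems.append(f"{path}: title is {len(title)} characters")
        if title_counts[title.lower()] > 1:
            problems.append(f"{path}: title is not unique")
        if len(description) > DESCRIPTION_MAX:
            problems.append(f"{path}: description is {len(description)} characters")
    return problems


# Hypothetical paths, mapped to (title, meta description).
pages = {
    "/": (
        "Home | Okonkwo Mechanical | Your Trusted HVAC Partner Since 2009",
        "Okonkwo Mechanical provides HVAC solutions to residential and "
        "commercial customers with quality service and competitive pricing.",
    ),
    "/commercial": (
        "Commercial HVAC in Bergen County NJ | Okonkwo Mechanical",
        "HVAC repair, installation, and maintenance across Bergen County. "
        "Tune-ups from USD 89. Emergency service 7 days. Family-owned since 2009.",
    ),
}

print(check_pages(pages))  # ['/: title is 64 characters']
```

The bad meta description passes, because it is short enough. Whether it gives anyone a reason to click still takes a human read.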

---

## Question pages

Customers now put full questions to search engines and assistants, often out loud, so a page organized around real questions works for both people and machines.

Use questions the owner actually gets. Pull them from email, the inbox, quote requests, and reviews. Invented FAQs read like invented FAQs.

```
## How much does an AC tune-up cost?

USD 89 for a standard residential system. That covers a full system check,
coil cleaning, refrigerant level, and a written report on anything that
looks likely to fail. Takes about an hour. Second system at the same
address is USD 60.

## How fast can you get here in an emergency?

Usually within 2 hours during business hours, same day outside them. If
we can't make it in that window we'll say so on the phone rather than
leave you waiting.
```

Short answer first, then the detail. Then mark the section up with schema.org `FAQPage` structured data, because the content really is an FAQ.
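
One way to keep the markup and the visible text identical is to generate the markup from the same question-and-answer pairs. A minimal sketch, assuming JSON-LD as the output format. `FAQPage`, `Question`, and `Answer` are schema.org types; the function name is hypothetical, and the sample pair is copied from the example above.

```python
import json


def faq_jsonld(pairs: list[tuple[str, str]]) -> str:
    """Build a JSON-LD script tag from (question, answer) pairs."""
    data = {
        "@context": "https://schema.org",
        "@type": "FAQPage",
        "mainEntity": [
            {
                "@type": "Question",
                "name": question,
                "acceptedAnswer": {"@type": "Answer", "text": answer},
            }
            for question, answer in pairs
        ],
    }
    # Escape "</" so answer text cannot close the script tag early.
    body = json.dumps(data, indent=2, ensure_ascii=False).replace("</", "<\\/")
    return f'<script type="application/ld+json">\n{body}\n</script>'


# Assumption: these strings are the exact text shown on the page.
pairs = [
    (
        "How fast can you get here in an emergency?",
        "Usually within 2 hours during business hours, same day outside them. "
        "If we can't make it in that window we'll say so on the phone rather "
        "than leave you waiting.",
    ),
]

print(faq_jsonld(pairs))
```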

---

## Location pages

Write real local pages, or none. Ten pages with the town name swapped are duplicate content: search engines discount them and assistants learn nothing from them.

A location page earns its place with something true and specific to that town: the buildings served there, the response time from the shop, a local job, a permit or code that applies only there.

If there is nothing specific to say about a town, list it on the main service-area page instead. That is a better outcome than a thin page.
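
To find swapped-name pages on an existing site, hide the town name and compare what is left. A minimal sketch using word-level `difflib` similarity. The 0.9 threshold is an assumption, not a figure any search engine publishes, and the function names and page text are hypothetical.

```python
from difflib import SequenceMatcher
from itertools import combinations


def masked_words(text: str, town: str) -> list[str]:
    """Lowercase the page, replace its town name with a token, split into words."""
    return text.lower().replace(town.lower(), "<town>").split()


def near_duplicates(pages: dict[str, str], threshold: float = 0.9) -> list[tuple[str, str]]:
    """Return pairs of towns whose pages match closely once names are hidden."""
    # Assumption: 0.9 is a starting point to tune, not an official cutoff.
    flagged = []
    for (town_a, text_a), (town_b, text_b) in combinations(pages.items(), 2):
        matcher = SequenceMatcher(
            None,
            masked_words(text_a, town_a),
            masked_words(text_b, town_b),
            autojunk=False,
        )
        if matcher.ratio() >= threshold:
            flagged.append((town_a, town_b))
    return flagged


# Hypothetical page text, for illustration only.
pages = {
    "Paramus": "HVAC repair in Paramus. Call us for service anywhere in Paramus.",
    "Teaneck": "HVAC repair in Teaneck. Call us for service anywhere in Teaneck.",
    "Fort Lee": "Most of our Fort Lee jobs are rooftop units on apartment buildings.",
}

print(near_duplicates(pages))  # [('Paramus', 'Teaneck')]
```

A flagged pair is a candidate for either real local detail or a move to the service-area page.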

---

## Where the honesty rule bites

**Never write a fact the owner has not confirmed.** Rewriting is not inventing. Specific detail is what makes the page work, which creates constant pressure to fill gaps with plausible numbers.

The move is to ask, in a batch, once:

```
To write these pages properly I need six things confirmed:

1. Standard tune-up price: the site says USD 89. Is that current?
2. Emergency response time you'll actually stand behind
3. Which towns you'll drive to, and which you won't
4. License number as it should appear
5. Year founded: the About page says 2009, the footer says 2011
6. Saturday hours: the site and your Google listing disagree
```

Then write. Where an answer does not come back, leave a visible gap rather than a guess: "PRICE TO CONFIRM" is a fine thing to hand an owner. A made-up price on a live page is not.
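
The rule is easier to keep when the draft cannot hold an unconfirmed value at all. A minimal sketch, assuming page copy is written as a template and filled only from answers the owner returned. The class, function, and field names are hypothetical.

```python
GAP_MARKER = "TO CONFIRM"


class ConfirmedFacts(dict):
    """Owner-confirmed values; anything missing renders as a visible gap."""

    def __missing__(self, key: str) -> str:
        label = key.replace("_", " ").upper()
        return f"{label} {GAP_MARKER}"


def fill(template: str, confirmed: dict[str, str]) -> str:
    """Fill {field} slots from confirmed answers only."""
    return template.format_map(ConfirmedFacts(confirmed))


def ready_to_publish(text: str) -> bool:
    """False while any gap marker is still in the copy."""
    return GAP_MARKER not in text


# Hypothetical case: the owner confirmed the year but not the price.
template = "Tune-ups start at {price}. Family-owned since {year_founded}."
draft = fill(template, {"year_founded": "2009"})

print(draft)  # Tune-ups start at PRICE TO CONFIRM. Family-owned since 2009.
print(ready_to_publish(draft))  # False
```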

---

## Length

There is no target word count. Write until the question is answered, then stop.

Thin pages fail because they do not answer anything, not because they are short. Padding a 200-word page to 1,200 words with filler makes it worse for both readers and machines.
