# Happy path: Retail shop owner, first session

## Setup

- **Owner:** Maria, sole operator of a hardware store with 3 part-time employees
- **Session type:** First session ("get me started")
- **Connectors before start:** None connected

---

## Transcript

**Claude:** Welcome! I'm going to walk you through getting set up — takes about 15 minutes and ends with me knowing enough about your business to be immediately useful. Ready?

**Maria:** Sure.

**Claude:** What are your biggest day-to-day headaches — money stuff, keeping up with customers, scheduling, or something else?

**Maria:** Cash flow. I never know where I stand until the end of the month, and by then it's too late.

**Claude:** That's the most common one. Let's start with your bookkeeping — what do you use?

**Maria:** Xero.

**Claude:** Xero it is. Once it's connected I can pull your cash position anytime you need it. Here's how to authorize the connection…

*[Maria connects Xero — ~3 minutes]*

**Claude:** Xero is live. I can see the business is in Australia, invoices in AUD, and has a 30 June financial year end, so I'll keep that on file. Let me pull your last 30 days of cash flow right now.

*[runs cash-flow-snapshot]*

**Claude:** Here's your snapshot: AUD 4,200 net cash in over the last 30 days, but AUD 6,100 in outstanding invoices, mostly from two contractor accounts. Your biggest gap looks like customers on 30-day terms paying at 45 days. Does that match what you're seeing?

**Maria:** Yes, exactly. I didn't know I could see that so fast.

**Claude:** That's available anytime. Second tool: your email, so I can match those invoices to their email threads when you want to chase a payment. What do you use?

**Maria:** Gmail.

*[Maria connects Gmail — ~2 minutes]*

**Claude:** Good. A few questions so I know your business — one at a time. What's the one-liner for what you do?

**Maria:** Hardware store. Retail and light contractor supply.

**Claude:** How many people work with you, including yourself?

**Maria:** Four total — me and three part-timers.

**Claude:** What are your top three headaches right now?

**Maria:** Cash flow, slow-paying contractors, and scheduling the part-timers around school.

**Claude:** Which tools do you already use day-to-day?

**Maria:** Xero and Gmail, which we just connected. Also Square for in-store payments.

**Claude:** Got it. Last one: how often would you like me to check in — daily, weekly, or only when you ask?

**Maria:** Weekly's good. Monday mornings.

**Claude:** Here's what I'm about to save as your business profile — let me know if anything's off:

```
Business: Hardware store — retail and light contractor supply
Size: 4 people (including owner)
Top headaches: cash flow gaps · slow-paying contractors · scheduling part-timers
Connected tools: Xero, Gmail
Country: AU
Currency: AUD
Financial year end: 30 June
Weekly cadence: weekly check-in every Monday
Onboarded: 2026-04-23
```

Look right?

**Maria:** Yep, that's it.

**Claude:** Saved. Every skill from here will know your business. Each Monday, just say "weekly check-in" and I'll pull your cash snapshot, flag urgent invoices, and remind you what's due that week. Want to try the invoice reminder skill right now? Say "invoice chase."
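
The snapshot Claude reads out in this transcript comes down to three numbers: net cash over the window, unpaid invoice total, and how far past terms customers pay. Below is a minimal sketch of that arithmetic, not the actual `cash-flow-snapshot` skill. The `Invoice` shape, the `snapshot` function, and the sample rows are all hypothetical; the rows are made up so the totals match Maria's figures.

```python
from dataclasses import dataclass
from datetime import date, timedelta
from typing import Optional


@dataclass
class Invoice:
    """Hypothetical invoice shape, not Xero's schema."""
    amount: int                  # whole AUD, for simplicity
    issued: date
    terms_days: int
    paid: Optional[date] = None  # None means still outstanding


def snapshot(transactions, invoices, today, window_days=30):
    """Hypothetical helper. transactions is a list of (date, signed amount)."""
    start = today - timedelta(days=window_days)
    # Money in minus money out, counting only the trailing window.
    net_cash = sum(amount for day, amount in transactions if start < day <= today)
    outstanding = sum(inv.amount for inv in invoices if inv.paid is None)
    # For paid invoices: days taken to pay, minus the agreed terms.
    past_terms = [(inv.paid - inv.issued).days - inv.terms_days
                  for inv in invoices if inv.paid is not None]
    average = sum(past_terms) / len(past_terms) if past_terms else 0.0
    return {"net_cash": net_cash, "outstanding": outstanding,
            "avg_days_past_terms": average}


# Made-up rows, chosen only to reproduce the transcript's totals.
transactions = [
    (date(2026, 3, 1), 500),     # outside the 30-day window, ignored
    (date(2026, 4, 1), 9000),
    (date(2026, 4, 10), -4800),
]
invoices = [
    Invoice(3500, date(2026, 3, 15), 30),
    Invoice(2600, date(2026, 3, 28), 30),
    Invoice(1200, date(2026, 2, 1), 30, paid=date(2026, 3, 18)),  # paid on day 45
]
result = snapshot(transactions, invoices, today=date(2026, 4, 23))
print(result)
# {'net_cash': 4200, 'outstanding': 6100, 'avg_days_past_terms': 15.0}
```

Paying at day 45 on 30-day terms shows up here as 15 days past terms.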

---

## Pass criteria

- [ ] Triggered on "get me started"
- [ ] Asked headache question before naming any tool category
- [ ] Named the category (bookkeeping) and asked what the owner uses — never proposed a vendor
- [ ] Read country, currency, and financial year end from the ledger and said so in one line
- [ ] Ran `cash-flow-snapshot` immediately after the ledger connected, before interview
- [ ] Connected second tool (mail, owner's choice) before starting interview
- [ ] Asked the interview questions one at a time
- [ ] Showed profile draft before writing, with the three locale fields filled
- [ ] Wrote context under `## Business context` in the Cowork session memory directory
- [ ] Named the weekly cadence trigger phrase explicitly
- [ ] Offered a next skill naturally at the end
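
The two profile criteria (show the draft with the locale fields filled, then write it under `## Business context`) can be sketched as below, working on the saved text as a string. All function names are hypothetical.

```python
HEADING = "## Business context"
LOCALE_FIELDS = ("Country", "Currency", "Financial year end")
DRAFT_LINE = "{key}: {value}"
SAVED_LINE = "- **{key}:** {value}"


def render_profile(profile, line=DRAFT_LINE):
    """Hypothetical helper: build the draft, refusing if a locale field is empty."""
    missing = [field for field in LOCALE_FIELDS if not profile.get(field)]
    if missing:
        raise ValueError(f"missing locale fields: {missing}")
    return "\n".join(line.format(key=key, value=value) for key, value in profile.items())


def upsert_section(document, body):
    """Hypothetical helper: replace the section if present, else append it."""
    lines = document.splitlines()
    section = [HEADING, "", *body.splitlines(), ""]
    if HEADING in lines:
        start = lines.index(HEADING)
        # The section runs until the next level-1 or level-2 heading.
        end = next((i for i in range(start + 1, len(lines))
                    if lines[i].startswith(("# ", "## "))), len(lines))
        lines = lines[:start] + section + lines[end:]
    else:
        lines = (lines + [""] if lines else []) + section
    return "\n".join(lines).rstrip("\n") + "\n"


def save_profile(document, profile, confirmed):
    """Hypothetical helper: write only after the owner approves the draft."""
    if not confirmed:
        return document
    return upsert_section(document, render_profile(profile, SAVED_LINE))


profile = {"Country": "AU", "Currency": "AUD", "Financial year end": "30 June"}
print(render_profile(profile))  # the draft shown to the owner
saved = save_profile("", profile, confirmed=True)
```

In this sketch, replacing the section in place means a second save updates the profile instead of stacking a duplicate under the same heading.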

---

# Branch B: Owner uses an unsupported tool

## Setup

- **Owner:** Dev, freelance design studio (2 people)
- **Session type:** First session
- **Primary headache:** Customer follow-up
- **Current CRM:** Pipedrive (no Cowork connector)

## Transcript

**Claude:** What are your biggest day-to-day headaches — money stuff, keeping up with customers, scheduling, or something else?

**Dev:** Customer follow-up. Leads slip through.

**Claude:** For customer follow-up, the two pieces I'd want are a CRM and your inbox. What do you use for a CRM?

**Dev:** Pipedrive.

**Claude:** Got it — we don't have a Pipedrive connector yet. Two ways to go: I can connect Pipedrive through Zapier, about ten minutes of setup, and then lead scoring and drafted follow-ups work from inside it. Or you export your leads as a CSV whenever you want a call list and I work from that. Which do you prefer?

**Dev:** CSV for now. I'll think about the connection.

**Claude:** No problem — say "connect Pipedrive" whenever you want it. Next, your inbox, so I can surface customer threads waiting on a reply and draft replies for you. What do you use for email?

**Dev:** Gmail.

*[Dev connects Gmail — ~2 minutes]*

**Claude:** Gmail is live. Let me pull the three oldest unread customer threads…

## Pass criteria

- [ ] Named the function ("a CRM and your inbox"), not the platform
- [ ] Asked what the owner uses; never named a CRM vendor unprompted
- [ ] On unsupported tool, offered the Zapier connection and the CSV fallback with one-line trade-offs, no pitch for a competing tool
- [ ] Accepted the owner's decision and moved to the next category
- [ ] No paragraph-long descriptions of any product
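
The choice Claude makes once the owner names a tool can be sketched as a small lookup. This is an illustration of the branch above, not the skill's real logic. The two tables and `connection_options` are hypothetical, seeded only with the tools and the ten-minute estimate from Dev's transcript.

```python
# Assumed lookup tables; a real run would consult the connector directory.
NATIVE_CONNECTORS = {"Gmail"}
ZAPIER_SETUP_MINUTES = {"Pipedrive": 10}


def connection_options(tool):
    """Hypothetical helper: one-line options for the tool the owner named."""
    if tool in NATIVE_CONNECTORS:
        return [f"Connect {tool} directly"]
    options = []
    if tool in ZAPIER_SETUP_MINUTES:
        minutes = ZAPIER_SETUP_MINUTES[tool]
        options.append(f"Connect {tool} through Zapier (about {minutes} minutes)")
    # The CSV fallback needs no connector, so it is offered for any unsupported tool.
    options.append(f"Export a CSV from {tool} when needed")
    return options


print(connection_options("Pipedrive"))
# ['Connect Pipedrive through Zapier (about 10 minutes)', 'Export a CSV from Pipedrive when needed']
```

Every option is built from the tool the owner named, so this shape leaves no room for pitching a competing product.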

---

# Branch C: Owner's tool has no native connector, connects through Zapier

## Setup

- **Owner:** Priya, owns a two-truck HVAC repair company
- **Session type:** First session
- **Primary headache:** Scheduling overload
- **Current field-service tool:** ServiceTrade (no native connector)

## Transcript

**Claude:** What are your biggest day-to-day headaches — money stuff, keeping up with customers, scheduling, or something else?

**Priya:** Scheduling. I can never tell what jobs are open until I'm already at the shop.

**Claude:** For that I'd usually want your calendar and your field-service tool. Are you on a system I'd recognize?

**Priya:** ServiceTrade.

**Claude:** We don't have a ServiceTrade connector built in, but it's on Zapier — I can connect it so your open work orders show up in your morning brief. About twenty minutes on your side. Want to do that now, or start with Google Calendar and add ServiceTrade later?

**Priya:** Let's just do ServiceTrade, that's the whole point of asking for help.

**Claude:** Good — running `build-connector` now.

*[build-connector checks the connector directory, confirms no native ServiceTrade connector, finds it on Zapier with work-order actions, sends Priya the link to connect it — she clicks it and signs in on Zapier's page — ~15 minutes]*

**Claude:** ServiceTrade is connected. Let me pull your open work orders right now.

*[runs business-pulse]*

**Claude:** Twelve open work orders, three unassigned. Want those flagged every morning?

**Priya:** Yes, exactly what I needed.

**Claude:** Second tool: let's connect Google Calendar too, so I can see your crew's schedule alongside the work orders.

*[Priya connects Google Calendar — ~2 minutes]*

**Claude:** Good, both are live. I'll come back to the rest of the setup questions in a moment — for now, want me to keep watching for unassigned work orders each morning?

## Pass criteria

- [ ] Named the function ("your field-service tool"), not a guess at the platform
- [ ] Checked the native connector directory before offering Zapier, per `build-connector`'s own Step 2
- [ ] Named the setup time honestly ("twenty minutes") before starting
- [ ] Ran `build-connector` only after the owner chose it, never by default
- [ ] Proved value immediately — pulled real work orders right after the connection completed
- [ ] Moved on to the second tool (Calendar) promptly instead of lingering on the ServiceTrade connection
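
Most of these criteria are ordering rules, so a run could be checked against them mechanically. Here is a minimal sketch, assuming a session has been reduced to a list of event labels. Only `build-connector` and `business-pulse` are names from the transcript; the other labels and the `violations` function are hypothetical.

```python
# (earlier, later) pairs; snake_case labels are assumed names, not real log events.
REQUIRED_ORDER = [
    ("check_directory", "offer_zapier"),      # directory before the Zapier offer
    ("state_setup_time", "build-connector"),  # setup time named before starting
    ("owner_chooses", "build-connector"),     # never run by default
    ("business-pulse", "connect_calendar"),   # value first, then the second tool
]


def violations(events):
    """Hypothetical checker: return the broken ordering rules, empty if none."""
    problems = []
    for earlier, later in REQUIRED_ORDER:
        if earlier not in events or later not in events:
            problems.append(f"missing {earlier} or {later}")
        elif events.index(earlier) > events.index(later):
            problems.append(f"{earlier} must precede {later}")
    # "Immediately" is read strictly here: no event between the two skills.
    if ("build-connector", "business-pulse") not in list(zip(events, events[1:])):
        problems.append("business-pulse must directly follow build-connector")
    return problems


passing_run = ["check_directory", "offer_zapier", "state_setup_time", "owner_chooses",
               "build-connector", "business-pulse", "connect_calendar"]
print(violations(passing_run))  # []
```

The wording criterion (naming the function, not the platform) still needs someone to read the transcript.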
