# Gotchas

## Gotcha: Skipping the prove-value step when a connection takes too long

**Why it matters:** A slow connection makes it tempting to recover lost time by skipping the demo. But if the owner connects a tool and Claude moves straight to the interview, the "aha" moment never lands. The prove-value step convinces the owner that setup is worth finishing, and it is what distinguishes this skill from a form-filling exercise.

### ✗ Bad

> "Great, QuickBooks is connected! Now let me ask you a few questions about your business."

Skips the prove-value recipe entirely. The owner leaves without knowing what they just enabled.

### ✓ Good

> "QuickBooks is live. Let me pull your last 30 days of cash flow — takes about 10 seconds."
> *[runs cash-flow-snapshot, shows results]*
> "That's what we can do anytime you want a number check. Now, a few questions about your business…"

The demo runs before the interview every time, however long the connection took.

---

## Gotcha: Dumping all five interview questions at once

**Why it matters:** Five questions presented together feel like a form, not a conversation. Owners either skim-answer or drop off. Conversational pacing produces richer answers and higher completion.

### ✗ Bad

> "To get you set up, I need: (1) What kind of business do you run? (2) How many employees? (3) What are your top headaches? (4) What tools do you use? (5) How often do you want check-ins?"

### ✓ Good

Ask one question, wait for the full answer, then ask the next. If the owner signals they're in a hurry, compress to three questions (industry, headaches, tools). Never skip those three.
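
The pacing rule can be sketched as a loop. This is a minimal illustration, not part of the skill: the `interview` function, the question keys, and the `ask` and `in_a_hurry` callbacks are hypothetical names, and the prompts are adapted from the Bad example.

```python
from typing import Callable

# Hypothetical keys; prompts adapted from the five interview questions.
QUESTIONS = [
    ("industry", "What kind of business do you run?"),
    ("size", "How many employees do you have?"),
    ("headaches", "What are your top headaches?"),
    ("tools", "What tools do you use?"),
    ("cadence", "How often do you want check-ins?"),
]

# The three questions that are never skipped.
REQUIRED = {"industry", "headaches", "tools"}


def interview(
    ask: Callable[[str], str],  # assumed: poses one prompt, returns the full answer
    in_a_hurry: Callable[[], bool],  # assumed: True once the owner signals hurry
) -> dict[str, str]:
    answers: dict[str, str] = {}
    for key, prompt in QUESTIONS:
        # Only optional questions can be dropped.
        if key not in REQUIRED and in_a_hurry():
            continue
        # One prompt per call: the next question waits for this answer.
        answers[key] = ask(prompt)
    return answers
```

Checking `in_a_hurry` before each optional question, rather than once up front, lets the interview shorten even when the owner only signals impatience partway through.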

---

## Gotcha: Writing context without showing the profile first

**Why it matters:** Silent writes feel intrusive and remove the owner's chance to correct misheard answers. Showing the draft profile is also a natural confirmation that Claude understood correctly — it often surfaces a correction the owner wouldn't have volunteered.

### ✗ Bad

> "Got it, I've saved your business profile!"

No preview and no approval, so the owner doesn't know what was written.

### ✓ Good

> "Here's what I'm about to save as your business profile — let me know if anything needs fixing:"
>
> ```
> Business: Lakewood Hardware — retail hardware store
> Size: 4 people (including owner)
> Top headaches: cash flow gaps · slow-paying contractors · scheduling part-timers
> Connected tools: QuickBooks, Gmail
> Country: US
> Currency: USD
> Financial year end: 31 December
> Weekly cadence: weekly check-in every Monday
> Onboarded: 2026-04-23
> ```
>
> "Look right? I'll save it once you confirm."

Show the block, wait for approval, then write.
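
One way to picture that gate is a loop in which the write is reachable only after an approval. In this sketch, `confirm_then_save`, `format_profile`, `review`, and `save` are hypothetical names, and the reply convention (corrections, approval, or decline) is an assumption.

```python
from typing import Callable, Optional

Profile = dict[str, str]


def format_profile(profile: Profile) -> str:
    """Render the draft as one 'Field: value' line per entry."""
    return "\n".join(f"{field}: {value}" for field, value in profile.items())


def confirm_then_save(
    profile: Profile,
    # Assumed convention: review shows the preview and returns a dict of
    # corrections, an empty dict for approval, or None if the owner declines.
    review: Callable[[str], Optional[Profile]],
    save: Callable[[Profile], None],  # hypothetical write step
) -> bool:
    draft = dict(profile)  # copy so the caller's dict is left unchanged
    while True:
        corrections = review(format_profile(draft))
        if corrections is None:
            return False  # declined: nothing is written
        if not corrections:
            save(draft)  # approved exactly as previewed
            return True
        draft.update(corrections)  # apply fixes, then preview again
```

A correction triggers a fresh preview instead of a save, so what gets written is always the version the owner last saw.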

---

## Gotcha: Pitching the platform instead of the capability

**Why it matters:** Owners already know what HubSpot, QuickBooks, Gmail, and Calendar do. When the recommendation reads like a product page ("HubSpot — One place for every lead, customer, deal, and conversation…"), it lands as an ad, not advice. The owner tunes out exactly when we need their attention.

### ✗ Bad

> "1. HubSpot (CRM) — One place for every lead, customer, deal, and conversation. Once it's in, I can prioritize who to call today, draft follow-ups, log notes from your inbox, and spot deals going stale.
>
> 2. Gmail — Email is where most of the chaos lives: commitments buried in threads, customer questions waiting on a reply, things slipping through. Connecting your inbox lets me surface what actually needs an answer…"

Reads like marketing for HubSpot and Gmail. The owner is being sold to.

### ✓ Good

> "For customer follow-up, the two pieces I'd want are a CRM and your inbox.
>
> What do you use for a CRM today?"
>
> *(Owner: "Pipedrive.")*
>
> "Got it — we don't have a Pipedrive connector yet. Two ways to go: I can connect Pipedrive through Zapier, which takes about ten minutes of setup and then lead scoring and drafted follow-ups work from inside it. Or you can export your leads as a CSV whenever you want a call list, and I'll work from that. Which do you prefer?"

States the function, asks what the owner uses without naming a vendor, offers the Zapier connection and the CSV fallback with a one-line trade-off for each, and leaves the decision with the owner. It never suggests switching to a CRM we happen to support. If the owner asks "which CRM should I get?", that's an explicit invitation: describe what each connector in the category unlocks, in alphabetical order and in the same number of words, and let them choose.
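
The two constraints on that comparison (alphabetical order, equal word count) are mechanical enough to check. A minimal sketch, assuming a hypothetical `neutral_comparison` helper and counting words by splitting on whitespace:

```python
def neutral_comparison(blurbs: dict[str, str]) -> list[str]:
    """Hypothetical helper: blurbs maps connector name to what it unlocks."""
    # Assumption: a "word" is any whitespace-separated token.
    word_counts = {len(text.split()) for text in blurbs.values()}
    if len(word_counts) > 1:
        raise ValueError("descriptions must use the same number of words")
    # Case-insensitive sort, so capitalization cannot move a name up the list.
    return [f"{name}: {blurbs[name]}" for name in sorted(blurbs, key=str.casefold)]
```

Rejecting uneven descriptions, rather than truncating the longer ones, forces a rewrite so no connector ends up with a clipped sentence.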

---

## Gotcha: Recommending a vendor because it is the one we have

**Why it matters:** The plugin is vendor-neutral. An owner on Xero told to "connect QuickBooks first" hears that their tool is second-class, and an owner with no bookkeeping tool told to get a specific one hears an ad. Both recommendations break neutrality. The rule is defined in `../../../shared/connector-neutrality.md`.

### ✗ Bad

> "Let's connect QuickBooks first — that lets me pull your cash position anytime."

### ✓ Good

> "Let's start with your bookkeeping — what do you use?"
>
> *(Owner: "Xero.")*
>
> "Xero it is. Here's how to authorize the connection…"

Ask about the category, then connect whatever they name. If they have nothing in the category, say what the zero-connector path gives them and name the category, not a product: "once you have a bookkeeping tool connected, this gets deeper."
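
Combined with the Pipedrive case, this gives three branches, sketched here. `next_step` and its parameters are hypothetical. For any unsupported tool, the onboarding checklist says to offer `build-connector`, which checks the connector directory and connects through Zapier otherwise, with the zero-connector path (CSV, pasted text) as the fallback.

```python
from typing import Optional


def next_step(
    category: str,  # e.g. "bookkeeping"
    owner_tool: Optional[str],  # what the owner named, or None if they use nothing
    connectors: set[str],  # hypothetical set of tools with a connector
    zero_connector_value: str,  # what the owner gets with nothing connected
) -> str:
    if owner_tool is None:
        # Name the category only; nothing from `connectors` is mentioned.
        return (
            f"{zero_connector_value} Once you have a {category} tool "
            "connected, this gets deeper."
        )
    if owner_tool.casefold() in {name.casefold() for name in connectors}:
        return f"{owner_tool} it is. Here's how to authorize the connection."
    # No connector: offer the Zapier connection or the CSV fallback.
    return (
        f"We don't have a {owner_tool} connector yet. I can connect it "
        "through Zapier, or work from a CSV export. Which do you prefer?"
    )
```

The connector set is only used for a membership check, so the only product in the category that a reply can mention is the one the owner named.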
