# Onboard checklist

## The seven interview questions

Ask one at a time. Wait for the full answer before moving on. One follow-up is fine if an answer is vague; do not drill further.

1. **Industry and business type.** "What kind of business do you run? Give me the one-liner."
2. **Team size.** "How many people work with you, including yourself?"
3. **Top three headaches.** "What are your three biggest headaches right now — the things that eat your time or keep you up at night?"
4. **Tools already in use.** "Which tools do you already use day-to-day? Your bookkeeping software, email, online store or point of sale, a CRM, team chat…" Ask by category, never by product name. The owner names the vendors.
5. **Preferred cadence.** "How would you like me to check in — daily, weekly, or only when you ask?"
6. **Website and brand look.** Run the `brand-style` skill's capture-and-preview flow (Steps 2–3 there): a pasted website link auto-pulls logo, colors, and tagline; with no site, a plain-words description ("forest green and cream") is translated to colors. Never ask for hex codes, color pickers, or uploads. The welcome page in Step 6 doubles as the live preview.
7. **Output format.** Run `brand-style` Step 4, the six-way multiple choice: visual artifacts (default) / Word docs / markdown / Notion pages / Canva Docs / best for the skill. Store the answer as exactly one of these values, which follow the same order: `visual artifacts`, `docx`, `md`, `notion`, `canva`, `best for skill`.

If the owner is short on time, ask only questions 1, 3, and 4; those three feed the most downstream skills. Skipped questions keep their defaults (`visual artifacts` for output).
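
The short-interview rule and the question 7 mapping can be sketched as below. The function names are hypothetical, and matching menu labels case-insensitively is an assumption; the labels and stored values come from question 7.

```python
from typing import Optional

# Question 7 menu label (lowercased) -> value stored in the profile.
MENU_TO_STORED = {
    "visual artifacts": "visual artifacts",
    "word docs": "docx",
    "markdown": "md",
    "notion pages": "notion",
    "canva docs": "canva",
    "best for the skill": "best for skill",
}
DEFAULT_OUTPUT = "visual artifacts"


def questions_to_ask(short_on_time: bool) -> list:
    """Hypothetical helper: question numbers to ask, in order."""
    return [1, 3, 4] if short_on_time else list(range(1, 8))


def stored_output(choice: Optional[str]) -> str:
    """Hypothetical helper: None means question 7 was skipped."""
    if choice is None:
        return DEFAULT_OUTPUT
    # Assumption: labels match case-insensitively; anything else raises KeyError.
    return MENU_TO_STORED[choice.strip().lower()]
```

An unknown label fails loudly instead of falling back to the default, so a stray value never reaches the profile.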

---

## Connector priority matrix

Map the owner's stated headache to the two **categories** of tool to link first. The plugin never recommends a vendor inside a category (`../../../shared/connector-neutrality.md`): it asks what the owner already uses, and connects that.

| Primary headache | First category | Second category | Prove-value recipe |
|---|---|---|---|
| Cash flow / invoicing | Accounting ledger | Payments or point of sale | `cash-flow-snapshot` |
| Customer follow-up | CRM | Mail | `lead-triage` — the growth quick-win, ranks who to call back first |
| Hiring / job posts | Mail | Calendar | `job-post-builder` |
| Staying organized | Desktop (folder setup) | Mail | Desktop folder structure demo |
| Scheduling overload | Calendar | Mail | `business-pulse` |
| Selling online / stock | Storefront or point of sale (holds orders and stock) | Accounting ledger | `inventory-planner` |
| General / unsure | Mail | Accounting ledger | `cash-flow-snapshot` |

The customer follow-up row has one optional third category: **lead data and enrichment**, which fills in company size and industry when the CRM's leads carry no company record. It is metered (credits per row), so it is never the first ask and is never named by vendor here. If the owner already has such a tool, connect it after the CRM and `lead-triage` uses it; if not, the recipe runs without it.
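
As a minimal sketch, the matrix and its optional third category behave like a lookup table. The dictionary keys and function name are hypothetical; treating an unmatched headache as "General / unsure" and placing enrichment last are assumptions.

```python
from typing import NamedTuple


class Plan(NamedTuple):
    first: str
    second: str
    recipe: str


# Keys are hypothetical shorthand for the "Primary headache" column.
MATRIX = {
    "cash_flow": Plan("accounting ledger", "payments or point of sale", "cash-flow-snapshot"),
    "follow_up": Plan("CRM", "mail", "lead-triage"),
    "hiring": Plan("mail", "calendar", "job-post-builder"),
    "organized": Plan("desktop", "mail", "desktop folder structure demo"),
    "scheduling": Plan("calendar", "mail", "business-pulse"),
    "selling": Plan("storefront or point of sale", "accounting ledger", "inventory-planner"),
    "general": Plan("mail", "accounting ledger", "cash-flow-snapshot"),
}


def link_plan(headache: str, owns_enrichment_tool: bool = False) -> tuple:
    """Return (categories in link order, prove-value recipe)."""
    # Assumption: an unrecognized headache uses the general row.
    plan = MATRIX.get(headache, MATRIX["general"])
    order = [plan.first, plan.second]
    if headache == "follow_up" and owns_enrichment_tool:
        # Metered, so only when already owned. Assumption: it goes last.
        order.append("lead data and enrichment")
    return order, plan.recipe
```

The table holds categories only, so no vendor name can leak into the plan.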

**How to fill a category.** Ask what the owner uses for it: *"What do you use for bookkeeping?"* Then take the first of these three paths that applies. Offer it once, with the trade-off in one line:

1. **We have the connector** (see the category table in `../../../shared/connector-neutrality.md`): guide the connection.
2. **We do not have it:** offer `build-connector`, which checks the connector directory first and falls back to connecting through Zapier. Say what the connection unlocks and what it costs the owner in setup time.
3. **They decline the Zapier connection, or have no tool in that category:** run the recipe's zero-connector path (CSV, pasted text) and move to the next category. When saying what would make the result deeper, name the category, not a product.
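
The three paths above can be sketched as one decision. The function, its parameters, and the return labels are hypothetical; `supported` stands in for the category table.

```python
from typing import Iterable, Optional


def fill_path(owner_tool: Optional[str], supported: Iterable[str],
              accepts_zapier: bool) -> str:
    """Hypothetical helper: pick the path for one category."""
    if owner_tool is None:
        return "zero-connector"      # path 3: no tool in this category
    # Assumption: tool names compare case-insensitively.
    if owner_tool.casefold() in {name.casefold() for name in supported}:
        return "guide-connection"    # path 1: we have the connector
    if accepts_zapier:
        return "build-connector"     # path 2: offered and accepted
    return "zero-connector"          # path 3: offer declined
```

No branch returns a different product, which keeps the choice of tool with the owner.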

Never suggest the owner switch to a tool we support. If they ask "which one should I get?", that is an explicit invitation: describe what each connector in the category unlocks, in the same number of words each, alphabetically, and leave the choice with them.
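
The equal-length, alphabetical rule is easy to check mechanically. This is a sketch with a hypothetical function name, assuming a word is any whitespace-separated token.

```python
def neutral_listing(descriptions: dict) -> list:
    """Hypothetical helper: alphabetical lines with equal word counts."""
    # Assumption: words are counted by splitting on whitespace.
    counts = {len(text.split()) for text in descriptions.values()}
    if len(counts) > 1:
        raise ValueError("descriptions must have the same number of words")
    # Sort ignoring case so capitalization gives no vendor a higher slot.
    names = sorted(descriptions, key=str.casefold)
    return [f"{name}: {descriptions[name]}" for name in names]
```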

---

## Recipe selection

Run the prove-value recipe immediately after the **first** connector is live; do not wait for the second. If connectors are already active at session start, run the matched recipe for the owner's primary headache before beginning the interview. Recipes are keyed by category, whichever connector fills it:

1. Any accounting ledger, or any payments / point-of-sale connector → `cash-flow-snapshot`
2. Any CRM → `lead-triage` (rank the open leads, recommend today's callbacks — nothing is written back)
3. Any storefront or point-of-sale connector that holds orders and stock → `inventory-planner` (a payments-only connector with no stock data belongs under rung 1)
4. Any mail connector → search for unread invoice-related emails, surface top 3
5. Calendar → `business-pulse`
6. Desktop only → walk Desktop folder setup, create recommended structure
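
For the first live connector, the list above can be sketched as follows. The category keys and function name are hypothetical. The sketch assumes, from the note on rung 3, that a point-of-sale connector holding orders and stock goes to `inventory-planner` and one without stock data goes to `cash-flow-snapshot`.

```python
from typing import Optional

# Hypothetical category keys -> recipe, ignoring stock data.
RECIPES = {
    "ledger": "cash-flow-snapshot",
    "payments": "cash-flow-snapshot",
    "point_of_sale": "cash-flow-snapshot",
    "crm": "lead-triage",
    "mail": "surface top 3 unread invoice-related emails",
    "calendar": "business-pulse",
    "desktop": "desktop folder setup",
}


def pick_recipe(category: str, holds_stock: bool = False) -> Optional[str]:
    """Recipe for the first live connector, or None if no rung covers it."""
    # Assumption: stock data moves a point-of-sale connector from rung 1 to rung 3.
    if category in ("storefront", "point_of_sale") and holds_stock:
        return "inventory-planner"
    return RECIPES.get(category)
```

The stock check comes first because point of sale is the one category named on two rungs.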

### Connector-specific setup notes

These are technical steps one connector needs before its recipe can run. They are not preferences.

- **QuickBooks `profile_info_required`:** if QuickBooks returns this status (missing business_name or industry), use the `quickbooks-profile-info-update` tool with the owner's business name from interview question 1 before running `cash-flow-snapshot`. Do not skip the recipe — collect the missing info first.
- **HubSpot portal readiness:** before running `lead-triage` as the recipe, count contacts with one `search_crm_objects` call (limit 1; read `total`). Zero means the recipe would rank an empty list: say so in one line, offer `manage_onboarding` (action `SET_GOAL`) to start HubSpot's own setup, and run the recipe only once contacts exist — or on a pasted lead list if the owner prefers. `get_user_details` also returns an `onboarded` flag; treat it as a hint about HubSpot's guided setup, not as the test, because a portal with hundreds of contacts can still report `onboarded: false`. This is a technical readiness step for one connector, not a preference.
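
Both readiness checks reduce to a small gate before the recipe. This sketch uses hypothetical functions that take plain values already read from the tool responses; it assumes nothing about the response shapes and makes no connector calls.

```python
def quickbooks_steps(status: str) -> list:
    """Hypothetical helper: steps to take, given the QuickBooks status."""
    steps = []
    if status == "profile_info_required":
        steps.append("quickbooks-profile-info-update")
    steps.append("cash-flow-snapshot")  # the recipe is never skipped
    return steps


def hubspot_step(contact_total: int, has_pasted_list: bool = False) -> str:
    """Hypothetical helper: contact_total is the `total` from the search call.

    The `onboarded` flag is deliberately not a parameter: it is only a hint.
    """
    if contact_total > 0:
        return "lead-triage"
    if has_pasted_list:
        return "lead-triage on pasted list"
    return "offer manage_onboarding (SET_GOAL)"
```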

### Country, currency, and financial year — read from the ledger first, then the storefront

Once the first ledger connector is live, read the organisation record before the recipe runs and fill the three locale fields in the profile without asking. Take what the connector exposes:

- **QuickBooks:** `company_info`
- **Xero:** `get_organisation_info` and `get_organisation_financial_year`
- **MYOB:** `myob_get_financial_year_dates`
- **NetSuite:** `ns_getSubsidiaries` (country and currency; ask for the year end if the connector does not expose it)
- **Zoho Books:** `get_organization` (`country_code`, `currency_code`, and `fiscal_year_start_month`, a zero-based month index; the year end is the last day of the month before it)
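
The zero-based index invites an off-by-one error, so here is a minimal sketch of the Zoho Books conversion. The function name is hypothetical, and so is the `year` parameter, which only matters when the year ends in February.

```python
import calendar


def year_end_from_start_index(start_index: int, year: int) -> str:
    """Hypothetical helper: 0 = January start, 11 = December start."""
    if not 0 <= start_index <= 11:
        raise ValueError("start_index must be between 0 and 11")
    # Step back one month (January wraps to December), then make it one-based.
    end_month = (start_index - 1) % 12 + 1
    # Assumption: `year` is the calendar year containing the end month.
    last_day = calendar.monthrange(year, end_month)[1]
    return f"{last_day} {calendar.month_name[end_month]}"
```

An index of 6 (July start) gives `30 June`, and 0 (January start) wraps to `31 December`.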

If no ledger is connected but a storefront or point-of-sale connector is, read its shop record instead — Shopify `get-shop-info` (country and currency); Square the merchant record via `make_api_request` (`country`, `currency`). Neither holds a financial year end, so ask that one field alone during the interview: *"When does your financial year end?"* — do not re-ask country or currency. Storefronts are peers here as everywhere (`../../../shared/connector-neutrality.md`): read whichever is connected.

If neither a ledger nor a storefront is connected, or the record is missing a field, ask one question during the interview: *"Which country is the business in, and what currency do you invoice in?"* Financial year end defaults to the country's common convention only after the owner confirms it. The rule and the field formats are in `../../../shared/currency-and-locale.md`.
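
Taken together, the ledger, storefront, and ask-the-owner cases can be sketched as one fallback chain. The function and the `country` / `currency` / `year_end` keys are hypothetical, assuming each connector's record was already normalized to them. It also assumes that when the locale question is asked, a missing year end is settled by confirming the country's convention.

```python
from typing import Optional

LOCALE_Q = "Which country is the business in, and what currency do you invoice in?"
YEAR_END_Q = "When does your financial year end?"
CONFIRM = "confirm the country's common year end with the owner"


def resolve_locale(ledger: Optional[dict] = None,
                   storefront: Optional[dict] = None) -> tuple:
    """Return (fields found, what is left to ask)."""
    # Assumption: records use these hypothetical normalized keys.
    found = {"country": None, "currency": None, "year_end": None}
    if ledger is not None:
        found = {key: ledger.get(key) for key in found}
    elif storefront is not None:
        # A shop record holds no financial year end.
        found["country"] = storefront.get("country")
        found["currency"] = storefront.get("currency")

    asks = []
    if not (found["country"] and found["currency"]):
        asks.append(LOCALE_Q)
    if not found["year_end"]:
        # Assumption: after the locale question, confirm a default instead.
        asks.append(CONFIRM if asks else YEAR_END_Q)
    return found, asks
```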

---

## Owner profile — storage format

Write this block to the Cowork session memory directory under the heading `## Business context`. Every other skill reads this section by heading match. Do not rename the heading or change the field names.

```markdown
## Business context

- **Business:** <one-liner — industry, product/service>
- **Size:** <number of people, including owner>
- **Top headaches:** <headache 1> · <headache 2> · <headache 3>
- **Connected tools:** <comma-separated list of active connectors, by product name — "Trello", never a registration name like "small-business:trello">
- **Country:** <ISO 3166 two-letter code, e.g. GB, AU, NZ, US, CA>
- **Currency:** <ISO 4217 code the business invoices in, e.g. GBP, AUD, USD>
- **Financial year end:** <day and month, e.g. 30 June, 31 March, 31 December>
- **Weekly cadence:** <trigger phrase and day, e.g. "weekly check-in every Monday">
- **Website:** <URL, if any>
- **Brand colors:** <primary and secondary colors, from the website or the owner's plain-words description, if any>
- **Logo:** <logo image URL pulled from the website, if any>
- **Output preference:** <"visual artifacts" (default), "docx", "md", "notion", "canva", or "best for skill">
- **Notion destination:** <the parent page or database the owner named for skill output, if the preference is "notion"; asked once, the first time a skill needs it>
- **Canva brand kit:** <the name and id of the Canva brand kit the owner chose for skill output, or "none", if the preference is "canva"; asked once, by brand-style Step 4 or the first time a skill needs it>
- **Onboarded:** <YYYY-MM-DD>
```
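
The fields with a fixed format can be sanity-checked before writing. This sketch uses a hypothetical function over a dictionary keyed by field name. It checks shape only, not membership in the ISO lists, and assumes a colon marks a registration name.

```python
import re
from datetime import date

OUTPUT_VALUES = {"visual artifacts", "docx", "md", "notion", "canva", "best for skill"}


def bad_fields(profile: dict) -> list:
    """Hypothetical helper: names of fields whose format looks wrong."""
    bad = []
    # Assumption: "small-business:trello" style names always contain a colon.
    if ":" in profile.get("Connected tools", ""):
        bad.append("Connected tools")
    if not re.fullmatch(r"[A-Z]{2}", profile.get("Country", "")):
        bad.append("Country")
    if not re.fullmatch(r"[A-Z]{3}", profile.get("Currency", "")):
        bad.append("Currency")
    if profile.get("Output preference") not in OUTPUT_VALUES:
        bad.append("Output preference")
    onboarded = profile.get("Onboarded", "")
    try:
        if not re.fullmatch(r"\d{4}-\d{2}-\d{2}", onboarded):
            raise ValueError(onboarded)
        date.fromisoformat(onboarded)  # rejects impossible dates
    except ValueError:
        bad.append("Onboarded")
    return bad
```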

If a memory file already exists, append or update only the `## Business context` section. Do not touch other content.
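
One way to do the append-or-update on the file's text is sketched below. The function name is hypothetical, and it assumes the section runs until the next `#` or `##` heading or the end of the file.

```python
import re

# Assumption: the section ends at the next level-1 or level-2 heading, or EOF.
SECTION = re.compile(
    r"^## Business context[ \t]*$.*?(?=^#{1,2} |\Z)",
    re.MULTILINE | re.DOTALL,
)


def upsert_section(memory: str, block: str) -> str:
    """Hypothetical helper: `block` includes its own heading line."""
    body = block.strip("\n") + "\n"
    match = SECTION.search(memory)
    if match is None:
        if not memory:
            return body
        # Append after one blank line; existing text is kept as written.
        separator = "\n" if memory.endswith("\n") else "\n\n"
        return memory + separator + body
    tail = memory[match.end():]
    if tail:
        body += "\n"  # blank line before the next heading
    return memory[:match.start()] + body + tail
```

Slicing around the match leaves everything before and after the section unchanged.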

**Return sessions with an older profile.** If the block exists but has no Country, Currency, or Financial year end line (profiles written before these fields existed), read them from the ledger if one is connected, otherwise ask the one locale question, and update only those three fields. Do not re-interview.
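
A minimal sketch of that backfill, working on the text of the section alone. Both function names are hypothetical, and new lines go where the storage format above puts them, after Connected tools.

```python
LOCALE_FIELDS = ("Country", "Currency", "Financial year end")


def missing_locale_fields(section: str) -> list:
    """Hypothetical helper: locale fields with no line in the section."""
    lines = section.splitlines()
    return [
        field for field in LOCALE_FIELDS
        if not any(line.startswith(f"- **{field}:**") for line in lines)
    ]


def backfill_locale(section: str, values: dict) -> str:
    """Hypothetical helper: add missing locale lines, keep existing lines."""
    missing = missing_locale_fields(section)
    if not any(field in values for field in missing):
        return section
    # Storage format order: the locale fields follow Connected tools.
    lines = section.splitlines()
    previous = "Connected tools"
    for field in LOCALE_FIELDS:
        if field in missing:
            if field not in values:
                continue
            index = next(
                i for i, line in enumerate(lines)
                if line.startswith(f"- **{previous}:**")
            )
            lines.insert(index + 1, f"- **{field}:** {values[field]}")
        previous = field
    return "\n".join(lines) + "\n"
```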
