# Website research

Read this before fetching the owner's site. The goal is to replace interview
questions the site already answers, not to add a research phase on top of the
interview. Onboarding should still finish in 15–20 minutes.

---

## What to fetch

Fetch the homepage plus whichever of these pages exist and are linked from it:
about, services or products, pricing, locations, contact. Three or four pages
in total are enough; this is not a full site crawl.
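
A minimal sketch of that page selection, assuming the homepage HTML is already
in hand. The function name `pick_pages`, the keyword list, and matching on URL
paths are illustrative assumptions; a site with unusual URLs may need its link
text checked too.

```python
from html.parser import HTMLParser
from urllib.parse import urldefrag, urljoin, urlparse

# Assumption: these path keywords identify each page type, in priority order.
PAGE_TYPES = (("about",), ("service", "product"), ("pricing",),
              ("location",), ("contact",))
MAX_PAGES = 4  # includes the homepage


class LinkCollector(HTMLParser):
    """Collects the href of every <a> tag, in document order."""

    def __init__(self):
        super().__init__()
        self.hrefs = []

    def handle_starttag(self, tag, attrs):
        href = dict(attrs).get("href")
        if tag == "a" and href:
            self.hrefs.append(href)


def pick_pages(home_url, home_html):
    """Hypothetical helper: homepage plus at most one link per page type."""
    collector = LinkCollector()
    collector.feed(home_html)
    host = urlparse(home_url).netloc
    # Make links absolute and drop #fragments so duplicates collapse.
    links = [urldefrag(urljoin(home_url, h)).url for h in collector.hrefs]

    pages = [home_url]
    for keywords in PAGE_TYPES:
        if len(pages) >= MAX_PAGES:
            break
        for link in links:
            parsed = urlparse(link)
            if (parsed.netloc == host  # same site only
                    and link not in pages
                    and any(k in parsed.path.lower() for k in keywords)):
                pages.append(link)
                break
    return pages
```

Only links found on the homepage are considered, so the fetch cannot grow into
a crawl.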

## What to extract

| Field | What it feeds |
|---|---|
| What they actually sell | Business context; sharper than a one-line owner description alone |
| Who they sell to (consumer, business, both; specific niche) | Every skill that drafts customer-facing copy |
| Service area or locations | Local-service and retail skills |
| Team size signals (staff photos, "our team," number of locations) | A cross-check on the interview answer, never a replacement for it |
| Price positioning (premium, budget, or mid-market; an inferred tier, never a guessed number) | Proposal and marketing skills |
| The words they use for their own work | `shared/voice-profile.md` directly; this is real copy in the owner's own hand, available before any email is read |
| Brand colors (dominant background/accent from the site's own CSS) | The welcome artifact and every artifact after it, per `shared/artifact-style.md` |
| A declared font-family, if one is easy to find | Same as brand colors, applied only if it resolves on Google Fonts; otherwise skip it rather than work around the Content Security Policy (CSP) |

**Do not infer anything the site doesn't actually say.** "Looks premium" from
a photo is a guess; "prices start at USD 200" printed on a pricing page is a
fact. Keep the two separate in what gets shown back — say when something is
inferred rather than read.
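
One way to keep the two apart, as a minimal sketch: count a finding as read
only when it carries a quote that appears in the fetched text. The names
`Finding` and `label` and the label wording are hypothetical.

```python
from dataclasses import dataclass
from typing import Optional


@dataclass(frozen=True)
class Finding:
    """Hypothetical record for one extracted field."""
    name: str
    value: str
    quote: Optional[str] = None  # supporting text copied from the site, if any


def label(finding, page_text):
    """Mark a finding as read only if its quote appears in the page text."""
    # Assumption: a case-insensitive substring match is evidence enough.
    if finding.quote and finding.quote.lower() in page_text.lower():
        return f"{finding.name}: {finding.value} (read)"
    return f"{finding.name}: {finding.value} (inferred)"


page = "Prices start at USD 200 for a standard visit."
print(label(Finding("Pricing", "from USD 200", "prices start at USD 200"), page))
print(label(Finding("Positioning", "premium"), page))
```

Defaulting to "inferred" means a missing or mistyped quote understates
confidence instead of overstating it.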

---

## Showing what was found

Always show the findings before storing anything, and keep the summary short:
a wall of extracted facts is worse than the interview it was meant to replace.

```
Read your site. Looks like: commercial HVAC repair and maintenance, Denver
metro, same-day service is a big deal to you — it's on every page. Found a
deep green and a slab serif in your branding.

Anything off, or should I use that for your reports too?
```

**Treat a correction as expected, not as a failure.** Sites go stale, and
letting an owner catch one wrong detail in ten seconds is the whole point of
showing the draft rather than silently storing it.

---

## Brand token extraction

Pull the two or three colors that actually recur across the site (usually
visible in a header, a button, or a logo background) and any font-family
declared in the page's own stylesheet. Do not invent a palette from a single
photo; extract only what's structurally present in the site's own CSS or
repeated markup.
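
A minimal sketch of that extraction, assuming the stylesheet text is already
fetched. It uses simple regex counting rather than a full CSS parser. The name
`brand_tokens`, the two-use threshold for "recur," and skipping pure greys are
assumptions for illustration.

```python
import re
from collections import Counter

HEX = re.compile(r"#([0-9a-fA-F]{6}|[0-9a-fA-F]{3})\b")
FONT = re.compile(r"font-family\s*:\s*([^;]+)", re.IGNORECASE)
NOT_BRAND_FONTS = {"serif", "sans-serif", "monospace", "cursive", "fantasy",
                   "system-ui", "inherit"}


def brand_tokens(css, max_colors=3, min_uses=2):
    """Hypothetical helper: return (recurring hex colors, font name or None)."""
    css = re.sub(r"/\*.*?\*/", "", css, flags=re.DOTALL)  # drop comments
    colors, fonts = Counter(), Counter()
    # Look only inside { ... } so ID selectors like #add are not read as colors.
    for body in re.findall(r"\{([^{}]*)\}", css):
        for digits in HEX.findall(body):
            digits = digits.lower()
            if len(digits) == 3:  # expand #c60 to #cc6600
                digits = "".join(c * 2 for c in digits)
            # Assumption: white, black, and pure greys are not brand colors.
            if not digits[0:2] == digits[2:4] == digits[4:6]:
                colors["#" + digits] += 1
        for stack in FONT.findall(body):
            first = stack.split(",")[0].strip().strip("'\"")
            if first.lower() not in NOT_BRAND_FONTS and not first.startswith("var("):
                fonts[first] += 1

    palette = [c for c, n in colors.most_common(max_colors) if n >= min_uses]
    font = fonts.most_common(1)[0][0] if fonts else None
    return palette, font
```

This sketch sees only three- and six-digit hex values. Colors written as
`rgb()` or defined once as a custom property and reused through `var()` would
need extra handling.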

**Apply only on a yes.** Show the finding in the same message as the business
summary (see above), and wire the colors and font into the welcome artifact's
tokens (`shared/artifact-style.md`) only if the owner confirms. If the site's
declared font doesn't resolve on Google Fonts, silently keep the house
default; never show a broken font as if it worked.
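
A minimal sketch of that decision. The function `resolve_tokens`, the
`"colors"` and `"font"` keys, and the `font_resolves` callback (standing in
for whatever Google Fonts check is available) are hypothetical; the real token
names come from `shared/artifact-style.md`.

```python
def resolve_tokens(house, colors, font, confirmed, font_resolves):
    """Hypothetical helper: merge confirmed brand tokens over house defaults.

    font_resolves is an assumed callable taking a family name and returning
    True if Google Fonts serves it.
    """
    tokens = dict(house)  # copy so the house defaults are never mutated
    if not confirmed:
        return tokens  # no yes from the owner: apply nothing
    if colors:
        tokens["colors"] = list(colors)
    if font and font_resolves(font):
        tokens["font"] = font  # otherwise the house font stays in place
    return tokens
```

Colors and font are decided independently after the yes, so an unresolvable
font does not cost the owner their palette.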

Store the resolved values, not the raw scrape, in the `## Business context`
block's Brand colors and Logo fields (format in
[onboard-checklist.md](onboard-checklist.md)), so every later skill's artifact
reads the same finished tokens without re-deriving them.

---

## When there is no website, or the owner skips it

Say nothing lost — move straight to the interview. This step is a shortcut
when it exists, never a requirement:

```
No problem — I'll just ask a few questions instead.
```
