# Connector Map

Required and optional connectors per skill, plus each skill's zero-connector fallback. The router uses this map to avoid recommending a skill that will partially fail, and to offer the fallback path instead.

**The lists below are the tested paths, not a wall.** When the owner wants a skill to use a tool that is not listed for it, route to `build-connector` first — it checks the connector directory, then connects through Zapier. Once the connection exists, the tool joins that skill like any other optional connector, with the same approval gates.

Every skill works with zero connectors. "Required" below means required for the *connected* path — the fallback column is always available.
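
A minimal sketch of that routing decision, assuming the gate has already been evaluated to a boolean. The function `route`, its parameters, and its return labels (other than `build-connector`) are hypothetical, not the router's actual interface.

```python
from typing import Optional, Set


# Hypothetical helper: the name, parameters, and labels are illustrative only.
def route(gate_open: bool, listed: Set[str], connected: Set[str],
          wanted: Optional[str] = None) -> str:
    # A tool that is neither listed for the skill nor connected yet
    # goes to build-connector first.
    if wanted is not None and wanted not in listed and wanted not in connected:
        return "build-connector"
    # A closed gate never blocks the skill; it selects the fallback column.
    return "connected" if gate_open else "fallback"
```

Once the wanted tool appears in `connected`, the first branch stops firing and the tool is treated like any other optional connector.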

**Call shapes.** Parameter shapes that connectors require and tool descriptions do not make obvious are collected in [`../../../shared/connector-call-shapes.md`](../../../shared/connector-call-shapes.md); a skill reads the row for a connector before its first call to it.

**One product, possibly two entries.** The owner's own connector and the plugin's manifest registration of it (`small-business:<name>`) count as one; a gate opens if either is authorized (`../../../shared/connector-neutrality.md`, "One connector, two registrations").
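
One way to collapse the two entries, as a sketch: it assumes the owner's entry and the manifest's `<name>` match once case is ignored, which may not hold for every product. `authorized_products` and its input shape are hypothetical.

```python
from typing import Dict, Set

PREFIX = "small-business:"


# Hypothetical helper: `entries` maps a registration name to its authorized flag.
def authorized_products(entries: Dict[str, bool]) -> Set[str]:
    products = set()
    for name, authorized in entries.items():
        if not authorized:
            continue
        # Strip the manifest prefix so both registrations share one key.
        if name.startswith(PREFIX):
            name = name[len(PREFIX):]
        # Assumption: names match case-insensitively across registrations.
        products.add(name.lower())
    return products
```

Because the result is a set, a product authorized under both entries counts once, and a product authorized under either entry is present.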

**Gates are categories, not vendors.** Where a row names a category, any vendor in that category opens the gate, and none ranks above another (`../../../shared/connector-neutrality.md`):
- **A ledger:** MYOB, NetSuite, QuickBooks, Xero, or Zoho Books.
- **A payments connector:** PayPal, Square, or Stripe.
- **A CRM:** HubSpot, Monday.com, Salesforce, or Zoho CRM. Salesforce is owner-added as a custom connector, not in the manifest.
- **A storefront:** Shopify or Square (the connectors that hold orders and stock).
- **Mail:** Gmail or Microsoft 365.
- **A file store:** Google Drive or Microsoft 365.

Microsoft 365 (M365 in the tables) is one connector covering both Mail and the file store, and is owner-added as a custom connector, not in the manifest. Vendor lists are alphabetical. Capability limits that matter to a gate are in the notes under the "Run the business" table, stated as what the connector holds, not as a ranking.
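
A gate can be read as an AND of ORs: each `+` starts a new clause, and each "or" adds an alternative inside a clause. The sketch assumes that encoding; the category keys and `gate_open` are hypothetical names, while the vendor sets come from this page.

```python
from typing import List, Set

# Hypothetical keys; sets are unordered, so no vendor ranks above another.
CATEGORIES = {
    "ledger": {"MYOB", "NetSuite", "QuickBooks", "Xero", "Zoho Books"},
    "payments": {"PayPal", "Square", "Stripe"},
    "crm": {"HubSpot", "Monday.com", "Salesforce", "Zoho CRM"},
    "storefront": {"Shopify", "Square"},
    "mail": {"Gmail", "Microsoft 365"},
    "file store": {"Google Drive", "Microsoft 365"},
}


def gate_open(gate: List[List[str]], connected: Set[str]) -> bool:
    # Every clause needs one satisfied term. A term that is not a category
    # is treated as a single vendor name. An empty gate ("none") is open.
    return all(
        any(connected & CATEGORIES.get(term, {term}) for term in clause)
        for clause in gate
    )


AP_PROCESSOR = [["ledger"], ["mail"]]             # a ledger + Mail
TICKET_DEFLECTOR = [["payments", "crm", "mail"]]  # any one of the three
```

A vendor that sits in two categories, such as Square or Microsoft 365, can satisfy a clause for each.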

---

## Run the business

| Skill | Required | Optional | Zero-connector fallback |
|---|---|---|---|
| `report-builder` | any one data source | Expensify, HubSpot, MYOB, NetSuite, PayPal, QuickBooks, Ramp, Shopify, Square, Stripe, Xero, Zoho Books | CSV/XLSX upload — fully functional |
| `business-pulse` | none | Calendar, DocuSign, Expensify, Gmail or M365, Gusto, HubSpot, MYOB, NetSuite, PayPal, QuickBooks, Ramp, RingEx Chat, Shopify, Slack, Stripe, TikTok Ads, Xero, Zoho Books, Zoho Desk | builds from whatever exists, or pasted data |
| `cash-flow-snapshot` | a ledger (MYOB, NetSuite, QuickBooks, Xero, or Zoho Books) or a payments connector (PayPal, Square, or Stripe) | Gusto, Ramp, Shopify | CSV upload |
| `month-end-prep` | a ledger (MYOB, NetSuite, QuickBooks, Xero, or Zoho Books) | Expensify, Gusto, PayPal, Ramp, Shopify, Square, Stripe | statement/CSV uploads |
| `invoice-chase` | a ledger (MYOB, NetSuite, QuickBooks, Xero, or Zoho Books) | Airwallex, Gmail, Microsoft 365, PayPal, Shopify, Square, Stripe | AR CSV in, drafted reminders out |
| `ap-processor` | a ledger (MYOB, NetSuite, QuickBooks, Xero, or Zoho Books) + Mail (Gmail or M365) | Expensify, Ramp | PDF/photo bill upload, entries exported |
| `payroll-prep` | Gusto or QuickBooks Payroll | a ledger with a write path, for the journal post | timesheet upload → validated run sheet |
| `inventory-planner` | Shopify or Square | Calendar, NetSuite, QuickBooks | sales + stock CSV |
| `inbox-manager` | Gmail or M365 | Slack | pasted/forwarded email text |
| `hiring-screener` | Mail (Gmail or M365) + Calendar | DocuSign, Drive or M365, Gusto, Trello | resume uploads, drafts for manual send |
| `job-post-builder` | none | DocuSign, Drive or M365 | fully standalone |
| `contract-review` | none (file upload) | DocuSign, Drive or M365, Gmail or M365 | file upload is the primary mode |
| `tax-season-organizer` | a ledger (MYOB, NetSuite, QuickBooks, Xero, or Zoho Books) | Expensify, Gusto, PayPal, Ramp, Square, Stripe | CSV/document upload; the tax math is US-only (`../../../shared/currency-and-locale.md`) |
| `ticket-deflector` | a payments connector (PayPal, Square, or Stripe), a CRM, or Mail | Atlassian, RingEx Chat, Shopify, Zoho Desk | pasted text |

Ledger capability notes (what each holds, per its own reference files):
- **MYOB**: P&L, AR and AP balances, sales totals, payment terms. No bank or cash balances, no vendor or payee detail, no customer email addresses. A skill that needs those asks the owner or uses another source, and says so.
- **NetSuite**: full ledger via reports and SuiteQL. Common at the larger end of the segment.
- **QuickBooks**: full ledger, with the report traps in `../../../shared/quickbooks-report-traps.md`.
- **Xero**: P&L, bank transactions, bills, invoices, aged receivables, organisation record. Bill and invoice attachments are visible. See `../../month-end-prep/reference/xero-reconcile.md`.
- **Zoho Books**: invoices, estimates, sales orders, expenses, purchase orders, customer payments, bank and cash account balances, contacts with a 1099 flag, organisation record. No bill object, no bank-transaction feed, no journals, no report endpoints (P&L, cash flow, aging). A skill that needs those asks for the export and says so; see `../../month-end-prep/reference/zoho-books-reconcile.md`.
- Two ledgers connected: read both, name one as the source of record for totals, and never sum the two.
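
These notes reduce to two small checks, sketched here under the assumption that only the gaps stated for MYOB and Zoho Books are encoded. The capability labels, `missing`, and `headline_total` are hypothetical names.

```python
from typing import Dict, Set

# Hypothetical labels for the stated gaps; other ledgers have no entry here.
LACKS = {
    "MYOB": {"cash balances", "vendor detail", "customer emails"},
    "Zoho Books": {"bills", "bank transactions", "journals", "reports"},
}


def missing(ledger: str, needs: Set[str]) -> Set[str]:
    # Whatever this returns has to come from the owner, an export,
    # or another source, and the skill says so.
    return needs & LACKS.get(ledger, set())


def headline_total(totals: Dict[str, int], source_of_record: str) -> int:
    # Select one ledger's figure; the figures are never added together.
    if source_of_record not in totals:
        raise ValueError("source of record must be a connected ledger")
    return totals[source_of_record]
```

An open gate and a covered need are separate questions: MYOB opens "a ledger" but still returns a gap for cash balances.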

Storefront and point-of-sale capability notes (what each holds, per its own reference files; the category is defined in `../../../shared/connector-neutrality.md`):
- **Shopify**: orders, customers, products with images, stock levels, and ShopifyQL analytics; the shop record carries country and currency. No payouts: the connector's scopes exclude Shopify Payments, so settlement timing is asked of the owner, never inferred (`../../cash-flow-snapshot/reference/v2_sources.md`). Each inventory read takes one `productId` (`../../../shared/connector-call-shapes.md`).
- **Square**: orders with line items, catalog with images, inventory counts, payments, and payouts; the merchant record carries country and currency. Payments are listed one location per call, so skills iterate over locations. Payouts can be structurally absent on a production account.
- A storefront alone satisfies any gate written as "a CRM, a payments connector, or a storefront": order history is who bought what and when.
- Storefront and payments connectors both connected: an order and its settlement are one sale. Revenue comes from the one the owner names as source of record; the other supplies timing, fees, or stock.
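
The "one sale" rule can be sketched as a keyed merge. It assumes both sides share an order identifier and that each order has at most one settlement; `merge_sales` and the field names (`order_id`, `amount`, `fee`, `sku`) are hypothetical, not connector fields.

```python
from typing import Dict, List


# Hypothetical row shape: both inputs carry "order_id" and "amount" (in cents).
def merge_sales(orders: List[Dict], settlements: List[Dict],
                source_of_record: str) -> List[Dict]:
    if source_of_record == "storefront":
        primary, other = orders, settlements
    elif source_of_record == "payments":
        primary, other = settlements, orders
    else:
        raise ValueError("the owner must name a source of record")
    # Assumption: at most one row per order_id on the other side.
    extra = {row["order_id"]: row for row in other}
    # Primary fields are unpacked last, so its amount wins; the other side
    # only contributes fields the primary lacks (timing, fees, stock).
    return [{**extra.get(row["order_id"], {}), **row} for row in primary]
```

The output has one row per source-of-record row, so summing `amount` cannot count an order and its settlement twice.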

## Grow the business

| Skill | Required | Optional | Zero-connector fallback |
|---|---|---|---|
| `lead-finder` | Apollo or Clay | HubSpot | web research + customer CSV |
| `outreach-composer` | Gmail or M365 | Apollo, Clay, HubSpot, Mailchimp | draft-only, paste anywhere |
| `speed-to-lead` | HubSpot + Mail (Gmail or M365) | Calendar, RingEx Chat | forwarded/pasted inquiries |
| `lead-triage` | HubSpot | Apollo, Calendar, Clay, Gmail or M365 | pasted/uploaded lead list |
| `proposal-builder` | Drive or M365 | Apollo, Atlassian, Canva, DocuSign, Notion, Trello, Zoom; a ledger or a payments connector for pricing history and the deposit invoice | uploads in, DOCX/PDF out |
| `crm-autopilot` | a CRM (HubSpot, Monday.com, Salesforce, or Zoho CRM) | Calendar, Notion, RingEx Chat, Trello, Zoom | built-in spreadsheet CRM |
| `growth-pulse` | HubSpot + one revenue source | Mailchimp, PayPal, Shopify, Square, Stripe, TikTok Ads | CSV exports |
| `content-strategy` | PayPal or QuickBooks | Shopify, Square | sales CSV |
| `social-content-engine` | Canva | HubSpot, Mailchimp, Notion, Shopify, Trello | calendar + copy + briefs for manual posting |
| `canva-creator` | Canva + HubSpot | Shopify, Square (product photos and prices are read from the store before the owner is asked for them) | brief in; calendar, copy, and asset briefs out for manual design and posting |
| `review-reputation` | a CRM, a payments connector (PayPal, Square, or Stripe), or a storefront (Shopify or Square) | Gmail or M365, Zoho Desk | pasted/exported reviews + web |
| `ad-manager` | TikTok Ads (native); other ad platforms via a `build-connector` Zapier connection | Canva | CSV performance exports — the common path today |
| `seo-ai-visibility` | none (web-native) | Shopify, Wix | crawls any public site |
| `grant-rfp-writer` | Drive or M365 | Calendar, DocuSign, Trello | document upload + web search |

## Build & meta

| Skill | Required | Optional | Zero-connector fallback |
|---|---|---|---|
| `build-agent` | none | whatever it builds against | native |
| `build-connector` | none | Emergent, Zapier | it builds the fallback |
| `smb-onboard` | none | all | interview-based, recommends what to connect |
| `brand-style` | none | website via WebFetch | plain-words brand description; house default on skip |

## Commands (11 folders + 1 in-skill chain)

The eleven command folders are listed below. The twelfth flow is the scheduled inquiry chain that lives inside the `speed-to-lead` skill rather than in its own folder, and its gate matches `speed-to-lead` (HubSpot + Gmail).

Commands inherit the requirements of the skills they chain. The lead skill's requirement decides whether the command can start; optional legs degrade per skill.

| Command | Gate to start |
|---|---|
| `/report-pack` | any one data connector, or CSV |
| `/pay-the-bills` | a ledger (MYOB, NetSuite, QuickBooks, Xero, or Zoho Books) + Mail (Gmail or M365) |
| `/restock` | Shopify, Square, or CSV |
| `/grow-pipeline` | (Apollo or Clay) + HubSpot |
| `/marketing-monday` | any one of HubSpot, PayPal, or Shopify; TikTok Ads adds the paid-spend layer |
| `/reactivate` | a CRM, a payments connector (PayPal, Square, or Stripe), or a storefront (Shopify or Square); a ledger and a support desk add invoice and service history |
| `/plan-payroll` | a ledger (MYOB, NetSuite, QuickBooks, Xero, or Zoho Books); Gusto or QuickBooks Payroll for the timesheet leg |
| `/close-month` | a ledger (MYOB, NetSuite, QuickBooks, Xero, or Zoho Books) |
| `/tax-prep` | a ledger (MYOB, NetSuite, QuickBooks, Xero, or Zoho Books); the tax math runs only for a US business |
| `/monday-brief` | none — degrades gracefully |
| `/call-list` | HubSpot; Mail (Gmail or M365) adds email context, Google Calendar adds the blocks, Apollo or Clay adds company fit (metered, asked once) |
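
A minimal sketch of the inheritance rule, using `/plan-payroll` as the example. It assumes a gate that is a single any-of set (a `+` gate would need one set per clause); `plan_command` and the leg name `timesheets` are hypothetical.

```python
from typing import Dict, Optional, Set


# Hypothetical helper: returns None when the gate to start is closed.
def plan_command(gate: Set[str], legs: Dict[str, Set[str]],
                 connected: Set[str]) -> Optional[Dict[str, str]]:
    # An empty gate means "none", so the command always starts.
    if gate and not gate & connected:
        return None
    # Each optional leg degrades on its own and never blocks the start.
    return {
        leg: "connected" if options & connected else "fallback"
        for leg, options in legs.items()
    }


PLAN_PAYROLL_GATE = {"MYOB", "NetSuite", "QuickBooks", "Xero", "Zoho Books"}
PLAN_PAYROLL_LEGS = {"timesheets": {"Gusto", "QuickBooks Payroll"}}
```

With only Xero connected the command starts and the timesheet leg falls back; with only Gusto connected the gate stays closed.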
