# The standing calendar

The calendar is what makes this a content operation rather than a one-off
campaign. It survives between sessions. Extend it; do not rebuild it.

---

## Where it lives

Keep the working record as `content-calendar.md` in the working folder, and
put a `Home:` line at the top of that file recording where the owner views
the calendar: `artifact` (default), `notion: <page name or link>`, or
`trello: <board name>`. That line is how the choice survives between
sessions. On every run, read it first and update only the home it names;
never create a second one. If the file has no `Home:` line, the home is the
artifact.

If the `Home:` line names Notion or Trello but the connector is not
available this run, keep the file current, deliver the artifact view, and
say that the named home was skipped and why. Do not clear the line.
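
The `Home:` rules can be sketched in a few lines of Python. This is one
possible reading, not a required implementation: the function names, the
`available` set of connector names, the board name, and the wording of the
skip note are all hypothetical.

```python
from typing import Optional, Set, Tuple


def read_home(text: str) -> Tuple[str, Optional[str]]:
    """Return (kind, target) from the Home: line, defaulting to the artifact."""
    for line in text.splitlines():
        if line.startswith("Home:"):
            value = line[len("Home:"):].strip()
            # Split on the first colon only, so a link keeps its "https:".
            kind, _, target = value.partition(":")
            return kind.strip().lower() or "artifact", target.strip() or None
    return "artifact", None


def resolve_home(text: str, available: Set[str]):
    """Return (deliver_to, target, note) without modifying the file text.

    `available` is a hypothetical set of connectors reachable on this run.
    """
    kind, target = read_home(text)
    if kind == "artifact" or kind in available:
        return kind, target, None
    # Connector missing: fall back to the artifact and explain the skip.
    note = f"Skipped {kind} ({target}): connector not available this run."
    return "artifact", None, note


# "Marketing board" is a hypothetical board name.
sample = "Home: trello: Marketing board\n\n# Calendar\n"
print(resolve_home(sample, available={"notion"}))
```

Resolution only reads the text, so a run without the connector cannot erase
the owner's choice for the next one.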

If HubSpot is connected, the staged queue is the system of record for
anything already scheduled, and the calendar covers everything still in
draft.

On every run, open the existing calendar first and show three things before
proposing anything new:

```
Published since last run:   6 posts (Jun 2 – Jun 24)
Still scheduled:            4 posts (through Jul 6)
Gap starting:               Jul 7 — nothing drafted
```

Owners judge this skill on whether the gap is shrinking.
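
A minimal sketch of how those three figures might be computed. It takes the
dates of published posts as a separate list, treats the gap as the day after
the last drafted or scheduled post, and uses made-up dates; `opening_summary`
is a hypothetical name.

```python
from datetime import date, timedelta


def opening_summary(published_dates, rows, last_run, today):
    """Summarize published dates and (date, status) pairs into the three opening figures."""
    published = sorted(d for d in published_dates if last_run < d <= today)
    scheduled = sorted(d for d, s in rows if s == "scheduled" and d >= today)
    # Assumption: a draft counts as coverage, so it pushes the gap later.
    covered = [d for d, s in rows if s in ("scheduled", "draft") and d >= today]
    gap_start = max(covered) + timedelta(days=1) if covered else today
    return {
        "published": len(published),
        "scheduled": len(scheduled),
        "scheduled_through": scheduled[-1] if scheduled else None,
        "gap_start": gap_start,
    }


# Hypothetical dates and rows; the year is arbitrary.
published_dates = [date(2025, 6, 2), date(2025, 6, 24)]
rows = [
    (date(2025, 6, 30), "scheduled"),
    (date(2025, 7, 6), "scheduled"),
]
summary = opening_summary(
    published_dates, rows, date(2025, 6, 1), date(2025, 6, 25)
)
print(summary["gap_start"])  # 2025-07-07
```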

---

## Row format

One row per post. The `Path` column is load-bearing: it decides whether the
row ever touches Canva.

| Date | Channel | Path | Theme | Asset type | Angle | Status |
|---|---|---|---|---|---|---|
| Jul 8 | Instagram feed | Canva (social) | Summer tune-ups | Square post | "before the first 95-degree day" | draft |
| Jul 8 | Facebook | Repurpose of Jul 8 IG | 1200×630 crop | same | reuse | draft |
| Jul 11 | Email | Text-only | Service plan renewal | Email body | "your plan renews Aug 1" | draft |
| Jul 15 | LinkedIn | Canva (social) | Commercial work | Square post | "six buildings, one plan" | scheduled |

Tag every email row `Text-only` before presenting. On a repurposed row, name
the source asset in `Path` so nobody regenerates a design that already exists.
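
One way to check those tags before presenting is sketched here. The helper
names are hypothetical, the parser assumes no cell contains a literal `|`, and
the email row in the sample is mis-tagged on purpose so the check has
something to catch.

```python
def parse_rows(table):
    """Turn a markdown table into a list of dicts keyed by header."""
    def cells(line):
        # Assumption: no cell contains a literal pipe character.
        return [c.strip() for c in line.strip().strip("|").split("|")]

    lines = table.strip().splitlines()
    header = cells(lines[0])
    # lines[1] is the |---| separator row, so data starts at lines[2].
    return [dict(zip(header, cells(line))) for line in lines[2:]]


def needs_new_design(row):
    """Only rows whose Path starts with 'Canva' get a new design."""
    return row["Path"].startswith("Canva")


def tag_problems(rows):
    """List rows whose Path breaks the email or repurpose tagging rule."""
    problems = []
    for row in rows:
        path = row["Path"]
        if row["Channel"] == "Email" and path != "Text-only":
            problems.append(f"{row['Date']}: email row is not Text-only")
        if path.startswith("Repurpose") and not path.startswith("Repurpose of "):
            problems.append(f"{row['Date']}: repurposed row names no source")
    return problems


# Hypothetical sample with fewer columns; the email row is wrong on purpose.
TABLE = """
| Date | Channel | Path | Status |
|---|---|---|---|
| Jul 8 | Instagram feed | Canva (social) | draft |
| Jul 8 | Facebook | Repurpose of Jul 8 IG | draft |
| Jul 11 | Email | Canva (social) | draft |
"""
calendar = parse_rows(TABLE)
print(tag_problems(calendar))  # ['Jul 11: email row is not Text-only']
```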

---

## Cadence

Pick a cadence the owner can actually sustain, then hold it. Three good posts
a week beat fourteen mediocre ones followed by three months of silence, which
is the pattern almost every owner arrives with.

| Business shape | Workable starting cadence |
|---|---|
| Solo owner, no marketing help | 2 posts a week, 1 email a month |
| Owner plus an office manager | 3–4 posts a week, 1 email every two weeks |
| Has someone on marketing | 5 posts a week, weekly email |

Default the horizon to 30 days. Extend to 60 or 90 days only when the owner
has a reason with a date attached: a seasonal push, a launch, a trade show.
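
Cadence and horizon together set how many rows to draft. A rough sketch of the
arithmetic, assuming the low end of the 3–4 range, a 30-day month, and
rounding down; the short keys and the `slots` name are hypothetical.

```python
# (posts per week, days between emails). Keys are hypothetical shorthand.
# Assumptions: low end of "3-4 posts", and "a month" taken as 30 days.
CADENCE = {
    "solo": (2, 30),
    "office_manager": (3, 14),
    "marketer": (5, 7),
}


def slots(shape, days=30, dated_reason=None):
    """Return (posts, emails) to draft for the horizon, rounded down."""
    if days > 30 and not dated_reason:
        raise ValueError("a horizon past 30 days needs a dated reason")
    per_week, email_gap = CADENCE[shape]
    return per_week * days // 7, days // email_gap


print(slots("office_manager"))  # (12, 2)
```

Rounding down errs toward the cadence the owner can sustain.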

Flag conflicts before presenting: two posts on the same day for the same
product, a promotional post landing on a holiday, or a sale post dated after
the sale ends.
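
The three checks might look like the sketch here. The `product`,
`promotional`, `sale_ends`, and `repurposed` fields are assumptions (they are
not columns in the row format), and the holiday set and sample posts are made
up.

```python
from collections import Counter
from dataclasses import dataclass
from datetime import date
from typing import Optional


@dataclass
class Post:
    """Hypothetical fields; only the date maps directly to a calendar column."""
    day: date
    product: str
    promotional: bool = False
    sale_ends: Optional[date] = None
    repurposed: bool = False


def find_conflicts(posts, holidays):
    """Return one message per conflict found."""
    conflicts = []
    # Assumption: a same-day repurpose on another channel is intentional.
    counts = Counter((p.day, p.product) for p in posts if not p.repurposed)
    for (day, product), n in sorted(counts.items()):
        if n > 1:
            conflicts.append(f"{day}: {n} posts for {product}")
    for p in posts:
        if p.promotional and p.day in holidays:
            conflicts.append(f"{p.day}: promotion on a holiday")
        if p.sale_ends is not None and p.day > p.sale_ends:
            conflicts.append(f"{p.day}: sale ended {p.sale_ends}")
    return conflicts


posts = [
    Post(date(2025, 7, 4), "tune-up", promotional=True),
    Post(date(2025, 7, 8), "tune-up"),
    Post(date(2025, 7, 8), "tune-up", repurposed=True),
    Post(date(2025, 7, 15), "filters", sale_ends=date(2025, 7, 14)),
]
found = find_conflicts(posts, holidays={date(2025, 7, 4)})
for message in found:
    print(message)
```

Repurposed rows are left out of the same-day count here because the sample
calendar itself runs an Instagram post and its Facebook crop on the same date.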

---

## Theme mix

A calendar that is all promotion stops working. Aim roughly for:

| Share | Type | Example for an HVAC business |
|---|---|---|
| 40% | Useful — teaches something | "What that rattling noise usually means" |
| 30% | Proof — real work, real customers | Finished install, before and after |
| 20% | Offer — the actual ask | "Tune-up slots for July are open" |
| 10% | People — who the owner is | New tech joining the crew |

The proof rows are the ones owners underuse and the ones that perform. Ask the
owner for job photos, because proof rows depend on them.
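
The shares rarely divide evenly into whole posts. One option, sketched here as
an assumption rather than a rule of the calendar, is largest-remainder
rounding; `allocate` and the 12-post total are hypothetical.

```python
# Target shares in percent, from the theme mix table.
MIX = {"useful": 40, "proof": 30, "offer": 20, "people": 10}


def allocate(total):
    """Split `total` posts across themes with largest-remainder rounding.

    The rounding method is an assumption; the mix is only a rough target.
    """
    counts = {theme: total * share // 100 for theme, share in MIX.items()}
    leftover = total - sum(counts.values())
    # Give the leftover posts to the themes that lost the most to rounding.
    # sorted() is stable, so ties go to the theme listed first in MIX.
    by_remainder = sorted(MIX, key=lambda t: -(total * MIX[t] % 100))
    for theme in by_remainder[:leftover]:
        counts[theme] += 1
    return counts


print(allocate(12))  # {'useful': 5, 'proof': 4, 'offer': 2, 'people': 1}
```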

---

## Repurposing matrix

One approved design feeds several placements. Resize the approved asset rather
than generating a new one: a resize costs a fraction of the quota and keeps the
campaign visually consistent.

| Source asset | Repurposes into | Size | Caption change |
|---|---|---|---|
| Square feed post 1080×1080 | Story / Reels cover | 1080×1920 | Shorter, one line, add a sticker prompt |
| Square feed post | Facebook feed | 1200×630 | Same message, drop hashtags to 2 |
| Square feed post | LinkedIn | 1200×627 | Reframe to the business outcome, no hashtags |
| Square feed post | Newsletter block | 600×400 | Becomes a section header, no CTA of its own |
| Carousel slide 1 | Standalone feed post | 1080×1080 | Self-contained; cannot assume slides 2+ |

What travels: the photo, the brand treatment, the core claim. What does not:
caption length, hashtag count, and the register. LinkedIn copy that reads like
an Instagram caption is the tell that a post was pasted across channels.
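
To see how much of the photo actually travels, this sketch estimates the share
of a square source that survives at each size in the matrix. It assumes the
resize scales the image to fill the target and crops the overflow, which may
differ from what the design tool does; `kept_share` is a hypothetical name.

```python
from fractions import Fraction

SOURCE = (1080, 1080)  # square feed post
# Target sizes from the repurposing matrix.
PLACEMENTS = {
    "Story / Reels cover": (1080, 1920),
    "Facebook feed": (1200, 630),
    "LinkedIn": (1200, 627),
    "Newsletter block": (600, 400),
}


def kept_share(source, target):
    """Share of the source area left after scaling to fill and cropping.

    Assumption: fill-and-crop resize. Only the aspect ratios matter.
    """
    source_ratio = Fraction(*source)
    target_ratio = Fraction(*target)
    return min(source_ratio / target_ratio, target_ratio / source_ratio)


for name, size in PLACEMENTS.items():
    print(name, kept_share(SOURCE, size))
```

Under that assumption the Facebook size keeps 21/40 (52.5%) of the square, so
it is worth checking that the core claim is still visible after each resize.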

---

## Extending the horizon

When the owner asks for "more," extend from the existing themes rather than
inventing a new content strategy. Look at what performed, keep its shape, and
change the subject. If analytics are not connected, ask the owner which posts
they liked; that is a real signal and costs one question.
