# Worked example — Okonkwo Mechanical, July

Ray Okonkwo runs Okonkwo Mechanical, an HVAC company with four techs. Canva
Pro is connected. No Shopify (he is a service business, not retail). HubSpot
is on Starter, so social staging is not available and the CSV path is used.

The voice profile is already built and lives in `../../../../shared/voice-profile.md`:
short sentences, contractions, "the work" not "solutions," never "reach out."

---

## Run 1 — the standing calendar

```
Owner: "We've gone quiet on Facebook. Can you get us posting again?"
```

Open the existing calendar. There isn't one yet, so say so and set a cadence
before drafting anything:

```
Nothing on file yet, so this is the first calendar.

You're a four-tech shop with an office manager, so three posts a week is
realistic and two is comfortable. I'd start at two and add the third once
it's sticking. Sound right?
```

Ray picks two a week for 30 days, Facebook and Instagram. Eight posts, plus
one email for service-plan renewals.

The calendar is presented with the Path column showing which rows need Canva
generation and which don't:

| Date | Channel | Path | Theme | Asset type | Angle |
|---|---|---|---|---|---|
| Jul 8 | Instagram feed | Canva (social) | Useful | Square post | "what that rattling noise means" |
| Jul 8 | Facebook | Repurpose of Jul 8 IG | Useful | 1200×630 image | Same as Jul 8 IG |
| Jul 11 | Email | Text-only | Offer | Email body | "your plan renews Aug 1" |
| Jul 15 | Instagram feed | Canva (social) | Proof | Square post | Kirby Street install, before and after |
| Jul 18 | Instagram feed | Canva (social) | Offer | Square post | "July tune-up slots are open" |
| Jul 22 | Instagram feed | Canva (social) | People | Square post | Marcus joining the crew |
| Jul 25 | Instagram feed | Canva (social) | Useful | Square post | "why the upstairs is always hotter" |
| Jul 29 | Instagram feed | Canva (social) | Proof | Square post | Six-building commercial plan |

Restate the split before moving on:

```
Six rows go through Canva. One row is a repurpose of the Jul 8 design, so
it costs no generation. One row is text-only email. Good to lock this?
```
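
The split can be counted from the Path column instead of by eye. A minimal
sketch, assuming the calendar is held as tuples; the short path labels
(`canva`, `repurpose`, `text`) and `path_split` are hypothetical names, not
part of the skill.

```python
from collections import Counter

# The July calendar as (date, channel, path).
# Assumption: the path labels are hypothetical shorthand for the Path column.
CALENDAR = [
    ("Jul 8", "Instagram", "canva"),
    ("Jul 8", "Facebook", "repurpose"),
    ("Jul 11", "Email", "text"),
    ("Jul 15", "Instagram", "canva"),
    ("Jul 18", "Instagram", "canva"),
    ("Jul 22", "Instagram", "canva"),
    ("Jul 25", "Instagram", "canva"),
    ("Jul 29", "Instagram", "canva"),
]


def path_split(rows):
    """Count calendar rows per production path (hypothetical helper)."""
    return Counter(path for _date, _channel, path in rows)


split = path_split(CALENDAR)
print(split["canva"], split["repurpose"], split["text"])  # 6 1 1
```

Only the `canva` count feeds the generation budget.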

---

## The generation budget

```
Generation budget for this batch:
  Canva rows:          6
  Candidates per row:  3
  Total designs:       18
  API calls (approx):  ~90

Canva's limit is 100 requests a minute. Running one row at a time with a
30-second gap, this takes about 2 minutes. Proceed?
```

Ray accepts the default. Candidates stay locked at 3 per row for the session.
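
The budget arithmetic can be sketched as below. Five calls per design follows
from the figures above (about 90 calls over 18 designs), and
`generation_budget` is a hypothetical name.

```python
def generation_budget(rows, candidates=3, calls_per_design=5):
    """Estimate the cost of a batch (hypothetical helper).

    calls_per_design=5 comes from ~90 calls / 18 designs.
    """
    designs = rows * candidates
    return {
        "designs": designs,
        "api_calls": designs * calls_per_design,
        "calls_per_row": candidates * calls_per_design,
    }


budget = generation_budget(rows=6)
print(budget["designs"], budget["api_calls"])  # 18 90
```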

---

## Slot inventory — where the first problem showed up

The Jul 15 proof post uses a two-image before-and-after template. Ray sent one
photo.

```
The before-and-after template has 2 image slots — Before_Image and
After_Image. You sent me one photo (kirby_after.jpg). How should I fill
Before_Image?

  1. You send me the before photo
  2. Switch to a single-image template for this post
```

He finds the before shot. Both uploads are polled until they succeed, both
asset IDs are recorded, and only then does generation start. Without this
check, the empty Before_Image slot would have rendered the template's stock
landscape, and the post would have looked finished when it wasn't.
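
The slot check and the upload wait can be sketched as two small gates. The
`poll` callable, its `status` and `asset_id` fields, the retry counts, and the
asset ID are all assumptions for illustration; they are not Canva's API.

```python
import time


def unfilled_slots(slots, asset_ids):
    """Return template slots that have no uploaded asset ID yet."""
    return [slot for slot in slots if not asset_ids.get(slot)]


def wait_for_upload(poll, attempts=10, interval=3.0, sleep=time.sleep):
    """Poll an upload until it succeeds and return its asset ID.

    Assumption: poll() is a hypothetical callable returning a dict with
    "status" ("success", "failed", or still pending) and "asset_id".
    """
    for _ in range(attempts):
        job = poll()
        if job["status"] == "success":
            return job["asset_id"]
        if job["status"] == "failed":
            raise RuntimeError("upload failed")
        sleep(interval)  # still pending: wait, then check again
    raise TimeoutError("upload did not finish in time")


slots = ["Before_Image", "After_Image"]
asset_ids = {"After_Image": "asset-after"}  # hypothetical asset ID
print(unfilled_slots(slots, asset_ids))  # ['Before_Image']
```

Generation starts only when `unfilled_slots` returns an empty list; anything
else becomes a question for the owner.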

---

## Generation, row at a time

Row 1 fires three candidates in parallel and exports all three to permanent
PNGs, and each PNG is inspected. Candidate 2 comes back with the template's
default lorem text in the headline, so that one candidate is regenerated, not
the whole row. The three good options are presented as a single carousel, Ray
picks one, and the run pauses 30 seconds before row 2.
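
That loop can be sketched as follows. `generate` (create and export one
candidate), `looks_ok` (the visual check), `choose` (the owner's pick), and the
two-retry cap are hypothetical stand-ins, not real Canva calls.

```python
import time
from concurrent.futures import ThreadPoolExecutor


def generate_row(row, generate, looks_ok, candidates=3, max_retries=2):
    """Generate one row's candidates in parallel, then redo only the bad ones.

    Assumption: generate(row, i) and looks_ok(image) are hypothetical callables;
    max_retries=2 is an illustrative cap.
    """
    with ThreadPoolExecutor(max_workers=candidates) as pool:
        images = list(pool.map(lambda i: generate(row, i), range(candidates)))
    for i in range(candidates):
        retries = 0
        while not looks_ok(images[i]):
            if retries == max_retries:
                raise RuntimeError(f"candidate {i + 1} still fails the check")
            images[i] = generate(row, i)  # this candidate only, not the row
            retries += 1
    return images


def run_batch(rows, generate, looks_ok, choose, gap=30, sleep=time.sleep):
    """Run rows one at a time, pausing between rows, and collect the picks."""
    picks = []
    for n, row in enumerate(rows):
        if n > 0:
            sleep(gap)  # no pause before the first row
        picks.append(choose(generate_row(row, generate, looks_ok)))
    return picks
```

Parallelism stays inside a row, so one bad candidate costs one extra design
rather than three.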

At row 4, Canva returns a rate-limit error. It's the first hit this session,
so the run waits 60 seconds and retries that one candidate. The retry
succeeds. Ray isn't told about a transient spike; it costs a minute and needs
no decision from him.

Had it hit a second time, the run would have stopped and asked:

```
Canva is rate-limiting us. Where things stand:
  Generated:  posts 1-4 (12 designs)
  Remaining:  posts 5-6 (6 designs not yet generated)

  1. Drop to one candidate each for the last two — finishes now
  2. Pause and resume in an hour when quota refills
  3. Stop here and move to captions with what we have
```
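
The one-quiet-retry rule can be sketched as a per-session counter. The class
and exception names are hypothetical, and the sketch assumes the Canva error
has already been translated into `RateLimited` and that calls go through the
guard from a single thread.

```python
import time


class RateLimited(Exception):
    """Hypothetical: raised when Canva returns a rate-limit error."""


class AskOwner(Exception):
    """Hypothetical: stop the run and present the three options."""


class RateLimitGuard:
    """First hit in a session: wait and retry. Second hit: stop and ask."""

    def __init__(self, wait_seconds=60, sleep=time.sleep):
        self.wait_seconds = wait_seconds
        self.sleep = sleep
        self.hits = 0  # counted per session; assumes single-threaded use

    def call(self, request):
        while True:
            try:
                return request()
            except RateLimited as err:
                self.hits += 1
                if self.hits > 1:
                    raise AskOwner("rate-limited twice this session") from err
                self.sleep(self.wait_seconds)  # then retry the same request
```

The counter lives on the session rather than the request, so a second hit on
any later row also stops the run.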

---

## Copy, in Ray's voice

The voice profile is re-read before every caption, not just the first.

Jul 8, Instagram:

```
That rattling when the AC kicks on is usually the blower wheel, not the
compressor. Cheap fix if you catch it. Not cheap if you don't.

If yours is doing it, send us a video — we can usually tell from the sound.

#hvac #okonkwomechanical #homemaintenance
```

Short sentences, contractions, gets to the point in line two. What it does
not say: "reach out," "we're excited," "solutions." Those are on his never-do
list, and they are the first thing he would have flagged.
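
The never-do list is the one part of the voice check that is easy to
automate. A minimal sketch, assuming the list holds only the three phrases
quoted above; `voice_flags` is a hypothetical helper and doesn't replace
reading the draft against the full profile.

```python
import re

# Assumption: only the three phrases quoted above; the real list may be longer.
NEVER_SAY = ["reach out", "we're excited", "solutions"]


def voice_flags(text, banned=NEVER_SAY):
    """Return the banned phrases found in a draft (hypothetical helper)."""
    # Straighten curly apostrophes, lowercase, and collapse line breaks so a
    # phrase wrapped across two lines still matches.
    normalized = " ".join(text.replace("\u2019", "'").lower().split())
    return [p for p in banned if re.search(rf"\b{re.escape(p)}\b", normalized)]


print(voice_flags("Cheap fix if you catch it. Not cheap if you don't."))  # []
```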

Jul 11, email, text only, no Canva anywhere near it:

```
Subject: Your service plan renews Aug 1
Preheader: Nothing to do unless you want to change it

Hi Dana,

Straight answer: your plan renews Aug 1 at the same rate as last year.
Nothing you need to do.

If you've added a unit or want to move to the commercial plan, tell me
before the 25th and I'll adjust it.

Thanks, Ray
```

---

## Staging

HubSpot Starter means no social staging, so the CSV path runs:

```
Your HubSpot plan doesn't include social scheduling, so here's a CSV you can
import into Buffer or Later — same dates, captions, and images:

  content-calendar-july.csv

Two things to know before you import:
  - The Jul 8 Facebook row reuses the Instagram image, cropped to 1200×630
  - Nothing publishes until you import it and hit schedule

The email for Jul 11 is above. Paste it into your email tool when you're
ready — I haven't queued it anywhere.
```
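
The CSV path can be sketched with Python's `csv` module. The column names,
image file names, and `write_calendar_csv` are assumptions; check Buffer's or
Later's own import template for the headers they actually expect.

```python
import csv
import io

# Assumption: hypothetical headers, not a confirmed Buffer or Later format.
FIELDS = ["date", "channel", "caption", "image"]


def write_calendar_csv(rows, out):
    """Write social rows to a file object; email rows stay out of the export."""
    writer = csv.DictWriter(out, fieldnames=FIELDS)
    writer.writeheader()
    for row in rows:
        if row["channel"] != "Email":
            writer.writerow(row)  # csv quotes commas and line breaks in captions


caption = "Cheap fix if you catch it.\nNot cheap if you don't."
rows = [  # image file names are hypothetical
    {"date": "Jul 8", "channel": "Instagram", "caption": caption, "image": "jul8.png"},
    {"date": "Jul 8", "channel": "Facebook", "caption": caption, "image": "jul8_1200x630.png"},
    {"date": "Jul 11", "channel": "Email", "caption": "", "image": ""},
]

buffer = io.StringIO()
write_calendar_csv(rows, buffer)
```

For the real file, pass
`open("content-calendar-july.csv", "w", newline="", encoding="utf-8")` in
place of the in-memory buffer.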

---

## Run 2 — three weeks later

The calendar is opened first, not rebuilt:

```
Since we last talked:
  Published:      6 posts (Jul 8 – Jul 25)
  Still queued:   2 posts (through Jul 29)
  Gap starting:   Jul 30

The Kirby Street before-and-after got the most comments by a distance.
Want me to extend from Jul 30 with more of the proof posts, same two a
week?
```
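
The published count and the gap in a status summary like this can be derived
from the July table. A minimal sketch, assuming a post counts as published once
its date has passed; the year, the Jul 28 check-in date, and `calendar_status`
are hypothetical.

```python
from datetime import date, timedelta

YEAR = 2025  # placeholder: the example gives no year
# The social rows from the July table (Jul 8 runs on both channels).
POSTS = [date(YEAR, 7, day) for day in (8, 8, 15, 18, 22, 25, 29)]


def calendar_status(posts, today):
    """Summarize an existing, non-empty calendar (hypothetical helper).

    Assumption: a post dated before today has been published.
    """
    published = sum(1 for d in posts if d < today)
    return {
        "published": published,
        "gap_starts": max(posts) + timedelta(days=1),  # day after the last post
    }


status = calendar_status(POSTS, today=date(YEAR, 7, 28))
print(status["published"], status["gap_starts"])  # 6 2025-07-30
```

Every number comes from the calendar already on file, and the next batch
extends it from the gap.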

That is the difference between a campaign generator and a content operation.
