# Gotchas

Common failure modes for the social-content-engine skill.

---

## Gotcha: Rebuilding the calendar instead of extending it

**Why it matters:** The calendar is the durable artifact. It is what makes
this a content operation and not a campaign generator. When each run starts
from a blank calendar, the owner re-approves dates they already approved, and
posts scheduled last month quietly get duplicated or dropped.

### ✗ Bad

```
Owner: "Give me another month of posts."
→ Build a fresh 30-day calendar from scratch.
→ Two rows collide with posts already scheduled in HubSpot.
```

### ✓ Good

```
Open the existing calendar first, then report:
  Published since last run: 6 posts (Jun 2 – Jun 24)
  Still scheduled:          4 posts (through Jul 6)
  Gap starting:             Jul 7

"I'll extend from Jul 7. Same cadence, three a week?"
```
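
The report above comes down to two filters and one date calculation. This is
a minimal sketch, assuming a hypothetical `Row` shape with a date and a status
of `"published"` or `"scheduled"`; the real calendar has more columns, and
`summarize` is an illustrative name.

```python
from dataclasses import dataclass
from datetime import date, timedelta


@dataclass
class Row:
    """Hypothetical calendar row (assumed shape, not the skill's schema)."""
    day: date
    status: str  # assumed values: "published" or "scheduled"


def summarize(rows: list[Row], last_run: date, today: date) -> dict:
    """Count existing posts and find the first date that is safe to extend from."""
    published = [r for r in rows if r.status == "published" and r.day > last_run]
    scheduled = [r for r in rows if r.status == "scheduled"]

    # Start after the last occupied date, but never before today.
    last_taken = max((r.day for r in rows), default=None)
    if last_taken is None:
        gap_start = today
    else:
        gap_start = max(today, last_taken + timedelta(days=1))

    return {
        "published": len(published),
        "scheduled": len(scheduled),
        "gap_start": gap_start,
    }


# Illustrative rows only.
calendar = [
    Row(date(2026, 6, 24), "published"),
    Row(date(2026, 7, 6), "scheduled"),
]
summary = summarize(calendar, last_run=date(2026, 6, 1), today=date(2026, 6, 25))
print(summary["gap_start"])  # 2026-07-07
```

Because new rows start at `gap_start`, they cannot land on a date the existing
calendar already holds.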

---

## Gotcha: Writing a caption before reading the voice profile

**Why it matters:** Voice fidelity is the stated adoption barrier for this
skill. Owners do not abandon it because the graphics are wrong; they abandon
it because the caption sounds like a brand account and not like them. The
shared profile exists so a correction made once holds across every skill.

### ✗ Bad

Draft 12 captions in the owner's general industry register, present them, and
rewrite all 12 after the owner says "this doesn't sound like me."

### ✓ Good

Read `../../../shared/voice-profile.md` first. Anchor on the never-dos before
each caption, not just the first. If no profile exists, build one from their
own posts and confirm it before drafting at volume.
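
One way to apply the never-dos to every caption is a literal phrase check.
This is a minimal sketch, assuming the never-dos have already been pulled out
of the profile into a list of strings; `violations` and the sample phrases are
hypothetical.

```python
def violations(caption: str, never_dos: list[str]) -> list[str]:
    """Return every never-do phrase found in the caption, ignoring case."""
    lowered = caption.lower()
    return [phrase for phrase in never_dos if phrase.lower() in lowered]


# Hypothetical phrases; the real list comes from the owner's voice profile.
never_dos = ["elevate", "artisanal"]
captions = ["New candles just landed!", "Elevate your ambiance today."]

# Run the check on each caption, not only the first one.
flagged = {c: violations(c, never_dos) for c in captions if violations(c, never_dos)}
print(flagged)  # {'Elevate your ambiance today.': ['elevate']}
```

A substring match only catches banned wording. Tone still needs a read-through
against the profile.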

---

## Gotcha: Restating a Shopify price from memory

**Why it matters:** A wrong price in a public post cannot be quietly fixed
after a hundred people have seen it. Prices change between sessions, and the
calendar is long-lived, so a number carried over from an earlier run is
routinely stale.

### ✗ Bad

"The mini-split was USD 2,400 last time we posted — I'll use that again."

### ✓ Good

Read `variants[].price` fresh for every post that names a price. If the
connector did not return one, say the price is unavailable and ask the owner.
Only claim "was X, now Y" when `compare_at_price` exists and is higher than
the current price.

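These three rules fit in one small function. This is a minimal sketch,
assuming the connector returns each variant as a dict whose `price` and
`compare_at_price` are decimal strings or missing; `price_line` and the
`currency` parameter are hypothetical. The values are compared as numbers
because, compared as strings, `"900.00"` sorts above `"2400.00"`.

```python
from decimal import Decimal
from typing import Optional


def price_line(variant: dict, currency: str = "USD") -> Optional[str]:
    """Build the price text for a post, or return None so the caller asks the owner."""
    raw_price = variant.get("price")
    if raw_price in (None, ""):
        return None  # never fall back to a remembered price

    price = Decimal(str(raw_price))
    raw_compare = variant.get("compare_at_price")
    if raw_compare not in (None, ""):
        compare = Decimal(str(raw_compare))
        # Claim a markdown only when the old price is numerically higher.
        if compare > price:
            return f"was {currency} {compare:,.2f}, now {currency} {price:,.2f}"

    return f"{currency} {price:,.2f}"


# Illustrative values (assumed response shape).
print(price_line({"price": "2400.00", "compare_at_price": "900.00"}))  # USD 2,400.00
print(price_line({}))  # None
```
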
---

## Gotcha: Generating ANY Canva design for an email row

**Why it matters:** Canva is entirely out of scope for the email path.
Email-template autofill produces placeholder graphics (stock landscapes,
blank rectangles) in service-grid tiles, and variation thumbnails fail to
render in chat. Emails from this skill are text-only, period. Generating
even one Canva email design breaks that rule.

### ✗ Bad

```
Calendar has 6 social rows + 2 email rows.
→ Step 6 generates 6 social designs + 2 email designs.
→ Email designs ship with placeholder service tiles.
```

Every variation is just as forbidden: "I'll generate the email template just
to give you a visual reference," "I found an email template that might work,
want to preview it?" or "Here's a Canva design for the Jun 5 email…"

### ✓ Good

```
Step 2: Calendar built with Path column.
  - 6 rows tagged Canva (social)
  - 2 rows tagged Text-only (no Canva)
Step 6: Generates exactly 6 Canva designs. Email rows are not passed
        to any Canva endpoint.
Step 8: Drafts 6 social captions + 2 full emails (subject + preheader +
        body) as plain text.
Step 9: Stages 6 social posts. Surfaces 2 emails inline for the owner
        to copy into their email tool.
```

If the owner explicitly asks for a Canva email design ("can you make me
a Canva version of the Jun 5 email?"), redirect: "This skill keeps emails
as text-only because the Canva email path produces placeholder graphics.
If you want a Canva-designed email, build it directly in Canva and I can
help you write the copy here."
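
The Path column can enforce the rule if rows are split on it before any Canva
call. This is a minimal sketch, assuming rows are dicts with a hypothetical
`path` key holding the two tags from the Step 2 example; `split_by_path` is an
illustrative name.

```python
CANVA = "Canva (social)"
TEXT_ONLY = "Text-only (no Canva)"


def split_by_path(rows: list[dict]) -> tuple[list[dict], list[dict]]:
    """Return (canva_rows, text_only_rows); reject rows with any other tag."""
    canva_rows, text_rows = [], []
    for row in rows:
        path = row.get("path")  # assumed key for the calendar's Path column
        if path == CANVA:
            canva_rows.append(row)
        elif path == TEXT_ONLY:
            text_rows.append(row)
        else:
            # An untagged row must not reach Canva by default.
            raise ValueError(f"row has no valid Path tag: {row!r}")
    return canva_rows, text_rows


rows = [{"path": CANVA} for _ in range(6)] + [{"path": TEXT_ONLY} for _ in range(2)]
canva_rows, text_rows = split_by_path(rows)
print(len(canva_rows), len(text_rows))  # 6 2
```

Only `canva_rows` gets passed to design generation, so an email row has no
route to a Canva endpoint.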

---

## Gotcha: Generating without a budget plan

**Why it matters:** Canva caps API usage at 100 requests/minute per token,
and each design costs ~5 calls (autofill + export + polling). A 10-row
campaign with 4 candidates per row generates 40 designs and ~200 API
calls — and the math gets worse with parallelism. Without a pre-flight
budget, the owner hits quota mid-campaign with no clear recovery path
and four already-generated posts sitting unused.

### ✗ Bad

```
Calendar approved → immediately fire 4 candidates × 8 rows in parallel
→ ~160 API calls in 90 seconds → RATE_LIMIT_EXCEEDED on post 5 → loop
on retry → owner blocked.
```

### ✓ Good

```
Step 4: "8 Canva rows × 3 candidates = 24 designs, ~120 API calls.
Proceed at default 3 candidates per row?"

Step 6: row 1's 3 candidates fire in parallel → 30s pause → row 2 →
30s pause → row 3 → … finishes at ~12 designs/minute, well under the
quota.

If quota does hit anyway: stop, surface progress, ask the owner
whether to drop to single candidates, pause an hour, or move to
captions with what's done.
```
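
The pre-flight arithmetic can be sketched as follows, using the ~5 calls per
design and 100 requests/minute figures above. It assumes, pessimistically,
that each row's calls all land at the moment the row fires; `plan_budget` and
its parameters are hypothetical.

```python
CALLS_PER_DESIGN = 5   # approximate: autofill + export + polling
LIMIT_PER_MINUTE = 100


def plan_budget(rows: int, candidates: int, pause_s: int) -> dict:
    """Estimate total cost and whether the worst 60-second window fits the cap."""
    designs = rows * candidates

    # Most rows that can start inside one 60-second window.
    if pause_s == 0:
        rows_in_window = rows
    else:
        rows_in_window = min(rows, 60 // pause_s + 1)

    peak_calls = rows_in_window * candidates * CALLS_PER_DESIGN
    return {
        "designs": designs,
        "calls": designs * CALLS_PER_DESIGN,
        "fits": peak_calls <= LIMIT_PER_MINUTE,
    }


print(plan_budget(8, 4, pause_s=0))   # {'designs': 32, 'calls': 160, 'fits': False}
print(plan_budget(8, 3, pause_s=30))  # {'designs': 24, 'calls': 120, 'fits': True}
```

The total can exceed 100 calls and still fit, because the cap applies per
minute and the pauses spread the calls out.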

---

## Gotcha: Skipping Checkpoint 1 (calendar approval) before generating assets

**Why it matters:** Generating 10+ Canva designs costs API calls, time, and
owner attention. If the calendar has the wrong dates or channels, or the
owner changes their mind about a theme, all that work is discarded. The
calendar checkpoint is the cheapest place to catch misalignment.

### ✗ Bad

Receive the brief → immediately start calling `POST /autofills` for all 12
posts → present designs before the owner has agreed on the schedule.

Owner: "Oh wait, I didn't want any posts the week of the 15th, I'm traveling."

### ✓ Good

Present the calendar table first. Wait for an explicit "looks good" before
making a single Canva API call.

---

## Gotcha: Template has more image slots than the brief provides photos for

**Why it matters:** Multi-image social templates (Instagram carousels,
product grids) can have 3+ image slots. When the brief gives you 1 photo
and the template demands 3, the unfilled slots silently render Canva's
stock landscape graphic — generic clouds and green hills where product
photos should be. The design looks "complete" until the owner opens it.

(Note: email rows skip Canva entirely in this skill — see SKILL.md Step 2.
This gotcha applies only to social templates with multiple image slots.)

### ✗ Bad

Build manifest with one row per design ("Carousel — needs Hero_Image").
Upload the one photo. Generate. Carousel ships with slide 1 populated
and slides 2-3 both showing identical generic landscapes.

### ✓ Good

Build manifest slot-by-slot. Surface the gap explicitly:

```
The "3-product carousel" template has 3 image slots. The brief gave me
1 photo. How should I fill the other 2?

1. Reuse the same photo across all 3 slots
2. I'll send you 2 more photos
3. Pick a single-image template
```

Wait for the owner's choice before generating. Don't let placeholder
graphics ship.
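
A slot-by-slot manifest makes the gap countable. This is a minimal sketch,
assuming the template's image slot names are already known; the slot names,
file name, and both helpers are hypothetical.

```python
def build_manifest(design: str, image_slots: list[str], photos: list[str]) -> list[dict]:
    """One manifest row per image slot; slots without a photo get None."""
    return [
        {"design": design, "slot": slot, "photo": photos[i] if i < len(photos) else None}
        for i, slot in enumerate(image_slots)
    ]


def unfilled_slots(manifest: list[dict]) -> list[str]:
    """Slots that would render a placeholder if generation ran now."""
    return [row["slot"] for row in manifest if row["photo"] is None]


# Hypothetical slot names and photo file.
manifest = build_manifest(
    "3-product carousel", ["Slide_1", "Slide_2", "Slide_3"], ["hero.jpg"]
)
print(unfilled_slots(manifest))  # ['Slide_2', 'Slide_3']
```

A non-empty result is the cue to stop and offer the owner the three options.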

---

## Gotcha: Trusting `status: success` without exporting and visually verifying

**Why it matters:** A successful autofill job means Canva accepted the
request and produced a design — not that the design contains the right
images. If an `asset_id` was empty, stale, or wrong-typed, the job still
returns `status: success` and the design renders with default placeholder
graphics. The only way to know is to look at the rendered output.

### ✗ Bad

```
Job status: success ✓
result.design.id: present ✓
→ Present to owner
```

Result: owner opens the carousel and sees stock landscape graphics in 3 of
4 designs.

### ✓ Good

After the job succeeds, export each design to a PNG via `POST /exports` (or
the `export-design` MCP tool). Look at each PNG and confirm it contains the
real assets: no default Canva landscape, no gray rectangles, no lorem-ipsum
text. Present to the owner only after visual verification passes.

---

## Gotcha: One design in a batch fails to render

**Why it matters:** When 1 of 4 designs in a batch fails (job error, expired
preview URL, placeholder rendered) and you present the partial carousel
anyway, the owner sees three real designs and one "Show Image" gray
rectangle. They lose trust in the whole carousel, even though the other
three designs are fine.

### ✗ Bad

```
Week 1 designs are ready:
[Option A — real preview]
[Option B — real preview]
[Option C — real preview]
[Option D — Show Image placeholder]
Which one should I use?
```

### ✓ Good

When you detect the broken design during Step 6 verification, regenerate just
that one design with the correct asset_id. Re-export, re-verify. Only
present once all four designs in the batch have permanent, verified
previews. If the second attempt also fails, ask the owner whether to skip,
swap template, or try a different photo.
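
The retry-once rule can be sketched as below. `repair_batch` is hypothetical,
and `regenerate` stands in for an assumed helper that regenerates, re-exports,
and re-verifies one design, returning `True` when it passes.

```python
from typing import Callable


def repair_batch(
    verified: dict[str, bool], regenerate: Callable[[str], bool]
) -> list[str]:
    """Retry each broken design once; return the ones that still fail."""
    still_broken = []
    for name, ok in verified.items():
        if ok:
            continue  # leave verified designs untouched
        if not regenerate(name):  # assumed: regenerate + export + verify
            still_broken.append(name)
    return still_broken


batch = {"A": True, "B": True, "C": True, "D": False}
print(repair_batch(batch, regenerate=lambda name: True))   # []
print(repair_batch(batch, regenerate=lambda name: False))  # ['D']
```

An empty list means the batch is ready to present. Anything else goes to the
owner as a skip, swap, or new-photo decision.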

---

## Gotcha: Generating assets without confirming all autofill fields have values

**Why it matters:** Canva autofill silently renders empty placeholders when a
field value is missing or the referenced `asset_id` doesn't exist. The result
is a professional-looking template with blank white rectangles where the
product photo and headline should be.

### ✗ Bad

Build calendar → immediately fire all `POST /autofills` in parallel → half
the designs come back with empty image placeholders because product photos
weren't uploaded first.

### ✓ Good

Build calendar → inventory every autofill field slot-by-slot → upload missing
product images → confirm all field values with owner → then generate designs
in parallel, with every field pre-populated.
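
The inventory step can run as a local check before any autofill request. This
is a minimal sketch, assuming each template field is known to be `"text"` or
`"image"` and that uploaded asset IDs are tracked in a set; the field names,
IDs, and `missing_fields` are hypothetical.

```python
def missing_fields(
    fields: dict[str, str], values: dict[str, str], confirmed_assets: set[str]
) -> list[str]:
    """Return fields that would render blank or as a placeholder."""
    missing = []
    for name, kind in fields.items():  # kind: assumed "text" or "image"
        value = values.get(name, "").strip()
        if not value:
            missing.append(name)
        elif kind == "image" and value not in confirmed_assets:
            # A path, URL, or unknown ID is not a confirmed upload.
            missing.append(name)
    return missing


# Hypothetical template fields and values.
fields = {"Headline": "text", "Hero_Image": "image"}
values = {"Headline": "Summer sale", "Hero_Image": "photos/hero.jpg"}
print(missing_fields(fields, values, confirmed_assets={"asset-123"}))  # ['Hero_Image']
```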

---

## Gotcha: Passing invalid values to image autofill fields

**Why it matters:** When an autofill image field receives an empty string, a
file path, a URL, or a stale/invalid `asset_id`, Canva does not error — it
silently renders the template's default placeholder graphic (e.g., a generic
landscape with clouds and hills). The design looks "finished" but the hero
image is stock art, not the owner's product photo.

### ✗ Bad

Upload product photo → don't wait for the upload job to complete → pass the
`job_id` (not the `asset.id`) into the autofill data → design renders with
a placeholder landscape instead of the product photo.

### ✓ Good

Upload product photo via `POST /v1/asset-uploads` → poll
`GET /v1/asset-uploads/{job_id}` until `status == "success"` → extract
`asset.id` from the response → pass that exact ID into the autofill image
field. Verify every image field has a confirmed `asset.id` before calling
`POST /autofills`.
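
The polling step can be sketched as follows. `get_job` is a hypothetical
wrapper around `GET /v1/asset-uploads/{job_id}` that returns the job as a
dict; the interval and the poll limit are this example's own values.

```python
import time
from typing import Callable


def wait_for_asset_id(
    job_id: str,
    get_job: Callable[[str], dict],  # hypothetical HTTP wrapper
    interval_s: float = 2.0,         # example interval
    max_polls: int = 30,             # example limit
) -> str:
    """Poll an upload job and return asset.id, never the job_id."""
    for _ in range(max_polls):
        job = get_job(job_id)
        if job["status"] == "success":
            return job["asset"]["id"]
        time.sleep(interval_s)
    raise TimeoutError(f"upload job {job_id} did not finish")


# Canned responses stand in for the API.
responses = iter([
    {"status": "..."},  # any status other than "success"
    {"status": "success", "asset": {"id": "asset-123"}},
])
asset_id = wait_for_asset_id("job-1", lambda _: next(responses), interval_s=0)
print(asset_id)  # asset-123
```

Each poll counts against the rate limit, so a bounded loop with a pause is
safer than a tight retry.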

---

## Gotcha: Embedding Canva CDN thumbnail URLs in markdown

**Why it matters:** Canva's autofill response returns short-lived,
authenticated CDN URLs from `design.canva.ai`. These expire within minutes.
If Claude embeds them as markdown images (`![](design.canva.ai/...)`), they
render as broken "Show Image" placeholders by the time the message is shown.

### ✗ Bad

Generate 8 designs → manually embed each CDN thumbnail URL in the response
as `![Hero 1](https://design.canva.ai/xxx)` → all images show as broken
gray placeholders because the URLs expired before render.

### ✓ Good

Either let the native Cowork carousel render the tool result automatically,
or export each design via `POST /exports` and embed the **permanent** export
URL. As a final fallback, link to the design's permanent edit URL
(`https://www.canva.com/d/{design_id}`). Never re-embed `design.canva.ai`
URLs.
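
A last check on the drafted message can catch a thumbnail URL before it ships.
This is a minimal sketch, assuming inline `![alt](url)` image syntax only
(reference-style images are not covered); `expiring_embeds` is a hypothetical
name.

```python
import re
from urllib.parse import urlparse

# Captures the URL of an inline markdown image: ![alt](url)
IMAGE_URL = re.compile(r"!\[[^\]]*\]\(([^)\s]+)")


def expiring_embeds(markdown: str) -> list[str]:
    """Return embedded image URLs hosted on design.canva.ai."""
    found = []
    for url in IMAGE_URL.findall(markdown):
        # Add a scheme when missing so urlparse can extract the host.
        full = url if "://" in url else f"https://{url}"
        if urlparse(full).hostname == "design.canva.ai":
            found.append(url)
    return found


draft = "![Hero 1](https://design.canva.ai/xxx)"
print(expiring_embeds(draft))  # ['https://design.canva.ai/xxx']
```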

---

## Gotcha: Listing designs one-by-one as individual image blocks

**Why it matters:** When Claude lists each design as a separate block
("Hero 1 / [image] / Hero 2 / [image]"), the images render as broken
gray "Show Image" placeholders. Presenting all designs together in a
single grouped batch triggers Cowork's side-by-side carousel, which
renders correctly.

### ✗ Bad

```
Hero 1 — Multi-property portfolio
[Show Image]
View in Canva: https://canva.com/d/xxx

Hero 2 — Coastal market case study
[Show Image]
View in Canva: https://canva.com/d/yyy
```

### ✓ Good

Present all designs in one grouped response so they render as a
side-by-side carousel. Below the carousel, add a single prompt:

```
Here are 4 hero designs for Week 1. Scroll through the carousel
above and let me know which one to keep.
```

---

## Gotcha: Generating designs sequentially instead of in parallel

**Why it matters:** Generating designs one at a time means the owner waits
through N round trips instead of one. Fire all generation requests within a
batch at once, and present the options after all jobs complete.

### ✗ Bad

Generate design 1 → wait → show it → generate design 2 → wait → show it →
… × 8 designs. Owner watches a slow drip for 10 minutes.

### ✓ Good

Fire all designs in the current batch at once → poll all jobs concurrently →
once all complete, export each → verify visually → then present.
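
The flow above can be sketched with a thread pool. `generate`, `export`, and
`verify` are hypothetical helpers: `generate` is assumed to start one job and
block until it finishes, so running it in threads also polls concurrently.

```python
from concurrent.futures import ThreadPoolExecutor
from typing import Callable


def run_batch(
    specs: list[str],
    generate: Callable[[str], str],  # assumed: spec -> design ID (fires and polls)
    export: Callable[[str], str],    # assumed: design ID -> PNG location
    verify: Callable[[str], bool],   # assumed: visual check result
) -> list[tuple[str, bool]]:
    """Generate one batch concurrently, then export and verify every design."""
    with ThreadPoolExecutor(max_workers=max(1, len(specs))) as pool:
        # list() waits for every job before exports begin; order is preserved.
        design_ids = list(pool.map(generate, specs))
        pngs = list(pool.map(export, design_ids))
    return [(png, verify(png)) for png in pngs]


results = run_batch(
    ["a", "b", "c"],
    generate=lambda spec: f"design-{spec}",
    export=lambda design_id: f"{design_id}.png",
    verify=lambda png: True,
)
print(results[0])  # ('design-a.png', True)
```

Call it once per batch, not once for the whole calendar, so the pauses between
batches keep the run inside the rate limit.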

---

## Gotcha: Auto-selecting a brand template for Pro/Teams users

**Why it matters:** Pro/Teams users have no brand-template API access. If
Claude guesses a template by name and generates with the wrong one, the owner
gets designs in the wrong colors/fonts and has to redo the work in Canva
manually.

### ✗ Bad

```
Found template "Square Post - Blue". Using this for all feed posts.
```

…followed by 8 designs in blue when the brand is green.

### ✓ Good

```
I found 3 templates in your Canva library that could work for feed posts:
1. Square Post - Blue  (last edited March 2026)
2. Summer Promo - Green  (last edited April 2026)
3. Product Feature Card  (last edited Jan 2026)

Which one should I use?
```

---

## Gotcha: Caption voice drift across a long calendar

**Why it matters:** When drafting 12–20 captions in one pass, the tone tends
to drift — early captions follow the brief's voice markers, later ones slip
into generic marketing copy. Owners notice immediately.

### ✗ Bad

Post 1: "Our handmade candles are the perfect summer gift 🌿" (matches brief: "warm, conversational")  
Post 10: "Elevate your ambiance with our artisanal fragrance collection." (corporate drift)

### ✓ Good

Before drafting, anchor on 2–3 voice markers from the brief (e.g., "casual,
friendly, uses light humor"). Re-read the first draft caption before writing
each new one. If the owner flags a voice mismatch on any caption, re-read that
caption and treat it as the recalibration point for the remaining drafts.

---

## Gotcha: Staging HubSpot posts without verifying `scheduledAt` is in the future

**Why it matters:** HubSpot returns a validation error for any post whose
`scheduledAt` is in the past. If the calendar was built earlier and the owner
is only now staging, some dates may have passed.

### ✗ Bad

Build calendar on April 1st for June posts → owner approves May 15th → try to
stage without checking → post for "April 30th 10:00 AM" returns 400.

### ✓ Good

Before calling `POST /social/posts`, compare each `scheduledAt` against the
current UTC time. If any post date has passed, surface it: "The post scheduled
for April 30th has already passed. Should I skip it, or reschedule it to next
week?"
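
The comparison can be sketched as below. It assumes `scheduledAt` is an ISO
8601 string with a UTC offset, which should be checked against the format the
connector actually uses; `past_due` is a hypothetical name.

```python
from datetime import datetime, timezone


def past_due(posts: list[dict], now: datetime) -> list[dict]:
    """Return posts whose scheduledAt is not in the future."""
    stale = []
    for post in posts:
        # Assumed ISO 8601; rewrite "Z" for Python versions before 3.11.
        when = datetime.fromisoformat(post["scheduledAt"].replace("Z", "+00:00"))
        if when.tzinfo is None:
            raise ValueError(f"scheduledAt has no time zone: {post['scheduledAt']}")
        if when <= now:
            stale.append(post)
    return stale


posts = [
    {"scheduledAt": "2026-04-30T10:00:00Z"},
    {"scheduledAt": "2026-06-02T10:00:00Z"},
]
# A live run would pass datetime.now(timezone.utc).
staging_time = datetime(2026, 5, 15, tzinfo=timezone.utc)
print(past_due(posts, staging_time))  # [{'scheduledAt': '2026-04-30T10:00:00Z'}]
```

Rejecting timestamps without an offset avoids guessing whether a time was
meant as local or UTC.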
