# Publishing and staging

Two paths, in order of preference. On either path the post is **staged,
never published**: the owner controls go-live and can still cancel or edit it.

| Path | When | What the owner gets |
|---|---|---|
| HubSpot social | Marketing Hub Professional or higher | A scheduled post in the HubSpot campaign queue |
| Scheduling CSV | No HubSpot, or a non-Professional HubSpot plan | A CSV to import into Buffer, Later, or their tool |

---

## Before staging anything

1. **Every scheduled time must be in the future.** Calendars built weeks ago
   go stale quietly. Compare each time against now and surface any that have
   passed: "The Jul 8 post date has already passed. Skip it or move it?"
2. **Every asset URL must be a permanent export URL,** not an autofill
   response thumbnail. Thumbnail URLs expire in minutes and attach as broken
   images.
3. **The caption must be the approved one,** not a later edit that skipped
   Checkpoint 3.
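
The three checks can be sketched as one function that runs per calendar row.
This is a minimal sketch: `Row`, its fields, and the `asset_source` values are
hypothetical, and it assumes the origin of each asset URL was recorded when
the URL was obtained.

```python
from dataclasses import dataclass
from datetime import datetime, timezone


@dataclass
class Row:
    """Hypothetical shape for one calendar row."""
    scheduled_at: datetime  # must be timezone-aware
    asset_source: str       # assumed values: "export" or "autofill_thumbnail"
    caption: str            # text about to be staged
    approved_caption: str   # text approved at Checkpoint 3


def preflight(row: Row, now: datetime) -> list[str]:
    """Return every problem found; an empty list means the row can be staged."""
    problems = []
    if row.scheduled_at <= now:
        day = f"{row.scheduled_at:%b} {row.scheduled_at.day}"
        problems.append(f"The {day} post date has already passed. Skip it or move it?")
    if row.asset_source != "export":
        problems.append("Asset is not a permanent export URL.")
    if row.caption != row.approved_caption:
        problems.append("Caption differs from the one approved at Checkpoint 3.")
    return problems


stale = Row(datetime(2026, 7, 8, 17, tzinfo=timezone.utc), "export", "Hi", "Hi")
print(preflight(stale, now=datetime(2026, 7, 10, tzinfo=timezone.utc)))
# ['The Jul 8 post date has already passed. Skip it or move it?']
```

Collecting all problems, rather than stopping at the first, lets the owner
resolve a row in one pass.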

---

## HubSpot social staging

Requires: **HubSpot Marketing Hub Professional** (or higher).  
Base URL: `https://api.hubapi.com`  
Auth: Bearer token (OAuth 2.0 or private app token).
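
A minimal sketch of how the base URL and bearer token combine into a request,
assuming JSON request bodies. `build_request` and the token value are
hypothetical, and the sketch builds the request without sending it.

```python
import json
from typing import Optional
from urllib.request import Request

BASE_URL = "https://api.hubapi.com"


def build_request(method: str, path: str, token: str,
                  payload: Optional[dict] = None) -> Request:
    """Hypothetical helper: build an authenticated request, do not send it."""
    headers = {"Authorization": f"Bearer {token}"}
    data = None
    if payload is not None:
        # Assumption: write endpoints accept a UTF-8 JSON body.
        data = json.dumps(payload).encode("utf-8")
        headers["Content-Type"] = "application/json"
    return Request(BASE_URL + path, data=data, headers=headers, method=method)


req = build_request("GET", "/marketing/v3/social/channels", "example-token")
print(req.get_method(), req.full_url)
# GET https://api.hubapi.com/marketing/v3/social/channels
```

Passing the result to `urllib.request.urlopen` sends it; error statuses such
as 403 are raised as `urllib.error.HTTPError`.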

---

## Tier check

If you're unsure whether the user has Marketing Hub Professional:

```
GET /crm/v3/objects/companies?limit=1
```

Check the `subscriptionType` on the account. If the API returns a 403 on
social endpoints, tell the user: "HubSpot campaign staging requires Marketing
Hub Professional. Your current plan doesn't include it. I can export a
scheduling CSV instead — would that work?"
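
The decision can be sketched as a mapping from the social endpoint's status
code to a path. `choose_path` and its return labels are hypothetical, and
treating every status other than 2xx or 403 as an error is an assumption of
this sketch.

```python
from typing import Optional


def choose_path(hubspot_connected: bool, social_status: Optional[int]) -> str:
    """Hypothetical helper: pick the staging path from a social endpoint status."""
    if not hubspot_connected:
        return "csv"
    if social_status == 403:
        return "offer_csv"  # explain the plan limit and ask before exporting
    if social_status is not None and 200 <= social_status < 300:
        return "hubspot"
    # Assumption: anything else (for example 401 or 500) is not a plan limit.
    raise RuntimeError(f"Unexpected HubSpot status: {social_status}")


print(choose_path(True, 403))  # offer_csv
```

Keeping other statuses separate avoids telling the owner their plan is too low
when the real problem is an invalid token or an outage.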

---

## Create a campaign

```
POST /marketing/v3/campaigns
{
  "name": "Summer Sale 2026 — Social",
  "startDate": "2026-06-01",
  "endDate":   "2026-06-30",
  "currencyCode": "<Currency from the Business context block, e.g. AUD>",
  "utm": {
    "source": "social",
    "medium": "owned",
    "campaign": "summer-sale-2026"
  }
}
```

Response: `{ "id": "<campaign_id>", ... }`. Save `id`; it is the `campaignId`
for every social post in this campaign.
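
A minimal sketch that assembles the campaign body. `campaign_payload` is
hypothetical, and deriving `name` and `utm.campaign` from one title is an
assumption inferred from the example request.

```python
import re
from datetime import date


def campaign_payload(title: str, start: date, end: date, currency: str) -> dict:
    """Hypothetical helper: build the body for POST /marketing/v3/campaigns."""
    if end < start:
        raise ValueError("endDate is before startDate")
    # Assumption: the UTM campaign is the lowercased title joined by hyphens.
    slug = re.sub(r"[^a-z0-9]+", "-", title.lower()).strip("-")
    return {
        "name": f"{title} \u2014 Social",  # same naming pattern as the example
        "startDate": start.isoformat(),
        "endDate": end.isoformat(),
        "currencyCode": currency,  # from the Business context block
        "utm": {"source": "social", "medium": "owned", "campaign": slug},
    }


body = campaign_payload("Summer Sale 2026", date(2026, 6, 1), date(2026, 6, 30), "AUD")
print(body["utm"]["campaign"])  # summer-sale-2026
```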

---

## Create a social post

One call per calendar row. Stage as `SCHEDULED`, never `PUBLISHED`.

```
POST /marketing/v3/social/posts
{
  "campaignId": "<campaign_id>",
  "channelId":  "<hubspot_channel_id>",
  "content": {
    "body": "<approved caption text>"
  },
  "scheduledAt": "2026-06-03T10:00:00Z",
  "attachments": [
    {
      "url": "<canva_export_png_url>"
    }
  ],
  "status": "SCHEDULED"
}
```

**`channelId`** is the HubSpot Social account ID, not the platform name.
Retrieve the connected accounts:
```
GET /marketing/v3/social/channels
```
Match by `type` (`INSTAGRAM`, `FACEBOOK`, `TWITTER`, `LINKEDIN`) and use the `id` field.
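
A minimal sketch of that lookup, assuming the response has been parsed into a
list of objects with `id` and `type`. `channel_id_for` and the sample IDs are
hypothetical.

```python
def channel_id_for(channels: list[dict], platform: str) -> str:
    """Hypothetical helper: return the id of the one account on this platform."""
    wanted = platform.upper()  # "Instagram" in the calendar becomes "INSTAGRAM"
    matches = [c["id"] for c in channels if c["type"] == wanted]
    if not matches:
        raise LookupError(f"No {wanted} account is connected")
    if len(matches) > 1:
        # Assumption: ask the owner instead of guessing which account to use.
        raise LookupError(f"Several {wanted} accounts are connected: {matches}")
    return matches[0]


# Hypothetical sample data, not a real API response.
channels = [{"id": "101", "type": "INSTAGRAM"}, {"id": "202", "type": "LINKEDIN"}]
print(channel_id_for(channels, "Instagram"))  # 101
```

Failing on duplicates matters when an owner has two accounts on one platform,
because `type` alone cannot tell them apart.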

**`scheduledAt`** must be in the future at the time of the API call. Default
to noon in the owner's timezone unless they specify otherwise. A trailing `Z`
means UTC, so convert the local time first or send its explicit offset.
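
A minimal sketch of turning a calendar date into a `scheduledAt` value.
`scheduled_at` is hypothetical, and the owner being on CDT (UTC-5) is an
assumption for the example.

```python
from datetime import date, datetime, time, timedelta, timezone, tzinfo


def scheduled_at(day: date, owner_tz: tzinfo, now: datetime,
                 at: time = time(12, 0)) -> str:
    """Hypothetical helper: local noon by default, returned as a UTC timestamp."""
    local = datetime.combine(day, at, tzinfo=owner_tz)
    if local <= now:
        raise ValueError(f"{local.isoformat()} is not in the future")
    return local.astimezone(timezone.utc).strftime("%Y-%m-%dT%H:%M:%SZ")


cdt = timezone(timedelta(hours=-5))  # assumed owner offset for this example
now = datetime(2026, 6, 1, tzinfo=timezone.utc)
print(scheduled_at(date(2026, 6, 3), cdt, now))  # 2026-06-03T17:00:00Z
```

For a calendar that spans a daylight saving change, pass a
`zoneinfo.ZoneInfo` such as `ZoneInfo("America/Chicago")` instead of a fixed
offset so each date gets the right one.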

---

## Verify the scheduled queue

After staging all posts:

```
GET /marketing/v3/social/posts?status=SCHEDULED&campaignId=<campaign_id>
```

Show the results in a table: date, channel, first 60 characters of the
caption, status.
Provide the direct HubSpot campaign URL:
`https://app.hubspot.com/content/{portalId}/social/campaigns/{campaign_id}`
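
A minimal sketch of the queue table, for posts written with the
fields of the create request and a UTC `scheduledAt`. `queue_table`,
`channel_types`, and the sample post are hypothetical.

```python
def queue_table(posts: list[dict], channel_types: dict[str, str]) -> str:
    """Hypothetical helper: render scheduled posts as a markdown table."""
    lines = ["| Date | Channel | Caption | Status |", "|---|---|---|---|"]
    # Sorting the strings is chronological only if all of them are in UTC.
    for post in sorted(posts, key=lambda p: p["scheduledAt"]):
        # Truncate first, then neutralize characters that would break a row.
        preview = post["content"]["body"][:60].replace("\n", " ").replace("|", "\\|")
        day = post["scheduledAt"][:10]  # the UTC date
        channel = channel_types[post["channelId"]]
        lines.append(f"| {day} | {channel} | {preview} | {post['status']} |")
    return "\n".join(lines)


# Hypothetical sample data, not a real API response.
posts = [{
    "channelId": "101",
    "content": {"body": "Summer Sale: 30% off candles"},
    "scheduledAt": "2026-06-03T17:00:00Z",
    "status": "SCHEDULED",
}]
print(queue_table(posts, {"101": "INSTAGRAM"}))
```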

Tell the user: "Posts are scheduled and will publish automatically. You can
cancel or edit any post in HubSpot before the send time."

---

## CSV fallback (no HubSpot, or a non-Professional plan)

When HubSpot staging is not available, export a CSV the user can import into
Buffer, Later, or their scheduler of choice.

Column headers:
```
Date,Time,Channel,Caption,ImageURL,Status
```

Example row:
```
2026-06-03,10:00 AM CDT,Instagram,"Summer Sale: 30% off candles ☀️ ...",https://canva.com/export/...,Scheduled
```
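
Captions often contain commas, quotes, and line breaks, so a CSV library is
safer than joining strings. A minimal sketch using these headers;
`write_schedule`, the row keys, and the image URL are hypothetical, and each
scheduler may expect its own column names or time format on import.

```python
import csv
import io
from datetime import datetime, timedelta, timezone
from typing import TextIO

HEADERS = ["Date", "Time", "Channel", "Caption", "ImageURL", "Status"]


def write_schedule(out: TextIO, rows: list[dict]) -> None:
    """Hypothetical helper: write one CSV record per calendar row."""
    writer = csv.writer(out)  # quotes any field containing a comma, quote, or newline
    writer.writerow(HEADERS)
    for row in rows:
        when = row["when"]  # timezone-aware, in the owner's local time
        writer.writerow([
            when.strftime("%Y-%m-%d"),
            when.strftime("%I:%M %p %Z"),
            row["channel"],
            row["caption"],
            row["image_url"],
            "Scheduled",
        ])


buffer = io.StringIO()
write_schedule(buffer, [{
    "when": datetime(2026, 6, 3, 10, tzinfo=timezone(timedelta(hours=-5), "CDT")),
    "channel": "Instagram",
    "caption": "Candles, soaps, and more",
    "image_url": "https://example.com/post.png",  # hypothetical URL
}])
print(buffer.getvalue())
```

When writing to disk, open the file with `newline=""` and `encoding="utf-8"`
so line breaks and emoji in captions survive.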

Tell the user: "I've prepared a scheduling CSV since your HubSpot plan doesn't
include social staging. You can import this into Buffer or Later. [file path]"

---

## Field reference

| Field | Type | Notes |
|-------|------|-------|
| `campaignId` | string | UUID from campaign creation |
| `channelId` | string | From `GET /marketing/v3/social/channels` |
| `content.body` | string | Caption text; max 2,000 chars |
| `scheduledAt` | ISO 8601 | Must be in the future; include the timezone offset (`Z` for UTC) |
| `attachments[].url` | string | Public, permanent URL (a Canva export URL, not an autofill thumbnail) |
| `status` | enum | Always `"SCHEDULED"` — never `"PUBLISHED"` |
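
The table's rules can be enforced while building the post body. A minimal
sketch: `build_post` and the sample values are hypothetical.

```python
from datetime import datetime, timedelta, timezone

MAX_CAPTION = 2000


def build_post(campaign_id: str, channel_id: str, caption: str,
               when: datetime, asset_url: str, now: datetime) -> dict:
    """Hypothetical helper: validate the fields, then build the post body."""
    if len(caption) > MAX_CAPTION:
        raise ValueError(f"Caption is {len(caption)} chars; max is {MAX_CAPTION}")
    if when.utcoffset() is None:
        raise ValueError("scheduledAt needs a timezone offset")
    if when <= now:
        raise ValueError("scheduledAt must be in the future")
    return {
        "campaignId": campaign_id,
        "channelId": channel_id,
        "content": {"body": caption},
        "scheduledAt": when.isoformat(),
        "attachments": [{"url": asset_url}],
        "status": "SCHEDULED",  # fixed value, so callers cannot publish
    }


post = build_post(
    "example-campaign", "101", "Summer Sale: 30% off candles",
    datetime(2026, 6, 3, 12, tzinfo=timezone(timedelta(hours=-5))),
    "https://example.com/post.png",  # hypothetical URL
    now=datetime(2026, 6, 1, tzinfo=timezone.utc),
)
print(post["scheduledAt"])  # 2026-06-03T12:00:00-05:00
```

Leaving `status` out of the parameters makes the "never `PUBLISHED`" rule
hold by construction.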

---

## Email handoff

This skill never stages email copy, on either path. Present the approved
subject, preheader, and body inline, grouped by send date, for the owner to
paste into their email tool. The example shows only dates and subjects:

```
Jul 11 — "Your service plan renews Aug 1"
Aug 5  — "Two tune-up slots left this month"
```

That is the whole handoff. Do not offer to send it, and do not build a Canva
design for it.
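
A minimal, formatting-only sketch of the grouping. `email_handoff`, the
dictionary keys, the labels, and the sample preheader and body are
hypothetical; it returns text and sends nothing.

```python
from datetime import date
from itertools import groupby


def email_handoff(emails: list[dict]) -> str:
    """Hypothetical helper: group approved email copy by send date."""
    ordered = sorted(emails, key=lambda e: e["send_on"])  # groupby needs sorted input
    lines = []
    for day, group in groupby(ordered, key=lambda e: e["send_on"]):
        lines.append(f"{day:%b} {day.day}")
        for email in group:
            lines.append(f"  Subject: {email['subject']}")
            lines.append(f"  Preheader: {email['preheader']}")
            lines.append(f"  Body: {email['body']}")
    return "\n".join(lines)


text = email_handoff([{
    "send_on": date(2026, 7, 11),
    "subject": "Your service plan renews Aug 1",
    "preheader": "Example preheader",  # hypothetical copy
    "body": "Example body",            # hypothetical copy
}])
print(text)
```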
