# Shopify product data into content

When Shopify is connected, product photos, titles, descriptions, and prices
flow straight into design fields and captions. That removes the two steps
where owners give up: hunting for a photo, and retyping a price they then get
wrong.

---

## What to pull

Read products and their variants. The fields that matter:

| Shopify field | Used for |
|---|---|
| `title` | Headline slot, caption subject |
| `body_html` | Source for the benefit line; strip tags, never paste raw HTML |
| `images[].src` | Design image slots |
| `variants[].price` | Price in the caption or a price slot |
| `variants[].compare_at_price` | Only source for a "was / now" claim |
| `variants[].inventory_quantity` | Whether to feature it at all |
| `tags`, `product_type` | Grouping products into a theme |
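
A minimal sketch of pulling these fields, assuming the connector returns each
product as a dict keyed by the names in the table, with `tags` as one
comma-separated string. The helpers `strip_html` and `content_fields` and their
output keys are hypothetical, not part of Shopify's API.

```python
from html.parser import HTMLParser

# Tags that separate words visually, so they become a space in plain text.
BLOCK_TAGS = {"p", "br", "div", "li", "h1", "h2", "h3", "h4", "h5", "h6"}


class _TextOnly(HTMLParser):
    """Collects text nodes and drops the markup around them."""

    def __init__(self):
        super().__init__()  # entities such as &amp; are decoded by default
        self.parts = []

    def handle_starttag(self, tag, attrs):
        if tag in BLOCK_TAGS:
            self.parts.append(" ")

    def handle_endtag(self, tag):
        if tag in BLOCK_TAGS:
            self.parts.append(" ")

    def handle_data(self, data):
        self.parts.append(data)


def strip_html(body_html):
    """Hypothetical helper: return body_html as single-spaced plain text."""
    parser = _TextOnly()
    parser.feed(body_html or "")
    parser.close()
    return " ".join("".join(parser.parts).split())


def content_fields(product):
    """Hypothetical helper: keep only the fields a post needs."""
    # Assumption: tags arrive as one comma-separated string.
    tags = (product.get("tags") or "").split(",")
    return {
        "title": product["title"],
        "description": strip_html(product.get("body_html")),
        "image_urls": [image["src"] for image in product.get("images", [])],
        "variants": product.get("variants", []),  # passed through unchanged
        "tags": [tag.strip() for tag in tags if tag.strip()],
        "product_type": product.get("product_type"),
    }
```

Variants pass through untouched so prices are never reformatted on the way in.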

---

## Turning a product into a post

1. **Pick products worth posting.** Skip anything out of stock or with
   inventory too thin to cover demand if the post works. A sold-out product
   featured on a Tuesday is a customer complaint on Wednesday.
2. **Get the image into Canva.** Upload from the Shopify image URL, poll the
   upload job to success, and record the returned asset ID. That ID is the
   only value an autofill image field accepts.
3. **Draw the benefit line from the description; do not paste it.** Product
   descriptions are written for a product page, not a feed. Pull the one
   concrete benefit and drop the rest.
4. **Carry the price through unchanged.** Copy the number from the API
   response. Do not round it, convert it, or infer a sale price.
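
Steps 1 and 2 can be sketched as below. The stock threshold is a sample
value, and the `start_upload` and `get_job` callables are placeholder
wrappers you write around the Canva connector.

```python
import time

MIN_STOCK = 5  # sample threshold; agree on the real one with the owner


def worth_posting(product, min_stock=MIN_STOCK):
    """True when total stock across variants meets the threshold."""
    # Missing or negative quantities count as zero.
    stock = sum(
        max(variant.get("inventory_quantity") or 0, 0)
        for variant in product.get("variants", [])
    )
    return stock >= min_stock


def upload_image(src, start_upload, get_job, attempts=10, delay=2.0):
    """Upload from an image URL and return the asset ID once the job succeeds.

    start_upload(src) -> job ID and get_job(job_id) -> (status, asset ID) are
    placeholder wrappers around the connector.
    """
    job_id = start_upload(src)
    for _ in range(attempts):
        status, asset_id = get_job(job_id)
        if status == "success":
            return asset_id
        time.sleep(delay)  # not successful yet; wait before polling again
    raise TimeoutError(f"upload did not finish for {src}")
```

Raising when the job never reaches success means a job ID or image URL can
never slip into an autofill field in place of the asset ID.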

---

## Price and claim rules

A wrong price in a public post is the most expensive error this skill can
make. The owner cannot quietly fix it after a hundred people have seen it.

- Only state a price the connector actually returned.
- Only say "was X, now Y" when `compare_at_price` exists and is higher than
  `price`. Never state a discount percentage unless it follows from those two
  Shopify values.
- Never write "limited stock" or "almost gone" unless the inventory number
  supports it.
- If a price is missing, say so and ask. Do not fall back to the last price
  seen in an earlier session: prices change and the calendar is long-lived.
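
One way to enforce these rules in code, assuming prices arrive as decimal
strings such as `"129.00"`. The names `price_text`, `can_claim_low_stock`, and
`MissingPrice`, and the low-stock cutoff, are hypothetical. Currency symbols
are left out of the sketch.

```python
from decimal import Decimal

LOW_STOCK_MAX = 10  # hypothetical cutoff for "limited stock"


class MissingPrice(Exception):
    """Raised so the caller stops and asks the owner."""


def price_text(variant):
    """Return caption text built only from prices the connector returned."""
    price = variant.get("price")
    if not price:
        raise MissingPrice("no price returned; ask the owner")
    was = variant.get("compare_at_price")
    # Decimal is used only to compare; the original strings are printed as-is.
    if was and Decimal(was) > Decimal(price):
        return f"was {was}, now {price}"
    return price


def can_claim_low_stock(variant, limit=LOW_STOCK_MAX):
    """True only when a known, positive quantity is at or under the cutoff."""
    quantity = variant.get("inventory_quantity")
    return quantity is not None and 0 < quantity <= limit


print(price_text({"price": "99.00", "compare_at_price": "129.00"}))
# was 129.00, now 99.00
```

Comparing the raw strings would rank `"99.00"` above `"129.00"`, which is why
the check goes through `Decimal`.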

---

## Multiple products in one design

Product grids and carousels have one image slot per product. List every slot
individually and map each to a specific product before generating:

```
Slot Product1_Image → "18k BTU Mini-Split"  → asset_id confirmed
Slot Product2_Image → "Smart Thermostat"    → asset_id confirmed
Slot Product3_Image → —                     → MISSING, ask the owner
```

Never fill a slot with a repeated photo without asking. Three identical tiles
in a "three products" grid read as a mistake, because they are one.
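
A small pre-generation check could look like this, assuming the mapping is a
dict of slot name to asset ID, with `None` for a slot that has no image yet.
`slot_questions` and the asset IDs are hypothetical.

```python
from collections import Counter


def slot_questions(slots):
    """Hypothetical check: list what to ask the owner before generating."""
    # Count how many slots use each confirmed asset ID.
    uses = Counter(asset for asset in slots.values() if asset)
    questions = []
    for name, asset in slots.items():
        if not asset:
            questions.append(f"{name}: missing, ask the owner")
        elif uses[asset] > 1:
            questions.append(f"{name}: repeated photo, ask the owner")
    return questions


# Placeholder asset IDs, for illustration only.
grid = {
    "Product1_Image": "asset-a",
    "Product2_Image": "asset-b",
    "Product3_Image": None,
}
print(slot_questions(grid))
# ['Product3_Image: missing, ask the owner']
```

Generate only when the list is empty or the owner has answered every item. The
check compares asset IDs, so it will not catch the same photo uploaded twice.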

---

## Without Shopify

The fallback is the owner's photo folder plus whatever the brief states. It is
a complete path. It costs an upload and a typed price, and the owner must
explicitly confirm that price before anything publishes.
