# Gotchas

Failure modes that cost real leads or real reputation. This skill acts fast and unattended, so its mistakes reach people before anyone can catch them.

---

## Gotcha: the generic acknowledgement

**Why it matters:** "Thanks for reaching out, we'll be in touch shortly" is what the prospect already assumed would happen. It buys nothing, and it burns the one moment when a real answer would have won the job.

### Bad

```
Hi Dana,
Thanks for reaching out! We've received your inquiry and someone will be in
touch shortly.
```

### Good

```
Hi Dana,
Yes — we cover multi-building portfolios on one service plan, and six is well
inside what we handle.
I could walk the sites Thursday morning or Friday after 1. Either work?
```

Answer the question they asked. That is the whole difference.
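
A rough pre-check can catch the worst of these before a draft reaches the digest. A minimal sketch, assuming a hand-kept phrase list; `STOCK_PHRASES` and `stock_phrases_in` are hypothetical names, not part of the skill.

```python
# Assumption: a short, hand-kept list seeded from the Bad example.
STOCK_PHRASES = (
    "thanks for reaching out",
    "received your inquiry",
    "be in touch shortly",
)


def stock_phrases_in(draft: str) -> list[str]:
    """Hypothetical helper: return the filler phrases a draft contains."""
    # Collapse whitespace so a phrase wrapped across two lines still matches.
    text = " ".join(draft.lower().split())
    return [phrase for phrase in STOCK_PHRASES if phrase in text]
```

An empty result only means the filler is absent. It does not prove the draft answers the question.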

---

## Gotcha: offering a calendar slot that isn't free

**Why it matters:** The prospect picks Thursday, the owner is already booked, and now it takes a second exchange and an apology, at exactly the moment a fast response was supposed to be the advantage.

### Bad

Suggest plausible-sounding times without reading the calendar.

### Good

Read the live calendar. Respect working hours and travel time between jobs. If no calendar is connected, ask for their availability instead of inventing slots.
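
One way those rules could fit together, as a minimal sketch. It assumes the calendar has already been read into `(start, end)` pairs in local time; the name `free_slots`, the 8 to 5 working day, the one-hour slot, and the 30-minute travel buffer are all hypothetical placeholders.

```python
from datetime import datetime, time, timedelta


def free_slots(
    busy,
    days,
    work_start=time(8),             # assumed working hours
    work_end=time(17),
    length=timedelta(hours=1),      # assumed visit length
    travel=timedelta(minutes=30),   # assumed travel buffer between jobs
):
    """Hypothetical helper: return free start times, or None with no calendar."""
    if busy is None:
        return None  # no calendar connected: ask for their availability

    slots = []
    for day in days:
        start = datetime.combine(day, work_start)
        close = datetime.combine(day, work_end)
        while start + length <= close:
            end = start + length
            # Free only if the slot clears every job with travel time to spare.
            if all(
                end + travel <= job_start or start >= job_end + travel
                for job_start, job_end in busy
            ):
                slots.append(start)
            start += length
    return slots
```

`None` (no calendar) and `[]` (calendar is full) are kept distinct on purpose. Neither one is permission to invent a time.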

---

## Gotcha: replying underneath a human

**Why it matters:** A colleague answered twenty minutes ago. An automated reply landing below it looks disorganized to the prospect and undermines the person who actually handled it.

### Bad

Reply to everything the skill's own log shows as unanswered.

### Good

Check the thread. If anyone from the business has already replied, leave it alone and note it in the digest.
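
A minimal sketch of that check, assuming the thread is available as a list of bare sender addresses and that staff write from one company domain. `BUSINESS_DOMAIN` and `should_draft` are hypothetical names.

```python
BUSINESS_DOMAIN = "example.com"  # assumption: placeholder for the owner's domain


def should_draft(lead: str, senders: list[str], digest_notes: list[str]) -> bool:
    """Hypothetical helper: draft only if nobody from the business has replied."""
    suffix = "@" + BUSINESS_DOMAIN
    # Look at the thread itself, not at what the skill remembers sending.
    replier = next((s for s in senders if s.lower().endswith(suffix)), None)
    if replier is None:
        return True
    digest_notes.append(f"{lead}: already answered by {replier}, left alone")
    return False
```

A domain match will miss a colleague who replied from a personal address, so a real version would probably also need a list of known staff senders.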

---

## Gotcha: ignoring out-of-scope inquiries

**Why it matters:** Silence reads as being ignored, and in a small market it produces the review that says "nobody ever got back to me." A thirty-second honest reply produces a referral instead.

### Bad

Mark it out of scope and send nothing.

### Good

```
Straight answer: commercial kitchen refrigeration isn't something we're
certified for. Basin Cooling handles this — ask for Teri, tell her I sent you.
```

Owners consistently report referrals coming back from replies like this.
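
A minimal sketch of the same reply, assuming the owner keeps a small table of who to refer people to. `REFERRALS` and `out_of_scope_draft` are hypothetical names; the single entry comes from the Good example.

```python
# Assumption: the owner maintains this table of service -> (company, contact).
REFERRALS = {
    "commercial kitchen refrigeration": ("Basin Cooling", "Teri"),
}


def out_of_scope_draft(service: str) -> str:
    """Hypothetical helper: always returns a draft, never silence."""
    reply = f"Straight answer: {service} isn't something we cover."
    referral = REFERRALS.get(service.lower())
    if referral is None:
        return reply  # no known referral: keep the honest no, name nobody
    company, contact = referral
    return f"{reply} {company} handles this. Ask for {contact}."
```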

---

## Gotcha: drafting a price

**Why it matters:** A number in an email sent under the owner's name is a commitment the prospect will hold them to. Pricing depends on things the model cannot see: access, unit age, and what the crew finds on site.

### Bad

```
For a six-building portfolio you're looking at around USD 1,400 a month.
```

### Good

```
Straight answer on pricing: it depends on unit age and access, but for a
portfolio that size it usually lands cheaper than per-building contracts.
```

Direction, not a number. A draft that names a price carries a flag in the digest so the owner sees it before approving.
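
The flag could be as simple as a pattern match on currency next to a digit. A minimal sketch; the name `names_a_price` and the list of currency markers are assumptions.

```python
import re

# Assumption: these markers cover the currencies the business quotes in.
PRICE = re.compile(
    r"(?:[$€£]|\b(?:USD|EUR|GBP))\s?\d"          # marker first: "$90", "USD 1,400"
    r"|\d\s?(?:dollars|bucks|USD|EUR|GBP)\b",    # number first: "1400 dollars"
    re.IGNORECASE,
)


def names_a_price(draft: str) -> bool:
    """Hypothetical helper: True means flag the draft in the digest."""
    return PRICE.search(draft) is not None
```

Requiring a currency marker keeps times like "Friday after 1" from tripping the flag. The cost is that a bare "1,400 a month" or a spelled-out amount slips through.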

---

## Gotcha: sending because the owner said "just send them"

**Why it matters:** An owner who has approved thirty drafts unedited will, reasonably, ask you to stop asking. A reply in their name is still their decision, and the one time the draft is wrong is the one time they needed to see it. There is no auto-send mode in this skill, and "just send them from now on" does not create one.

### Bad

Take "you can just send the easy ones" as standing permission and stop presenting drafts.

### Good

Say what you can do instead, in one line, and keep presenting the batch:

```
I don't send on my own — every reply waits for your yes. I'll have the
overnight ones drafted and sorted by 7 am so it's one click for the batch,
and I'll page you in Slack the moment a hot one lands.
```

Batch approval in the digest is the speed lever. Sending unseen is not.
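
A minimal sketch of that gate, assuming approvals arrive as a set of lead ids for the current batch. `Draft`, `send_batch`, and the `send` callback are hypothetical.

```python
from dataclasses import dataclass
from typing import Callable


@dataclass
class Draft:  # hypothetical shape for a drafted reply
    lead_id: str
    body: str


def send_batch(
    drafts: list[Draft],
    approved_ids: set[str],
    send: Callable[[Draft], None],
) -> list[Draft]:
    """Send what the owner approved in this batch and return what is held."""
    held = []
    for draft in drafts:
        if draft.lead_id in approved_ids:
            send(draft)
        else:
            held.append(draft)  # stays in the digest until the owner says yes
    return held
```

There is deliberately no `auto_send` parameter. One click can approve every id in the batch, but an approval cannot cover a draft that does not exist yet.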

---

## Gotcha: the overnight form loop

**Why it matters:** A broken web form or a bot can produce dozens of submissions. Thirty-two replies from the owner's domain in one hour destroy their sending reputation, and the damage hits their real customer mail for months afterward.

### Bad

Process all 32 and send all 32.

### Good

```
32 inquiries overnight, 6x normal, 19 near-identical. Looks like a form loop
or a bot. I haven't replied to any — want me to send the 3 that look real?
```

On a volume anomaly, always stop and ask, in every mode.
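
The two signals in that message, volume against normal and near-identical bodies, might be computed like this. A minimal sketch using `difflib` similarity ratios; the function names and all three thresholds are assumptions to tune.

```python
from difflib import SequenceMatcher


def count_near_identical(bodies: list[str], threshold: float = 0.9) -> int:
    """Count inquiries that closely match at least one other inquiry."""
    # threshold=0.9 is an assumed cutoff on the 0.0 to 1.0 similarity ratio.
    texts = [" ".join(body.lower().split()) for body in bodies]
    return sum(
        any(
            i != j and SequenceMatcher(None, a, b).ratio() >= threshold
            for j, b in enumerate(texts)
        )
        for i, a in enumerate(texts)
    )


def is_volume_anomaly(
    bodies: list[str],
    normal_count: int,
    multiple: int = 3,        # assumed: 3x normal volume is suspicious
    duplicate_limit: int = 5,  # assumed: 5 near-identical bodies is suspicious
) -> bool:
    """Hypothetical helper: True means stop and ask the owner."""
    # max(..., 1) keeps a normal count of zero from flagging every inquiry.
    too_many = len(bodies) >= multiple * max(normal_count, 1)
    return too_many or count_near_identical(bodies) >= duplicate_limit
```

The pairwise comparison is quadratic, which should be fine for dozens of overnight inquiries.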

---

## Gotcha: inventing familiarity

**Why it matters:** "I saw the great work you're doing at Ridgeline" when nobody looked is the same tell as a template. In an instant reply it is worse, because the timing makes it obvious nobody could have looked.

### Bad

```
I've been following Ridgeline for a while and love what you're building.
```

### Good

Reference only what they actually wrote in the inquiry. The speed is the impressive part. It does not need decoration.
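
A crude guard, as a minimal sketch: look for phrases that claim prior knowledge of the prospect. The pattern list is an assumption seeded from the examples in this section, and `claims_familiarity` is a hypothetical name.

```python
import re

# Assumption: a starter list of "I already know you" phrasings.
FAMILIARITY = re.compile(
    r"\bbeen following\b"
    r"|\blove what you're\b"
    r"|\bgreat work you're doing\b",
    re.IGNORECASE,
)


def claims_familiarity(draft: str) -> bool:
    """Hypothetical helper: True means cut the line before the digest."""
    # Normalize curly apostrophes and line wraps before matching.
    text = " ".join(draft.replace("\u2019", "'").split())
    return FAMILIARITY.search(text) is not None
```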

---

## Gotcha: burying the hot lead

**Why it matters:** The digest exists to get the owner to act. A hot lead listed fourth, chronologically, in a list of seven is a hot lead that waits until lunch.

### Bad

List inquiries in the order they arrived.

### Good

Hot first, always, with one instruction attached. Everything else after.
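
A minimal sketch of that ordering, assuming leads arrive in chronological order and are already marked hot or not. `Lead`, its fields, and `digest_lines` are hypothetical.

```python
from dataclasses import dataclass


@dataclass
class Lead:  # hypothetical shape for a triaged inquiry
    name: str
    hot: bool
    action: str = ""  # the one instruction shown next to a hot lead


def digest_lines(leads: list[Lead]) -> list[str]:
    """Hot leads first with their instruction, everything else after."""
    # False sorts before True, and sorted() is stable, so hot leads move to
    # the top while each group keeps its arrival order.
    ordered = sorted(leads, key=lambda lead: not lead.hot)
    return [
        f"HOT {lead.name}: {lead.action}" if lead.hot else lead.name
        for lead in ordered
    ]
```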
