# Qualification

The owner's criteria, stored once and reused every run. **Read this before asking anything.** Re-interviewing the owner about their criteria on every run makes a skill built for speed feel slow.

---

## Deriving criteria without an interview

If no criteria exist yet, do not start with a questionnaire. Derive a draft from evidence and let the owner correct it.

Pull from closed-won deals in HubSpot and paying customers in QuickBooks:

- Which services won deals actually involve
- What size and type of customer buys
- What geography the deals cover, and how far the owner realistically travels
- What deal sizes are worth the owner's time
- What patterns show up in deals that were lost or refunded
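
A minimal sketch of turning that evidence into a draft, assuming the deals have already been flattened into one record each. The `Deal` fields, the `min_count` cutoff, and the 10% trim are hypothetical choices for illustration, not HubSpot or QuickBooks field names.

```python
from collections import Counter
from dataclasses import dataclass


@dataclass
class Deal:
    # Hypothetical flattened record; real exports use different field names.
    service: str
    customer_type: str
    miles: float
    amount_usd: float
    won: bool


def draft_criteria(deals: list[Deal], min_count: int = 2) -> dict:
    """Summarize deal history into a draft for the owner to correct."""
    won = [d for d in deals if d.won]
    lost = [d for d in deals if not d.won]  # lost or refunded
    if not won:
        raise ValueError("no won deals to draft from")

    def recurring(values):
        # Keep values seen at least min_count times, most frequent first.
        return [v for v, n in Counter(values).most_common() if n >= min_count]

    # Assumption: skip the farthest and smallest 10% of won deals as outliers.
    trim = len(won) // 10
    miles = sorted(d.miles for d in won)
    amounts = sorted(d.amount_usd for d in won)

    return {
        "services": recurring(d.service for d in won),
        "customers": recurring(d.customer_type for d in won),
        "radius_miles": miles[-1 - trim],
        "floor_usd": amounts[trim],
        "often_lost": recurring(d.service for d in lost),
    }
```

The trim keeps one long drive or one small favor job from setting the radius or the floor.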

Then show a draft and ask for one correction pass:

```
From your last 40 closed deals, it looks like you take on:
  Commercial, 3+ buildings, within 30 miles, jobs over about USD 2,000.
  Residential emergency calls you take but they rarely repeat.

Anything I've got wrong?
```

One question, one answer, done. That is the whole setup.

**With no CRM and no accounting connector**, the same draft-and-correct approach still works. Try two paths, in order:

1. Ask the owner for a rough sense in a couple of lines — what they take on, who they take it on for, how far they travel, and what is too small to be worth it. Two lines is enough to sort on; do not turn it into a questionnaire.
2. If they would rather not answer, draft the criteria from the inquiries themselves — the services being asked about, the locations, the sizes — and confirm the draft once.

Either way it ends the same: a written draft, one correction pass, then the criteria live in this file. Zero connectors is a supported path, not a degraded one.
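
The order of fallbacks can be sketched as a single function. The names `choose_source` and `ask_owner` are hypothetical; the point is that the owner is asked only when nothing stored or connected can answer first.

```python
from typing import Callable, Optional


def choose_source(
    stored: Optional[str],
    has_connector: bool,
    ask_owner: Callable[[], Optional[str]],  # hypothetical prompt; None if declined
) -> str:
    """Return where this run's criteria should come from."""
    if stored:
        return "stored criteria"  # never re-interview
    if has_connector:
        return "closed deals"  # draft from CRM or accounting evidence
    if ask_owner():
        return "owner notes"  # a couple of lines is enough
    return "inquiries"  # draft from what people are asking about
```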

---

## The four buckets

**Hot — route to a human now**

Fits the profile and shows urgency. Signals:

- Explicit timing: "this week," "urgent," "our system is down"
- A named budget or an approved project
- A question about availability or start dates
- Repeat customer or a named referral
- Deal size well above the owner's average
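
A rough sketch of checking these signals, assuming plain phrase matching and reading "well above average" as at least twice the average. The `Inquiry` fields and the 2x multiple are hypothetical.

```python
from dataclasses import dataclass
from typing import Optional

TIMING_PHRASES = ("this week", "urgent", "our system is down")
AVAILABILITY_PHRASES = ("availability", "start date")


@dataclass
class Inquiry:
    # Hypothetical fields, filled in from the message and the customer record.
    text: str
    budget_or_approval: bool = False
    repeat_or_referral: bool = False
    est_value_usd: Optional[float] = None


def hot_signals(inq: Inquiry, avg_deal_usd: float, multiple: float = 2.0) -> list[str]:
    """Return the name of every hot signal the inquiry shows."""
    text = inq.text.lower()
    # Assumption: "well above average" means at least `multiple` times the average.
    large = inq.est_value_usd is not None and inq.est_value_usd >= multiple * avg_deal_usd
    checks = {
        "explicit timing": any(p in text for p in TIMING_PHRASES),
        "budget or approval": inq.budget_or_approval,
        "asks about availability": any(p in text for p in AVAILABILITY_PHRASES),
        "repeat or referral": inq.repeat_or_referral,
        "large deal": large,
    }
    return [name for name, hit in checks.items() if hit]
```

Returning the names rather than a yes or no gives the owner a reason to read at a glance. Phrase matching misses paraphrases and also fires on "not urgent," so treat it as a first pass.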

**Qualified — reply and book**

Fits the profile, no time pressure. The default for most good inquiries.

**Unclear — reply with one question**

Not enough information to sort. The reply asks the single question that resolves it — the one whose answer changes the outcome. Not a form, not four questions.

Most common resolving questions: what service, where, and when.
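
One way to hold the reply to a single question, assuming service matters most, then location, then timing. That priority order, the field names, and the wording are hypothetical.

```python
from typing import Optional

# Assumption: listed in the order most likely to change the bucket.
QUESTIONS = {
    "service": "Which service do you need?",
    "location": "Where is the property?",
    "timing": "When do you need it done?",
}


def resolving_question(known: dict[str, str]) -> Optional[str]:
    """Return the one question to ask, or None if nothing is missing."""
    for field, question in QUESTIONS.items():
        if not known.get(field):
            return question  # stop at the first gap
    return None
```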

**Out of scope — reply honestly, refer on**

Wrong service, outside the area, too small, or something the owner does not do.

**Still answer these.** Thirty seconds of honesty in a small market is worth more than the inquiry was. Say plainly that it isn't a fit and, when possible, name someone who can do the job. Owners get real referral flow back from this, and the alternative is a public review complaining that nobody replied.

---

## Sorting rules

**Urgency beats fit for routing.** A marginal-fit inquiry that says "our unit failed and we open tomorrow" is hot. Fit determines what to say; urgency determines how fast a human sees it.

**When torn between two buckets, take the more attentive one.** Treating a qualified lead as hot costs the owner one glance. Treating a hot lead as qualified can cost the job.

**Out of scope is about fit, not about tone.** A rude inquiry that fits is still qualified. Route it and let the owner decide.

**One inquiry, one bucket.** If someone asks about three things, sort on the one with the highest value.
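
The four rules can be sketched together. The fit labels, the numeric ranking of buckets by attention, and the `always_hot` flag for owner-specific signals are assumptions, as is leaving an urgent clear non-fit out of scope unless the owner's criteria say otherwise.

```python
from dataclasses import dataclass
from enum import IntEnum


class Bucket(IntEnum):
    # Assumption: a higher value means more of the owner's attention.
    OUT_OF_SCOPE = 0
    UNCLEAR = 1
    QUALIFIED = 2
    HOT = 3


@dataclass
class Request:
    # Hypothetical record for one thing the inquiry asks about. Tone is not a field.
    value_usd: float
    fit: str  # "yes", "marginal", "unknown", or "no"


# Buckets each fit label could land in when there is no urgency.
CANDIDATES = {
    "yes": [Bucket.QUALIFIED],
    "marginal": [Bucket.OUT_OF_SCOPE, Bucket.QUALIFIED],
    "unknown": [Bucket.UNCLEAR],
    "no": [Bucket.OUT_OF_SCOPE],
}


def sort_inquiry(requests: list[Request], urgent: bool, always_hot: bool = False) -> Bucket:
    """Place one inquiry in exactly one bucket."""
    # One inquiry, one bucket: sort on the highest-value request.
    top = max(requests, key=lambda r: r.value_usd)
    # Urgency beats fit, short of a clear non-fit the owner has not flagged.
    if always_hot or (urgent and top.fit != "no"):
        return Bucket.HOT
    # When torn between buckets, take the more attentive one.
    return max(CANDIDATES[top.fit])
```

The "our unit failed and we open tomorrow" case is `sort_inquiry([Request(900, "marginal")], urgent=True)`, which lands in `Bucket.HOT`.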

---

## Criteria format

```
## Qualification criteria — <owner or business>
Built:   <date>  ·  From: <n> closed-won deals, <n> customers
Updated: <date> — <what changed>

Takes on:
  Services:  <list>
  Customer:  <type and size>
  Geography: <radius or area>
  Deal size: <floor, if any>

Does not take on:
  <list — this matters as much as the positive criteria>

Hot signals, beyond the defaults:
  <owner-specific — e.g. "any mention of the Riverside district">

Refer out to:
  <names or firms for common out-of-scope requests>
```
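
The layout is regular enough to read back mechanically. A minimal sketch, assuming section headings are unindented lines ending in a colon and entries are indented beneath them; `parse_criteria` is a hypothetical name.

```python
def parse_criteria(text: str) -> dict[str, list[str]]:
    """Map each section heading to its indented entries."""
    sections: dict[str, list[str]] = {}
    current = None
    for line in text.splitlines():
        if not line.strip():
            continue  # blank lines only separate sections
        if line[0].isspace():
            # Assumption: indented lines belong to the most recent heading.
            if current is not None:
                sections[current].append(line.strip())
        elif line.rstrip().endswith(":"):
            current = line.rstrip()[:-1]
            sections[current] = []
        else:
            current = None  # title, Built, and Updated lines open no section
    return sections
```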

---

## Worked example

```
## Qualification criteria — Okonkwo Mechanical
Built:   2026-07-27  ·  From: 40 closed-won deals, 340 customers
Updated: 2026-07-27 — initial

Takes on:
  Services:  Commercial HVAC install, service contracts, emergency repair
  Customer:  Property managers and commercial buildings, 3+ locations preferred
  Geography: Within 30 miles of Salem
  Deal size: Above ~USD 2,000; smaller only for existing customers

Does not take on:
  Residential new construction
  Refrigeration (commercial kitchen) — no certification
  Anything past Eugene

Hot signals, beyond the defaults:
  System down or no heat/cooling — always hot regardless of fit
  Any mention of a multi-building portfolio

Refer out to:
  Refrigeration → Basin Cooling, ask for Teri
  Residential new build → Halvorsen Heating
```

The "does not take on" and "refer out" sections do most of the work. They turn a dead-end inquiry into a thirty-second answer that builds reputation.
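
A sketch of that answer, using the two referrals from the example. The reply wording, the lookup keys, and the name `out_of_scope_reply` are hypothetical.

```python
# Referrals taken from the worked example; lowercase keys are an assumption.
REFER_OUT = {
    "refrigeration": "Basin Cooling (ask for Teri)",
    "residential new build": "Halvorsen Heating",
}


def out_of_scope_reply(service: str) -> str:
    """Decline plainly, and name someone else when a referral is on file."""
    reply = f"Thanks for reaching out. We don't take on {service} work."
    referral = REFER_OUT.get(service.lower())
    if referral:
        reply += f" Try {referral}."
    return reply
```

With no referral on file, the reply is still drafted; it just ends after the honest no.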

---

## Keeping criteria current

When the owner overrides a sort, record why:

```
Updated: 2026-08-09 — residential emergency now qualified, not out of scope.
         Ray: "they turn into commercial referrals more than I thought."
```

An override that happens twice is a criteria change, not an exception. Update the file rather than making the owner correct the same sort every week.
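
A small sketch of spotting the second occurrence, assuming each override is logged with a short label for the kind of inquiry plus the bucket it moved from and to. The `Override` record is hypothetical.

```python
from collections import Counter
from typing import NamedTuple


class Override(NamedTuple):
    # Hypothetical log entry, one per owner correction.
    kind: str
    sorted_as: str
    corrected_to: str


def criteria_changes(log: list[Override]) -> list[Override]:
    """Return overrides seen at least twice; these belong in the criteria."""
    return [override for override, n in Counter(log).items() if n >= 2]
```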

---

## Criteria

*No criteria set yet. The first set gets written here.*
