# Response Patterns

Reply structure by bucket, plus the digest format for scheduled runs.

The shared rule: answer the actual question first. Everything else in the reply is secondary to proving a real person read what they wrote.

---

## Qualified — the standard reply

Four parts, under 100 words.

```
<Greeting per voice profile>

<Answer their specific question.>

<Confirm you can help, in one line.>

<Two or three real calendar slots.>

<Sign-off per voice profile>
```

**Worked example:**

```
Hi Dana,

Yes — we cover multi-building portfolios on a single service plan, and six
buildings is well inside what we handle.

Straight answer on pricing: it depends on unit age and access, but for a
portfolio that size it usually lands cheaper than per-building contracts.

I could walk the sites Thursday morning or Friday after 1. Either work?

Thanks, Ray
```

The prospect asked whether the owner handles portfolios and what it costs. Both got answered. The times are real. It took 68 words.
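
One way to hold a draft to this shape is to assemble it from the template's parts and reject it when it breaks the slot count or the word cap. A minimal sketch: the function names, the wording of the slot line, and the counting rule (a hyphenated word is one word, a standalone dash is none) are assumptions.

```python
MAX_WORDS = 100  # the reply must stay under this


def word_count(text: str) -> int:
    """Count whitespace-separated tokens that contain a letter or digit."""
    # Assumption: "multi-building" is one word, a standalone dash is zero.
    return sum(1 for token in text.split() if any(ch.isalnum() for ch in token))


def build_qualified_reply(
    greeting: str, answer: str, confirmation: str, slots: list[str], sign_off: str
) -> str:
    """Hypothetical helper: join the template parts in order and check the limits."""
    if not 2 <= len(slots) <= 3:
        raise ValueError("offer two or three real calendar slots")

    # Assumed phrasing; the voice profile would normally supply it.
    offered = ", ".join(slots[:-1]) + " or " + slots[-1]
    slot_line = f"I could do {offered}. Does one of those work?"

    reply = "\n\n".join([greeting, answer, confirmation, slot_line, sign_off])
    if word_count(reply) >= MAX_WORDS:
        raise ValueError("reply must be under 100 words")
    return reply


reply = build_qualified_reply(
    "Hi Dana,",
    "Yes, we cover multi-building portfolios on a single service plan.",
    "Six buildings is well inside what we handle.",
    ["Thursday morning", "Friday after 1"],
    "Thanks, Ray",
)
```

Raising beats truncating here: a cut-off reply would lose the slots and sign-off first.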

---

## Hot — the same reply, faster, plus a human

Hot leads get the same reply structure. Two things change: a human is told immediately, and the ask gets more direct (a call now instead of calendar slots).

```
Hi Marcus,

No cooling on a 40,000 sq ft floor is a same-day problem — yes, we can help.

I can have someone there this afternoon. Calling you in the next few minutes
to confirm the address and access.

Thanks, Ray
```

Then the routing message to the owner:

```
🔥 HOT — Marcus Ilo, Corwin & Bay Management
No cooling, 40,000 sq ft commercial floor, needs same day.
9 buildings, existing portfolio-sized prospect.
I replied saying you'd call in the next few minutes.
→ Call 503-555-0142 now.
```

The routing note ends with one instruction. Not a summary, not options.
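
The "one instruction, last line" rule can be built into how the note is assembled. A rough sketch: `routing_note` is a hypothetical name, and treating a line break or the word "or" as a sign of options is an assumed heuristic, not a complete check.

```python
def routing_note(name: str, company: str, facts: list[str], instruction: str) -> str:
    """Hypothetical helper: header, then facts, then exactly one instruction."""
    # Assumed heuristic: a newline or " or " means several actions or a choice.
    if "\n" in instruction or " or " in instruction.lower():
        raise ValueError("end with one instruction, not options")

    header = f"🔥 HOT \u2014 {name}, {company}"  # \u2014 is the template's dash
    return "\n".join([header, *facts, f"→ {instruction}"])


note = routing_note(
    "Marcus Ilo",
    "Corwin & Bay Management",
    ["No cooling, 40,000 sq ft commercial floor, needs same day."],
    "Call 503-555-0142 now.",
)
```

Taking the instruction as a single string, separate from the facts, leaves no room for a trailing summary.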

---

## Unclear — one question

```
Hi Sam,

Happy to help with this — one thing I need first: is this for a commercial
building or a house? Changes who I'd send and what it runs.

Thanks, Ray
```

One question: the one whose answer decides which bucket the lead belongs in. A four-question form here loses the lead, which defeats the point of replying fast.
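
Picking that question can be as simple as ranking the facts that sort a lead and asking for the first one missing. A sketch only: the field names, their order, and every question but the first are assumptions for an HVAC shop like the one in these examples.

```python
from typing import Optional

# Hypothetical fields, ordered by how much each one decides the bucket.
SORTING_QUESTIONS = [
    ("property_type", "Is this for a commercial building or a house?"),
    ("service", "Is this a repair, a replacement, or maintenance?"),
    ("location", "What part of town is the property in?"),
]


def sorting_question(known: dict[str, str]) -> Optional[str]:
    """Return the single question to ask, or None if nothing is missing."""
    for field, question in SORTING_QUESTIONS:
        if not known.get(field):
            return question  # stop at the first gap: one question, never a form
    return None


question = sorting_question({"service": "repair"})
# question == "Is this for a commercial building or a house?"
```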

---

## Out of scope — honest, and refer

```
Hi Priya,

Straight answer: commercial kitchen refrigeration isn't something we're
certified for, so I'd be doing you a disservice taking it on.

Basin Cooling handles this — ask for Teri, tell her I sent you. She's good.

Thanks, Ray
```

It takes thirty seconds. In a small market the goodwill comes back, and the alternative is a review complaining that nobody answered.

If there is no one to refer to, still reply. "Not something we do, sorry — didn't want to leave you hanging" beats silence.
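
Both cases fit one lookup with a fallback, so an out-of-scope lead always gets a draft. A minimal sketch, assuming the owner keeps a referral table keyed by job type; the table shape and `out_of_scope_body` are hypothetical.

```python
# Assumed shape: lowercase job type -> (company, contact), maintained by the owner.
REFERRALS = {"commercial kitchen refrigeration": ("Basin Cooling", "Teri")}

NO_REFERRAL = "Not something we do, sorry. Didn't want to leave you hanging."


def out_of_scope_body(job: str, referrals: dict[str, tuple[str, str]]) -> str:
    """Hypothetical helper: refer if a partner is on file, otherwise still reply."""
    partner = referrals.get(job.strip().lower())
    if partner is None:
        return NO_REFERRAL  # never invent a referral, never go silent
    company, contact = partner
    return (
        f"Straight answer: {job} isn't something we do, "
        "so I'd be doing you a disservice taking it on.\n\n"
        f"{company} handles this. Ask for {contact} and say I sent you."
    )


body = out_of_scope_body("commercial kitchen refrigeration", REFERRALS)
```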

---

## Rules across every reply

**Under 100 words.** They are contacting competitors in the same sitting.

**Real times only.** Read the calendar. An offered slot that turns out to be taken costs a second exchange at the exact moment speed mattered.

**No automation disclaimer.** "This is an automated response" undoes the whole benefit. Write as the owner, plainly.

**No invented familiarity.** Reference only what they actually wrote. "I saw you're doing great work" when nobody looked is a tell.

**Match their register.** A three-word inquiry gets a short reply. A detailed one gets a fuller answer.

**Never reply under a human's response.** Check the thread first. If the owner or a teammate has already answered, leave it alone.
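
Four of these rules are mechanical enough to check before a draft is queued: length, real times, no disclaimer, and no reply under a human. A sketch under assumptions: busy intervals and thread senders are already fetched, and the function names, disclaimer phrases, addresses, and dates are hypothetical.

```python
from datetime import datetime

Interval = tuple[datetime, datetime]  # (start, end), end exclusive

# Assumed phrases; extend to taste.
DISCLAIMERS = ("automated response", "automated reply", "automated message")


def free_slots(
    candidates: list[Interval], busy: list[Interval], limit: int = 3
) -> list[Interval]:
    """Keep candidate slots that overlap no busy interval, up to `limit`."""
    free = [
        (start, end)
        for start, end in candidates
        # Two intervals overlap when each starts before the other ends.
        if not any(start < b_end and b_start < end for b_start, b_end in busy)
    ]
    return free[:limit]


def draft_problems(draft: str, thread_senders: list[str], team: set[str]) -> list[str]:
    """List the rule violations a script can see; empty means none found."""
    problems = []
    if any(sender in team for sender in thread_senders):
        problems.append("a human already replied")
    words = [t for t in draft.split() if any(ch.isalnum() for ch in t)]
    if len(words) >= 100:
        problems.append("100 words or more")
    if any(phrase in draft.lower() for phrase in DISCLAIMERS):
        problems.append("automation disclaimer")
    return problems


# Hypothetical data: the 10:00 slot collides with a 10:30 job and is dropped.
candidates = [
    (datetime(2025, 7, 31, 9), datetime(2025, 7, 31, 10)),
    (datetime(2025, 7, 31, 10), datetime(2025, 7, 31, 11)),
]
busy = [(datetime(2025, 7, 31, 10, 30), datetime(2025, 7, 31, 12))]
offer = free_slots(candidates, busy)

issues = draft_problems(
    "This is an automated response.", ["dana@example.com"], {"ray@example.com"}
)
```

Invented familiarity and register are left out on purpose: both need a read of the original message.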

---

## The digest, for scheduled runs

```
## Inbound — <period>

<count> inquiries · median time to draft <time> · oldest draft waiting <time>

🔥 <n> need you now
   - <name, company> — <one line> → <action> (paged <channel> at <time>)

✎ <n> drafted, waiting for your approval
   - <name> — <what they wanted> · draft proposes <meeting time>
   - <name> — unclear, draft asks <the question>
   - <name> — out of scope, draft refers to <referred to>
   Say "send the qualified ones" or "send all" to approve this batch.

⚑ <n> held, no draft
   - <name> — <what the message asked for> → verify by <channel on file>

✓ <n> approved and sent since the last digest
   - <name> — <what they wanted> · <meeting time, if booked>

<Anything unavailable this run.>
```

**Worked example:**

```
## Inbound — overnight, Jul 26–27

7 inquiries · median time to draft 4 minutes · oldest draft waiting 6 h 40 m

🔥 1 needs you now
   - Marcus Ilo, Corwin & Bay — no cooling, 40,000 sq ft, same day
     → Call 503-555-0142. Paged #sales-hot at 11:52 pm; nobody has picked
     it up. The draft says you'll ring first thing.

✎ 5 drafted, waiting for your approval
   - Dana Whitfield, Ridgeline — 6-building service plan · proposes Thu 9:00
   - Cole Erikson, Fairmount — quote on rooftop replacement · proposes Fri 13:30
   - Ana Reyes — annual maintenance renewal · proposes Thu 15:00
   - Sam Yoon — unclear, draft asks if it's commercial or residential
   - Priya Nandan — out of scope, draft refers to Basin Cooling (Teri)
   Say "send the qualified ones" to send the first three, or "send all."

⚑ 1 held, no draft
   - "Terrance Bell" — asks you to pay a deposit to a new account today
     → sending domain is one letter off. Verify by the number on file.

✓ 0 approved and sent since the last digest
```

**Lead with the two times.** The median time to draft (four minutes here) is the proof this skill works overnight. The oldest-draft wait is the nudge to approve the batch, and it keeps response time honest: a lead whose draft is unsent is still waiting. Nothing in the digest is described as answered or booked until the owner has approved it.
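
The two times come from different subsets of the batch, which is easy to get wrong. A minimal sketch, assuming each inquiry records when it arrived, when it was drafted, and whether it was approved. The `Inquiry` fields, the sample timestamps, and measuring the wait from the moment of drafting are assumptions.

```python
from dataclasses import dataclass
from datetime import datetime
from statistics import median
from typing import Optional


@dataclass
class Inquiry:  # hypothetical record
    received: datetime
    drafted: Optional[datetime] = None  # None for held inquiries
    approved: bool = False


def format_duration(seconds: float) -> str:
    """Format like the digest does: '4 minutes' or '6 h 40 m'."""
    hours, minutes = divmod(round(seconds / 60), 60)
    if hours:
        return f"{hours} h {minutes} m"
    return f"{minutes} minute" + ("" if minutes == 1 else "s")


def times_line(inquiries: list[Inquiry], now: datetime) -> str:
    """Build the summary line under the digest heading."""
    drafted = [i for i in inquiries if i.drafted is not None]
    waiting = [i for i in drafted if not i.approved]

    parts = [f"{len(inquiries)} inquiries"]  # held inquiries still count here
    if drafted:
        # Median over everything that got a draft, approved or not.
        mid = median((i.drafted - i.received).total_seconds() for i in drafted)
        parts.append(f"median time to draft {format_duration(mid)}")
    if waiting:
        # Assumption: the wait starts when the draft was written.
        oldest = max((now - i.drafted).total_seconds() for i in waiting)
        parts.append(f"oldest draft waiting {format_duration(oldest)}")
    return " · ".join(parts)


batch = [  # hypothetical timestamps
    Inquiry(datetime(2025, 7, 26, 23, 52), datetime(2025, 7, 26, 23, 56)),
    Inquiry(datetime(2025, 7, 27, 2, 0), datetime(2025, 7, 27, 2, 3)),
    Inquiry(datetime(2025, 7, 27, 3, 0), datetime(2025, 7, 27, 3, 6)),
    Inquiry(datetime(2025, 7, 27, 4, 0)),  # held, no draft
]
line = times_line(batch, now=datetime(2025, 7, 27, 6, 36))
# "4 inquiries · median time to draft 4 minutes · oldest draft waiting 6 h 40 m"
```

The median keeps one slow draft from skewing the headline number, while the maximum makes sure the longest-waiting lead stays visible.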

---

## What the digest must not become

A list of everything that happened, with no sorting. The owner reads the first section and acts. If hot leads are buried in a chronological list, the digest has failed at its only job.

Hot is the first section, always, even if it is the only one with anything in it.
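
Fixing the section order up front makes arrival order irrelevant. A small sketch: the status labels are hypothetical names for the digest's four sections, and the `(name, status)` input shape is an assumption.

```python
# Hypothetical labels for the four digest sections, in display order.
SECTION_ORDER = ("hot", "drafted", "held", "sent")


def group_for_digest(leads: list[tuple[str, str]]) -> dict[str, list[str]]:
    """Group (name, status) pairs into sections, hot first."""
    # Dicts keep insertion order, so the sections iterate in SECTION_ORDER.
    sections: dict[str, list[str]] = {status: [] for status in SECTION_ORDER}
    for name, status in leads:
        sections[status].append(name)  # an unknown status raises KeyError
    return sections


# Marcus arrived last but his section still comes first.
sections = group_for_digest(
    [("Dana Whitfield", "drafted"), ("Terrance Bell", "held"), ("Marcus Ilo", "hot")]
)
```

Empty sections are kept, so a count of zero can still be printed, as in the worked example's last line.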
