---
name: tax-prep
description: Prepares tax materials as a two-link chain — month-end-prep confirms the books are closed and reconciled first, then tax-season-organizer calculates the quarterly estimated payment or builds the year-end 1099-NEC list and accountant packet from those closed numbers. Requires a ledger (MYOB, NetSuite, QuickBooks, Xero, or Zoho Books); uses Gusto, PayPal, and Stripe when connected, else CSV upload. US federal tax math; a non-US business gets the closed-books packet. Prep material for a CPA, never tax advice, nothing filed. Trigger on "quarterly taxes," "estimated tax payment," "how much should I set aside," "1099s," "1099-NEC," "W-9s," "year-end tax prep," "get my books ready for my accountant," any phrasing that suggests a tax deadline is coming, or a question about net profit or YTD income that sounds like worry about a tax bill. An owner who says the period's books are already closed routes to tax-season-organizer directly.
---

Run the tax chain. Books first, then tax materials. The dependency is not optional: an estimate calculated on unreconciled books is still a number the owner will pay to the IRS, errors included.

Parse arguments:
- `--mode` (default: infer from the date — Oct through Jan defaults to `both`, otherwise `quarterly`) — `quarterly`, `1099`, or `both`
- `--year` (default: current year)
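
A minimal sketch of these defaults, assuming the arguments arrive as a list of strings. The helpers `infer_mode` and `parse_tax_args` are hypothetical.

```python
import argparse
from datetime import date


def infer_mode(today: date) -> str:
    # Hypothetical helper: October through January runs both paths.
    return "both" if today.month in (10, 11, 12, 1) else "quarterly"


def parse_tax_args(argv: list[str], today: date) -> argparse.Namespace:
    # The year defaults to the current year.
    default_year = today.year
    parser = argparse.ArgumentParser(prog="tax-prep")
    parser.add_argument(
        "--mode",
        choices=["quarterly", "1099", "both"],
        default=infer_mode(today),
    )
    parser.add_argument("--year", type=int, default=default_year)
    return parser.parse_args(argv)


args = parse_tax_args([], date(2025, 1, 8))
print(args.mode, args.year)  # both 2025
```

An explicit `--mode` or `--year` always overrides the inferred value.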

**Framing:** open every deliverable with "Prepared for review by your accountant — not tax advice."

**A ledger is required:** MYOB, NetSuite, QuickBooks, Xero, or Zoho Books, whichever is connected (`../../shared/connector-neutrality.md`). If none is connected, ask for a P&L export and a payee-level payment export before starting.

**Check the country before Step 1.** Read `Country` from the `## Business context` block (`../../shared/currency-and-locale.md`). The tax math in Step 2 is US federal. If the business is not in the US, say so in one line, run Step 1 so the books are closed, and hand the owner the closed-books packet for their accountant in place of a US estimate or 1099 list. Do not run the US calculation.
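
One way to express the country check, as a sketch. The `plan_steps` helper is hypothetical.

```python
def plan_steps(country: str) -> list[str]:
    # Hypothetical helper: the books get closed either way.
    steps = ["month-end-prep"]
    if country == "US":
        steps.append("tax-season-organizer")
    else:
        # Non-US: hand over the closed books and skip the US federal math.
        steps.append("closed-books packet")
    return steps


print(plan_steps("Australia"))  # ['month-end-prep', 'closed-books packet']
```

Any country other than `US` falls through to the non-US branch, so the sketch produces no US number for it.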

**Expensify, when connected, is read-only and adds one thing worth having:** the expenses with no receipt attached. Surface that total and count alongside the estimate. An unsubstantiated deduction is the item the accountant will ask about first, and it is cheaper to find now than in April.
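
A minimal sketch of that count and total. The `Expense` record and its fields are hypothetical, not Expensify's schema, and the amounts are illustrative.

```python
from decimal import Decimal
from typing import NamedTuple


class Expense(NamedTuple):
    # Hypothetical shape; map the connector's real fields onto it.
    amount: Decimal
    has_receipt: bool


def missing_receipts(expenses: list[Expense]) -> tuple[int, Decimal]:
    # Return how many expenses lack a receipt and what they add up to.
    missing = [e.amount for e in expenses if not e.has_receipt]
    return len(missing), sum(missing, Decimal("0"))


sample = [
    Expense(Decimal("120.00"), True),
    Expense(Decimal("45.50"), False),
    Expense(Decimal("300.00"), False),
]
count, total = missing_receipts(sample)
print(f"{count} expenses without receipts, USD {total}")
# 2 expenses without receipts, USD 345.50
```

`Decimal` keeps the cents exact, which binary floats do not guarantee.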

## Step 0 — Confirm the mode

If `--mode` was not given, state the inferred mode in one line and let the owner redirect: "It's late January, so I'll prepare both the Q4 estimate and your 1099 list. Want something different?" Do not run a discovery interview — the owner typed /tax-prep.

## Step 1 — Books first (month-end-prep)

Run `month-end-prep` over the periods the tax work depends on: year-to-date through the last completed quarter for `quarterly`, the full tax year for `1099`.
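
A sketch of how the months in scope could be picked. It assumes calendar quarters, gives `both` the wider `1099` range, and leaves out months that have not ended yet, since those cannot be closed. The `months_in_scope` helper is hypothetical.

```python
from datetime import date


def months_in_scope(mode: str, year: int, today: date) -> list[int]:
    # Hypothetical helper. Assumes `year` is the current year or earlier.
    # Only months that have fully ended can be closed.
    completed = 12 if today.year > year else today.month - 1
    if mode == "quarterly":
        # Assumption: calendar quarters. Round down to the last full one.
        completed = completed // 3 * 3
    return list(range(1, completed + 1))


print(months_in_scope("quarterly", 2025, date(2025, 9, 1)))  # [1, 2, 3, 4, 5, 6]
```

A September run in `quarterly` mode stops at June, because the third calendar quarter is still open.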

**Verify before you re-close.** Check whether each month in scope is already closed — reconciled, no open flagged items, packet produced.

- **Already closed** → verify only. Confirm the reconciliation stands, confirm nothing was posted after the close, and say so in one line: "March through June are already closed and still reconcile. Moving to the estimate." Do not re-run the full close on a month the owner finished last week.
- **Not closed** → run the close for the open periods. `month-end-prep`'s own Step 6 sign-off gate holds.
- **Partially closed** → close only the open months and verify the rest.
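
The three cases above reduce to one per-month test. A minimal sketch, assuming a hypothetical `MonthStatus` record that carries the three closed-month conditions; the sample months are illustrative.

```python
from typing import NamedTuple


class MonthStatus(NamedTuple):
    # Hypothetical record of the three closed-month conditions.
    month: str
    reconciled: bool
    open_flags: int
    packet_produced: bool


def triage(months: list[MonthStatus]) -> dict[str, list[str]]:
    plan: dict[str, list[str]] = {"verify": [], "close": []}
    for m in months:
        # A month counts as closed only when all three conditions hold.
        closed = m.reconciled and m.open_flags == 0 and m.packet_produced
        plan["verify" if closed else "close"].append(m.month)
    return plan


plan = triage([
    MonthStatus("May", True, 0, True),
    MonthStatus("June", True, 2, False),
])
print(plan)  # {'verify': ['May'], 'close': ['June']}
```

An empty `close` list is the already-closed case, an empty `verify` list is the not-closed case, and anything else is partially closed.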

**In:** the periods in scope. **Out:** reconciled YTD net income, reconciled vendor and contractor payment detail, and a list of anything still unresolved.

### The gate before Step 2

Do not calculate anything until the books in scope are settled. If items are still open, say what they are and what they do to the tax number:

> "Eleven transactions are still uncategorized, totalling USD 6,800. Until those are coded, your estimate could be off by roughly USD 1,500 either way. Categorize them, or tell me to proceed and I'll state it as an assumption."

If the owner proceeds anyway, state the open items and their possible effect as an assumption in the body of the deliverable, not in a footnote.
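
One rough way to size that swing, assuming the 22% bracket from the Step 2 example and counting income tax only. The symbols are introduced for illustration: $U$ is the uncategorized total and $r$ is the assumed marginal rate.

$$
\Delta_{\text{tax}} \approx U \cdot r = 6{,}800 \times 0.22 = 1{,}496 \approx 1{,}500
$$

Self-employment tax is left out of this sketch; including it would widen the range for a sole proprietor.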

## Step 2 — Tax materials (tax-season-organizer)

Run `tax-season-organizer` in the chosen mode, using only Step 1's reconciled figures.

- **In:** closed-books YTD net income (quarterly path) or reconciled payee-level payment detail (1099 path).
- **Out:** the estimated-payment breakdown with due date and full assumptions table, or the 1099-NEC candidate list with W-9 status and the missing-W-9 action list — or both.
- **Gate:** none for producing the packet. Nothing is filed, ever.

When both modes run, do 1099 prep first — it generates the action items with the earliest deadline — then the quarterly estimate.

Say where the number came from: "This estimate is built on closed books through June 30, not the raw register." That sentence is what makes the chain worth running.

Example, Okonkwo Mechanical: "Q3 estimate: USD 7,240, due September 15. Built on USD 92,000 YTD net through the June close. Assumes a 22% bracket and sole proprietorship — confirm both with your accountant."
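
A sketch of the due-date lookup, assuming a calendar-year individual filer. The `estimate_due_date` helper is hypothetical. It rolls weekend dates forward but ignores legal holidays and disaster extensions, so the accountant should confirm the date.

```python
from datetime import date, timedelta


def estimate_due_date(year: int, quarter: int) -> date:
    # Hypothetical helper. Assumption: calendar-year individual filer.
    due = {
        1: date(year, 4, 15),
        2: date(year, 6, 15),
        3: date(year, 9, 15),
        4: date(year + 1, 1, 15),  # Q4 falls due in the following January
    }[quarter]
    # Roll Saturday (5) or Sunday (6) forward to Monday; holidays not handled.
    while due.weekday() >= 5:
        due += timedelta(days=1)
    return due


print(estimate_due_date(2025, 3))  # 2025-09-15
print(estimate_due_date(2025, 2))  # 2025-06-16
```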

## What not to do

- **Do not calculate a tax number off unreconciled books.** That is the entire reason this is a chain.
- **Do not re-close a month that is already closed.** Verify it and move on.
- **Do not give tax advice.** Every output is prep material for a CPA and says so in its header.
- **Do not hide an assumption.** Bracket, business type, excluded state taxes, deductions not applied — list them all so the accountant has the levers.
- **Do not merge payees automatically.** "John Smith" and "John A. Smith" get flagged for a human.
- **Do not file anything, ever.**
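
The payee rule can be sketched as a check that flags and never merges. Matching on first and last name token is an assumed heuristic, and `flag_possible_duplicates` is a hypothetical helper.

```python
import re
from collections import defaultdict


def flag_possible_duplicates(payees: list[str]) -> list[list[str]]:
    # Hypothetical helper: returns groups for human review, changes nothing.
    groups: defaultdict[tuple[str, str], list[str]] = defaultdict(list)
    for name in dict.fromkeys(payees):  # drop exact repeats, keep order
        tokens = re.findall(r"[a-z0-9]+", name.lower())
        if tokens:
            # Assumed heuristic: same first and last token is a possible match.
            groups[(tokens[0], tokens[-1])].append(name)
    return [names for names in groups.values() if len(names) > 1]


flags = flag_possible_duplicates(["John Smith", "John A. Smith", "Acme Plumbing"])
print(flags)  # [['John Smith', 'John A. Smith']]
```

The heuristic misses nicknames and misspellings, so an empty result does not prove the payee list is clean.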

## Output

**Deliver the accountant packet per the owner's stored output preference — never default to a markdown file.** Check the `## Business context` block's `Output preference` (shared style guide rule, `../../shared/artifact-style.md`):

- **Visual artifact (the default):** render the packet cover as an HTML page in the house style — the estimate as the lead stat tile with its due date, the assumptions table, and the accountant checklist as rows. Open with the not-tax-advice line. The packet documents themselves keep their formats.
- **docx / md / notion / canva preference:** deliver the same content in that form: a DOCX or markdown file, a Notion page created via the connector (named destination, never overwriting), or a Canva Doc created via the Canva connector (a new design each run, named with the date; tables become lists). If Notion or Canva is not connected, fall back to the visual artifact and tell the owner why.
- **Best for skill preference:** use the visual artifact, since this output is a review page for the owner before it goes to the accountant.
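
These routing rules can be sketched as a single function. The `choose_delivery` helper and the lowercase preference strings are assumptions about how the stored value is written.

```python
def choose_delivery(preference: str, connected: set[str]) -> tuple[str, str]:
    # Hypothetical helper: returns (format, reason to tell the owner).
    if preference in ("docx", "md"):
        return preference, ""  # file formats need no connector
    if preference in ("notion", "canva"):
        if preference in connected:
            return preference, ""
        # Fall back, and keep the reason so it can be stated.
        return "visual artifact", f"{preference.title()} is not connected"
    # No stored preference, visual artifact, or best for skill.
    return "visual artifact", ""


print(choose_delivery("notion", {"quickbooks"}))
# ('visual artifact', 'Notion is not connected')
```

Markdown is reachable only through an explicit `md` preference, never as a fallback.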

End with a next-steps checklist for the accountant: missing W-9s to collect, assumptions to verify, open book items that could move the number, and the deadlines to hit.

Then one short close: the packet is ready for the accountant, built on closed books. The natural next step is "cash forecast" — `cash-flow-snapshot` shows whether the estimated payment clears on its due date. Also nearby: "close the month" (`/close-month`) to keep the next quarter's estimate on reconciled numbers, and "build me a report" (`report-builder`) to track the tax set-aside over time. Offer at most three, and skip any offer the owner already declined this session.

## Using a tool that isn't listed

The connectors named in this skill are the tested paths, not a wall. If the owner wants this flow to use a tool that isn't connected or listed, offer `build-connector` — it checks the connector directory first and connects through Zapier otherwise, never hand-building against a raw API. Once the connection exists, the tool joins this skill like any other optional connector, under the same approval gates.
