---
name: tax-season-organizer
description: >
  Prepares tax-season materials for the owner's accountant, not tax advice.
  US federal tax; a non-US business gets its closed-books packet instead. Two
  modes: (1) quarterly estimated tax from YTD net income in the ledger (MYOB,
  NetSuite, QuickBooks, Xero, or Zoho Books); (2) year-end 1099 prep, scanning
  the ledger, PayPal, and Stripe for contractors paid USD 600 or more and
  building a 1099-NEC list with missing W-9 flags.

  Any tax request routes first to /tax-prep, which confirms the books are
  closed and reconciled before running this skill. Use this skill directly
  only when the owner says the period's books are already closed: "books are
  closed, now do the 1099s," "run the quarterly estimate off the closed
  numbers," or "just the contractor W-9 list."
---

# Tax Season Organizer

> **Framing:** This skill produces prep material for a CPA, not tax advice. Say so early
> and state every assumption explicitly so the accountant can adjust.

## Quick start

Determine which mode the user needs, pull the relevant data, calculate or compile,
and deliver a structured document the accountant can work from directly.

```
User: "what do I owe for estimated taxes this quarter?"
→ Pull YTD P&L from the connected ledger
→ Annualize net profit, then calculate estimated federal income tax + SE tax
→ Subtract payments already made this year
→ Show Q-specific amount due with due date and assumptions stated
→ Output: "Estimated Q2 payment due June 16: USD X — see full breakdown below"

User: "I need to send out 1099s"
→ Pull all contractor/vendor payments from the ledger + PayPal + Stripe
→ Identify contractors paid ≥ USD 600 in the tax year
→ Flag records missing W-9 / EIN
→ Output: 1099-NEC candidate list + missing W-9 action list
```

## Step 0 — Check the country first

Both paths below are **US federal tax**: self-employment tax, the federal bracket table, 1099-NEC and W-9. Before choosing a mode, read `Country` from the `## Business context` block (rule: `../../shared/currency-and-locale.md`). If it is absent, ask.

- **US** → continue to Determine mode.
- **Anything else** → say so in one line and stop the US math: *"The quarterly-estimate and 1099 paths here are built for US federal tax. Your books are in the UK, so I'll get your closed-books packet ready for your accountant instead of a US estimate."* Then offer `/close-month` for the periods in scope. Do not run a US calculation on a non-US business, and do not relabel one as a generic estimate.

Label every amount in the output with the business's currency code. The USD 600 threshold comes from US law, so name it as a US rule wherever it appears.
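The country check has three outcomes, and a missing value must not fall through to either of the other two. A minimal sketch, assuming `Country` arrives as free text; the function name, the return labels, and the accepted US spellings are hypothetical.

```python
from typing import Optional

# Assumption: these are the spellings that count as the US.
US_LABELS = {"US", "USA", "UNITED STATES"}


def country_gate(country: Optional[str]) -> str:
    """Hypothetical helper: pick the next action from the Country field."""
    if country is None or not country.strip():
        return "ask"  # absent or blank: ask the owner, never guess
    if country.strip().upper() in US_LABELS:
        return "continue"  # go on to Determine mode
    return "offer_close_month"  # non-US: stop the US math
```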

## Determine mode

Read the user's message and context to decide which path applies:

- **Quarterly estimate:** keywords include estimated payment, quarterly taxes, how much to set aside, safe harbor, Q1/Q2/Q3/Q4
- **Year-end 1099 prep:** keywords include 1099, 1099-NEC, year-end, contractors, W-9, send 1099s, file 1099s
- **Combined:** some users ask for a "year-end summary" and need both. Run 1099 prep first, since it drives the most action items, then the quarterly estimate.

If the intent is ambiguous, ask: "Are you looking at your estimated tax payment for this quarter, or are you preparing 1099s for your contractors — or both?"
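The routing rules can be sketched as a keyword match that returns the paths in run order. This is only a rough first pass, since conversation context should still win over keywords. The function name is hypothetical, and the "estimated tax" phrase and prefix matching (so plurals also hit) are assumptions.

```python
import re

# Prefix matches, so "1099s" and "contractors" also hit.
# Assumption: "estimated tax" is added to the listed quarterly keywords.
QUARTERLY = re.compile(
    r"\b(estimated (payment|tax)|quarterly tax|set aside|safe harbor|q[1-4]\b)"
)
YEAR_END = re.compile(r"\b(1099(?!\d)|year-end|contractor|w-9)")


def choose_modes(message: str) -> list:
    """Hypothetical router: return paths in run order; an empty list means ask."""
    text = message.lower()
    combined = "year-end summary" in text
    modes = []
    if combined or YEAR_END.search(text):
        modes.append("1099")  # runs first: it drives the most action items
    if combined or QUARTERLY.search(text):
        modes.append("quarterly")
    return modes
```

An empty result is the cue to ask the clarifying question instead of picking a default path.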

---

## Path 1: Quarterly estimated tax

### 1. Pull YTD financials

Use the connected ledger (MYOB, NetSuite, QuickBooks, Xero, or Zoho Books — peers, per `../../shared/connector-neutrality.md`) to pull a Profit & Loss report from January 1 of the current year through the last day of the most recently completed quarter. Capture:
- **Gross revenue** (total income)
- **Total expenses** (operating expenses, COGS, etc.)
- **Net ordinary income** = revenue − expenses

If no ledger is connected, ask the user to upload a P&L as CSV or paste the key numbers. For field names and query approach per ledger, see [reference/connector-queries.md](reference/connector-queries.md).
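The report window also fixes the months-elapsed count used later, so it is worth deriving both from one date. A minimal sketch, assuming a calendar tax year and calendar quarters; `ytd_window` is a hypothetical name.

```python
from datetime import date, timedelta


def ytd_window(today: date):
    """Hypothetical helper: (start, end, months_elapsed) for the P&L pull.

    Assumption: calendar tax year and calendar quarters.
    """
    # First month of the quarter in progress: 1, 4, 7, or 10.
    current_quarter_month = 3 * ((today.month - 1) // 3) + 1
    # The day before that quarter began closes the last completed quarter.
    end = date(today.year, current_quarter_month, 1) - timedelta(days=1)
    if end.year < today.year:
        return None  # no quarter of this year is complete yet
    return date(today.year, 1, 1), end, end.month
```

A `None` result (any date from January through March) is a cue to confirm with the owner which tax year and period they mean.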

### 2. Ask about prior estimated payments

Before calculating, ask: "How much have you already paid in estimated taxes so far this year?" If the user doesn't know, note that you'll calculate total liability — they can subtract payments themselves or check with their accountant.

### 3. Calculate estimated liability

See [reference/calculation-assumptions.md](reference/calculation-assumptions.md) for the full math and the assumptions table you must include in output.

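**First, annualize.** The math runs on projected full-year net profit, not YTD:
`annualized net = YTD net ÷ months elapsed × 12`, where months elapsed is the number of
months the P&L covers. Show both figures, labeled. For a seasonal business, ask the owner
what they expect for the full year rather than straight-lining.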
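A minimal sketch of the straight-line projection, assuming amounts are held as `Decimal` and rounded half-up to the cent; the function name and the sample figure are hypothetical.

```python
from decimal import Decimal, ROUND_HALF_UP

CENT = Decimal("0.01")


def annualize(ytd_net: Decimal, months_elapsed: int) -> Decimal:
    """Hypothetical helper: project YTD net profit to twelve months."""
    if not 1 <= months_elapsed <= 12:
        raise ValueError("months_elapsed must be between 1 and 12")
    # Multiply before dividing so rounding happens once, at the end.
    return (ytd_net * 12 / months_elapsed).quantize(CENT, rounding=ROUND_HALF_UP)


# Illustrative figure only: USD 30,000 of net profit over one quarter.
print(annualize(Decimal("30000"), 3))  # 120000.00
```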

Short version, all six steps running on **annualized** net profit:
1. **SE tax** = annualized net profit × 0.9235 × 0.153 (then halve it — the deductible half offsets income)
2. **Adjusted net** = annualized net profit − (SE tax / 2)
3. **Federal income tax** = apply the bracket rate appropriate to the user's business type and estimated annual income (default to 22% unless the user tells you their bracket; note this assumption explicitly)
4. **Total annual liability** = federal income tax + SE tax
5. **Quarterly payment** = (total annual liability − payments made) ÷ quarters still ahead
6. **Safe harbor check** — note whether the user should verify against prior-year tax (100% of prior year, or 110% if AGI > USD 150k)
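The six steps can be sketched in code to make the order of operations concrete. This assumes SE earnings stay under the Social Security wage base, one flat bracket rate applies to all adjusted net, and the filer does not file separately from a spouse. Function names and sample figures are hypothetical, and the reference file remains the source for the full math.

```python
from decimal import Decimal, ROUND_HALF_UP

ZERO = Decimal("0")


def money(value: Decimal) -> Decimal:
    """Round half-up to the cent, for display only."""
    return value.quantize(Decimal("0.01"), rounding=ROUND_HALF_UP)


def estimate(annual_net, paid, quarters_ahead, rate=Decimal("0.22")):
    """Hypothetical helper for steps 1 to 5, on annualized net profit."""
    if quarters_ahead < 1:
        raise ValueError("no quarters left: the balance is due with the return")
    net = max(annual_net, ZERO)  # assumption: a projected loss yields zero tax here
    # Assumption: earnings are under the wage base, so 15.3% applies throughout.
    se_tax = net * Decimal("0.9235") * Decimal("0.153")
    adjusted = net - se_tax / 2  # only the deduction is halved, not the tax owed
    income_tax = adjusted * rate  # assumption: one flat bracket rate
    total = income_tax + se_tax
    payment = max(total - paid, ZERO) / quarters_ahead
    return {
        "se_tax": money(se_tax),
        "income_tax": money(income_tax),
        "total": money(total),
        "payment": money(payment),
    }


def safe_harbor(prior_tax, prior_agi):
    """Step 6: prior-year target (assumption: the USD 150k line applies)."""
    factor = Decimal("1.10") if prior_agi > 150_000 else Decimal("1.00")
    return money(prior_tax * factor)


# Illustrative figures: USD 120,000 annualized, USD 10,000 paid, 3 quarters ahead.
result = estimate(Decimal("120000"), Decimal("10000"), 3)
print(result["total"], result["payment"])  # 41490.36 10496.79
```

Intermediate values stay unrounded, so the displayed total does not drift from cent-level rounding at each step.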

**If a due date has already passed unpaid**, name it and show the catch-up amount on its
own line, separate from the next payment. Leave penalty and interest to the accountant:
flag that they apply, but never estimate them. If no quarters are left, the remaining
balance is due with the return.

### 4. State assumptions and deliver output

The full section-by-section document structure is in
[reference/output-formats.md](reference/output-formats.md).

Two things that are not negotiable: the **tax year appears in the header**, and the
**Assumptions section lists every assumption** — bracket rate, business structure, state
taxes excluded, deductible SE half, and the deductions not applied. The accountant adjusts
from those levers, so leaving one out costs them a rebuild.

---

## Path 2: Year-end 1099 prep

### 1. Pull contractor payments from all sources

Query each connected source for **all payments made to individuals or businesses for services** in the tax year, plus the rent, legal, and prize or award payments that step 3 screens. Do not include payments for goods, refunds, or internal transfers.

**The ledger — try the live connector first, fall back to a CSV export.** QuickBooks
may return only category-level totals with no payee breakdown, in which case you need the
user to export a Transaction List by Vendor. Xero supplies bills and payments by contact,
and a 1099 report summary for US organisations. The detection logic, the exact wording to
ask with, and the column mapping per ledger are in
[reference/connector-queries.md](reference/connector-queries.md).

**PayPal:** Pull all "Goods & Services" payments sent. PayPal issues its own 1099-K to contractors above the 1099-K reporting threshold, so flag these payments separately in the output and let the accountant determine whether a 1099-NEC is also needed.

**Stripe:** Pull all transfers/payouts made to external parties. Same 1099-K caveat as PayPal applies.

**Square:** The connector exposes no payments to external parties (payouts go to the owner's own bank, and contractor pay lives in Square Payroll, which the connector does not reach). List Square as a source with nothing to contribute rather than dropping it silently; its 1099-K note applies to the business's own receipts. Detail in [reference/connector-queries.md](reference/connector-queries.md).

**Desktop/CSV:** If the user uploads a CSV directly (without going through QuickBooks export), map columns: payee name, amount, date, payment method, EIN/SSN status.
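A minimal sketch of the column mapping for an uploaded CSV. The header aliases, field names, and functions are hypothetical, and it assumes every row has a positive amount written as a plain number with an optional `$` and thousands commas.

```python
import csv
import io
from decimal import Decimal

# Assumption: header spellings worth recognizing; extend per upload.
ALIASES = {
    "payee": ("payee name", "payee", "vendor", "name"),
    "amount": ("amount", "total"),
    "date": ("date",),
    "method": ("payment method", "method"),
    "tin_status": ("ein/ssn status", "tin status"),
}


def read_payments(text: str) -> list:
    """Hypothetical helper: normalize CSV rows to the five mapped fields."""
    reader = csv.DictReader(io.StringIO(text))
    lookup = {h.strip().lower(): h for h in reader.fieldnames or []}
    # First matching header per field, or None if the upload lacks it.
    mapping = {
        field: next((lookup[n] for n in names if n in lookup), None)
        for field, names in ALIASES.items()
    }
    missing = [f for f in ("payee", "amount") if mapping[f] is None]
    if missing:
        raise ValueError(f"ask the user which columns hold: {', '.join(missing)}")
    rows = []
    for raw in reader:
        # Only mapped columns are copied; any other column is dropped.
        row = {f: (raw[c] or "").strip() if c else None for f, c in mapping.items()}
        row["amount"] = Decimal(row["amount"].replace("$", "").replace(",", ""))
        rows.append(row)
    return rows
```

A `None` in `tin_status` means the upload had no such column, which corresponds to the Unknown W-9 status rather than Missing.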

### 2. Aggregate by payee

Combine the sources and sum payments by individual or business entity. Check names for likely duplicates ("John Smith" vs "John A. Smith") and flag them for human review rather than auto-merging.
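A minimal sketch of summing by exact name while only flagging near matches. The matching heuristic (ignore case, periods, commas, and single-letter initials) is an assumption and will miss nicknames and trade names; the function names and amounts are hypothetical.

```python
from collections import defaultdict
from decimal import Decimal
from itertools import combinations


def aggregate(payments) -> dict:
    """Sum (name, amount) pairs by exact name; nothing is auto-merged."""
    totals = defaultdict(Decimal)
    for name, amount in payments:
        totals[name.strip()] += amount
    return dict(totals)


def name_key(name: str) -> tuple:
    """Assumed heuristic: drop case, periods, commas, and single initials."""
    tokens = name.lower().replace(".", " ").replace(",", " ").split()
    return tuple(t for t in tokens if len(t) > 1)


def likely_duplicates(totals: dict) -> list:
    """Pairs of distinct names that share a key, for human review."""
    return [
        (a, b)
        for a, b in combinations(sorted(totals), 2)
        if name_key(a) == name_key(b)
    ]


totals = aggregate([
    ("John Smith", Decimal("350")),
    ("John A. Smith", Decimal("300")),
])
print(likely_duplicates(totals))  # [('John A. Smith', 'John Smith')]
```

The flag matters most in a case like this one: neither record reaches USD 600 alone, but together they total USD 650 if they are the same person.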

### 3. Apply the USD 600 threshold

- **Flag for 1099-NEC:** any payee paid ≥ USD 600 for services (contractors, freelancers, consultants)
- **Flag for 1099-MISC:** any payee paid ≥ USD 600 for rent, attorney fees, prizes/awards
- **Near-threshold alert:** flag payees paid USD 400–USD 599 — close to the threshold, accountant may want to verify

Corporations (Inc., Corp., LLC taxed as C or S corp) generally do not need a 1099-NEC — note this but flag for accountant confirmation.
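The threshold rules can be sketched as a small classifier. The category labels, return values, and function name are hypothetical. The threshold is a parameter so it can be set per tax year, and any category not listed is routed to the accountant instead of being guessed.

```python
from decimal import Decimal

# Hypothetical category labels mapped to the form they suggest.
FORM_BY_CATEGORY = {"services": "1099-NEC", "rent": "1099-MISC",
                    "attorney": "1099-MISC", "prize": "1099-MISC"}


def classify(total, category, is_corporation=False,
             threshold=Decimal("600"), near=Decimal("400")):
    """Hypothetical helper: return (flag, notes) for one aggregated payee."""
    if total < near:
        return None, []
    if total < threshold:
        return "near-threshold", []  # covers 400.00 through 599.99
    flag = FORM_BY_CATEGORY.get(category, "accountant review")
    notes = []
    if is_corporation:
        # Note the possible exemption but keep the payee on the list.
        notes.append("corporation: confirm exemption with accountant")
    return flag, notes
```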

### 4. Check W-9 status

For each flagged payee, note whether a W-9 / EIN is on file in the ledger. Mark as:
- ✅ W-9 on file (EIN/SSN recorded in the ledger's vendor or contact record)
- ⚠️ Missing — W-9 not on file; must collect before filing
- ❓ Unknown — cannot determine from available data
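The distinction to preserve is Missing (the record was checked and has no tax ID) versus Unknown (the source cannot say). A minimal sketch, assuming each vendor record has been reduced to a hypothetical `tax_id_on_file` flag so the ID itself is never carried along.

```python
from typing import Optional


def w9_status(record: Optional[dict]) -> str:
    """Hypothetical helper: map a vendor record to one of three statuses."""
    # Assumption: tax_id_on_file is True, False, or absent; never the ID itself.
    flag = None if record is None else record.get("tax_id_on_file")
    if flag is None:
        return "unknown"  # no record, or the source does not expose the field
    return "on_file" if flag else "missing"


def missing_w9_list(flagged: dict) -> list:
    """Names of flagged payees whose W-9 still has to be collected."""
    return sorted(name for name, rec in flagged.items() if w9_status(rec) == "missing")
```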

### 5. Deliver the 1099 prep package

The full section-by-section structure is in
[reference/output-formats.md](reference/output-formats.md).

Two parts carry the most weight: the **missing-W-9 action list**, because missing W-9s
block filing and the 1099-NEC deadline is January 31 (the next business day when that
date falls on a weekend or holiday), and the **payment processor note**, because a
contractor paid only through PayPal or Stripe may already be getting a 1099-K and the
accountant has to decide whether a 1099-NEC is also needed.

---

## Guardrails

- **Name the tax year in every output.** The brackets, wage base, and due dates in
  [reference/calculation-assumptions.md](reference/calculation-assumptions.md) are
  **2025 figures**. Preparing a different year: say so loudly before showing any number,
  then cite current figures from IRS.gov or ask the owner. **Never invent a bracket,
  a wage base, or a due date.**
- **Not tax advice.** Open every deliverable with this: "Prepared for review by your accountant — not tax advice." Include it in the document header, not just in chat.
- **State every assumption.** If you assumed a 22% bracket, say so. If you excluded state taxes, say so. The accountant will adjust; give them the levers.
- **Don't merge payees automatically.** Flag likely duplicates for human review.
- **Don't file anything.** The output is prep material. Filing is out of scope.
- **Corporation exemption is a judgment call.** Note it; don't auto-exclude.
- **Never reproduce a contractor's SSN or a full bank or card number** in the packet, the chat, or a rendered page. A business EIN on a 1099 is the one designed exception (`../../shared/personal-data.md`).
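The personal-data guardrail can be backed by a last-pass scrub of any text headed for output. This is a sketch of a regex backstop, not a substitute for leaving those fields out in the first place. The patterns and function name are assumptions, and they will miss formats not listed here.

```python
import re

# Assumed formats. A hyphenated EIN (NN-NNNNNNN) matches none of them and is kept.
SENSITIVE = re.compile(
    r"\b\d{3}-\d{2}-\d{4}\b"          # hyphenated SSN
    r"|\b\d{4}(?:[ -]\d{4}){3}\b"     # 16-digit card number in groups of four
    r"|\b\d{8,}\b"                    # long digit run: bank number or bare SSN
)


def scrub(text: str) -> str:
    """Hypothetical helper: replace each sensitive match with a placeholder."""
    return SENSITIVE.sub("[redacted]", text)


# Dummy identifiers only.
print(scrub("SSN 000-12-3456, EIN 12-3456789"))  # SSN [redacted], EIN 12-3456789
```

An EIN written without its hyphen is redacted too, which errs on the safe side because nine bare digits could be an SSN.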

## More sources

- **Gusto** — payroll actually run: wages, withholdings, and contractor payments. This deepens both modes — quarterly estimates stop guessing at payroll figures, and 1099 prep can reconcile contractor payments against what Gusto already filed. When Gusto shows a 1099 was already issued for a payee, flag it rather than double-preparing.
- **Xero** — P&L for the quarterly path; bills and payments by contact for the payee list; and, for a US organisation, a 1099 report summary that is the expected output of Path 2 in one read. Queries in `reference/connector-queries.md`.
- **Ramp, Expensify** — card spend and expense detail for the deduction side of the quarterly estimate, and vendor payment detail that helps confirm the 1099 list is complete. Expensify's receipt filter finds the expenses that will not survive substantiation, which is the flag an accountant most wants before filing.
- **MYOB** — P&L only, for MYOB shops. Read-only, three financial years of history, **and no contractor or vendor payee detail** — so it feeds the quarterly estimate and plays no part in 1099 prep.

Same tax math, same accountant packet. More sources, fewer assumptions to state.

## Output

**Deliver the estimate or 1099 package per the owner's stored output preference — never default to a markdown file.** Check the `## Business context` block's `Output preference` (shared style guide rule, `../../shared/artifact-style.md`):

- **Visual artifact (the default):** render the summary as an HTML page in the house style — the estimate or 1099 count as the lead stat tile, the assumptions table, missing W-9s as rows with a pill each, and the deadline up top. Open with the not-tax-advice line. The accountant documents themselves keep the structure in `reference/output-formats.md`.
- **docx / md / notion / canva preference:** deliver the same content in that form — a DOCX or markdown file, a Notion page created via the connector (named destination, never overwriting), or a Canva Doc created via the Canva connector (a new design each run, named with the date; tables become lists); fall back to the visual artifact if Notion or Canva is not connected — and say that is why.
- **Best for skill:** use the visual artifact — this output is a status page over accountant-bound documents.

## After the packet

The estimate or the 1099 package is in the accountant's hands, assumptions stated. The natural next step is "close the month" — `/close-month` keeps the next estimate running on reconciled numbers instead of the raw register. Also nearby: "cash forecast" (`cash-flow-snapshot`) to confirm the payment clears on its due date, and "who owes me money" (`invoice-chase`) if collections need to cover it. Offer at most three, and skip any offer the owner already declined this session.

## Reference files

- [reference/calculation-assumptions.md](reference/calculation-assumptions.md) — full tax math, 2025 bracket table, SE tax walkthrough, YTD-vs-annualized, missed quarters
- [reference/output-formats.md](reference/output-formats.md) — document structure for both the quarterly summary and the 1099 package
- [reference/connector-queries.md](reference/connector-queries.md) — how to pull data from each ledger (MYOB, NetSuite, QuickBooks, Xero, Zoho Books), PayPal, Square, and Stripe, including the vendor-level fallback
- [reference/gotchas.md](reference/gotchas.md) — Good / Bad patterns for common failure modes
- [reference/examples/quarterly-estimate.md](reference/examples/quarterly-estimate.md) — worked quarterly estimate example
- [reference/examples/year-end-1099.md](reference/examples/year-end-1099.md) — worked year-end 1099 prep example

## Using a tool that isn't listed

The connectors named in this skill are the tested paths, not a wall. If the owner wants this flow to use a tool that isn't connected or listed, offer `build-connector` — it checks the connector directory first and connects through Zapier otherwise, never hand-building against a raw API. Once the connection exists, the tool joins this skill like any other optional connector, under the same approval gates.
