# Tax Calculation Assumptions — figures are for the 2025 tax year

This file documents the math and assumptions used in quarterly estimated tax calculations.
Always surface these assumptions in the output so the accountant can adjust.

> **Every rate, bracket, wage base, and due date below is a 2025 figure.** The math
> does not go stale; the numbers do. Before using any number from this file, check it
> against the tax year the owner is actually asking about.
>
> **If the tax year in question is not 2025:** do not quietly reuse these figures and
> do not invent replacements. Say so in the output, in plain words addressed to the owner:
>
> > "The bracket, wage base, and due dates I used are 2025 figures and you're asking
> > about <year>. Those change every year. Either give me the current numbers, or
> > treat everything below as a rough shape and let your accountant put the real
> > figures in."
>
> If a current-year figure can be fetched from an authoritative source (IRS.gov or a
> published IRS revenue procedure), use it and cite where it came from and the date
> fetched. Otherwise the fallback is asking the owner, never guessing. A bracket table
> invented from memory looks exactly like a real one on the page.
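
The year check can be sketched as a small guard that runs before any figure is used. The
names `FIGURES_TAX_YEAR` and `stale_figures_notice` are hypothetical; the wording is the
notice quoted above.

```python
from typing import Optional

FIGURES_TAX_YEAR = 2025  # hypothetical name: the year every number in this file belongs to


def stale_figures_notice(requested_year: int) -> Optional[str]:
    """Hypothetical helper: return the warning to show, or None when the years match."""
    if requested_year == FIGURES_TAX_YEAR:
        return None
    # No replacement figures are guessed; the owner is told and asked instead.
    return (
        f"The bracket, wage base, and due dates I used are {FIGURES_TAX_YEAR} figures "
        f"and you're asking about {requested_year}. Those change every year. Either give "
        "me the current numbers, or treat everything below as a rough shape and let "
        "your accountant put the real figures in."
    )


print(stale_figures_notice(2025))  # None
```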

---

## Self-employment (SE) tax

SE tax applies to sole proprietors, single-member LLCs, and partners. It does **not** apply
to S-corp owners on their W-2 wages (only on distributions — and even that varies).

**Formula:**
```
SE tax base     = net profit × 92.35%
                  (the 7.65% reduction accounts for the employer-equivalent deduction)
SE tax          = min(SE tax base, wage base) × 12.4%   (Social Security, capped)
                  + SE tax base × 2.9%                  (Medicare, uncapped)
                  Note: the wage base is USD 176,100 for 2025; at or below it,
                  this equals SE tax base × 15.3%
Deductible half = SE tax ÷ 2   ← reduces taxable income
```

**Example:**
```
Net profit:      USD 80,000
SE tax base:     USD 80,000 × 92.35% = USD 73,880
SE tax:          USD 73,880 × 15.3%  = USD 11,304
Deductible half: USD 11,304 ÷ 2      = USD 5,652
```
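
A minimal sketch of the same math with the wage-base cap applied, assuming the owner has no
W-2 wages using up part of the wage base and ignoring the Additional Medicare Tax on high
earners. The function name `se_tax` and the USD 200,000 input are hypothetical.

```python
from decimal import Decimal
from typing import Tuple

SE_BASE_FACTOR = Decimal("0.9235")
SS_RATE = Decimal("0.124")        # Social Security, capped at the wage base
MEDICARE_RATE = Decimal("0.029")  # Medicare, no cap
WAGE_BASE = Decimal("176100")     # 2025 figure; confirm for the year in question


def se_tax(net_profit: Decimal) -> Tuple[Decimal, Decimal]:
    """Hypothetical helper: return (SE tax, deductible half)."""
    # Assumption: a loss produces no SE tax, and there are no W-2 wages.
    base = max(net_profit, Decimal(0)) * SE_BASE_FACTOR
    tax = min(base, WAGE_BASE) * SS_RATE + base * MEDICARE_RATE
    return tax, tax / 2


tax, half = se_tax(Decimal("80000"))
print(round(tax), round(half))               # 11304 5652
print(round(se_tax(Decimal("200000"))[0]))   # 27193
```

At USD 200,000 of net profit the base (USD 184,700) is over the cap, so a straight 15.3%
would give USD 28,259 and overstate SE tax by about USD 1,066.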

---

## Federal income tax estimate

### Business types and how they're taxed

| Business type | How income is taxed | SE tax applies? |
|--------------|---------------------|-----------------|
| Sole proprietor / single-member LLC | Schedule C → personal 1040 | Yes |
| Partnership / multi-member LLC | Schedule K-1 → personal 1040 | Yes (on earned income) |
| S-corporation | W-2 wages + K-1 distributions → 1040 | On wages only |
| C-corporation | Separate corporate return | No (payroll taxes instead) |

Default assumption: **sole proprietor** unless the user specifies otherwise. Always state this.

### Federal income tax brackets (2025 tax year, single filer)

| Taxable income | Rate |
|---------------|------|
| USD 0 – USD 11,925 | 10% |
| USD 11,926 – USD 48,475 | 12% |
| USD 48,476 – USD 103,350 | 22% |
| USD 103,351 – USD 197,300 | 24% |
| USD 197,301 – USD 250,525 | 32% |
| USD 250,526 – USD 626,350 | 35% |
| Over USD 626,350 | 37% |

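**For a rough estimate**, apply a single flat rate to adjusted net income. Use 22% as the
default for most SMB owners unless the user gives you more info. 22% is a marginal bracket
rate, so applied to every dollar it runs high for income in or below that bracket. Note this
assumption explicitly.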
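
To see how far the 22% shortcut can sit from the bracket table, here is a minimal sketch
that taxes each slice of income at its own rate, assuming a single filer and 2025 brackets.
The name `bracket_tax` and the USD 70,000 input are hypothetical.

```python
from decimal import Decimal

# (top of bracket, rate) for 2025, single filer; None marks the open-ended top bracket
BRACKETS = [
    (Decimal("11925"), Decimal("0.10")),
    (Decimal("48475"), Decimal("0.12")),
    (Decimal("103350"), Decimal("0.22")),
    (Decimal("197300"), Decimal("0.24")),
    (Decimal("250525"), Decimal("0.32")),
    (Decimal("626350"), Decimal("0.35")),
    (None, Decimal("0.37")),
]


def bracket_tax(taxable: Decimal) -> Decimal:
    """Hypothetical helper: tax each slice of income at that slice's rate."""
    tax = Decimal(0)
    lower = Decimal(0)
    for upper, rate in BRACKETS:
        top = taxable if upper is None else min(taxable, upper)
        if top <= lower:  # all income has already been taxed
            break
        tax += (top - lower) * rate
        lower = top
    return tax


taxable = Decimal("70000")          # hypothetical taxable income
print(bracket_tax(taxable))         # 10314.00
print(taxable * Decimal("0.22"))    # 15400.00
```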

**Adjusted net income** (for tax calculation):
```
Adjusted net = net profit − (SE tax ÷ 2) − QBI deduction (if applicable)
```
The QBI deduction (up to 20% of qualified business income) is significant for many SMBs, but
the base estimate treats it as zero. Say so in the output and leave it for the accountant to
apply.
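
Carrying the USD 80,000 SE tax example one step further, this sketch computes adjusted net
and the rough income tax, assuming the 22% default rate and no QBI deduction. The function
name `adjusted_net` is hypothetical.

```python
from decimal import Decimal

DEFAULT_RATE = Decimal("0.22")  # assumption: the rough-estimate default rate


def adjusted_net(net_profit: Decimal, se_tax: Decimal,
                 qbi_deduction: Decimal = Decimal(0)) -> Decimal:
    """Hypothetical helper: QBI defaults to zero because the base estimate excludes it."""
    return net_profit - se_tax / 2 - qbi_deduction


se_tax = Decimal("11304")  # rounded SE tax on USD 80,000 of net profit
adjusted = adjusted_net(Decimal("80000"), se_tax)
income_tax = adjusted * DEFAULT_RATE
print(adjusted)              # 74348
print(income_tax)            # 16356.56
print(income_tax + se_tax)   # 27660.56, rough annual federal liability
```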

---

## YTD net profit vs. annualized net profit

These are two different numbers and mixing them up is the easiest way to hand an
owner a wrong figure. Be explicit about which one each line uses.

- **YTD net profit** — what the books actually show from January 1 through the end
  of the last completed quarter. A fact.
- **Annualized net profit** — YTD net profit projected across the full year. An
  estimate, and only ever an estimate.

```
annualized_net = YTD_net ÷ months_elapsed × 12
```

**The tax math runs on the annualized figure**, because SE tax, the bracket, and the
wage base all apply to a full year of income. Run SE tax and federal income tax on
annualized net, then divide the resulting annual liability across quarters.

**Show both numbers, always labeled**, so the owner can see the projection for what
it is:

```
YTD net profit (Jan 1 – Jun 30):   USD 64,000   actual, from the books
Annualized net profit:            USD 128,000   projected, YTD ÷ 6 months × 12
```

Straight-line annualizing assumes the rest of the year looks like the part already
banked. For a seasonal business that is simply wrong. **Ask once** whether the year
runs evenly, and if it does not, use the owner's own sense of the full year and label
it "owner estimate, not projected from YTD."
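
One way to wire these rules together: pick the full-year figure, keep its label attached,
and only then run the tax math. This is a sketch assuming a sole proprietor, the 22% default
rate, no QBI deduction, and four equal payments. Both function names are hypothetical.

```python
from decimal import Decimal
from typing import Optional, Tuple

WAGE_BASE = Decimal("176100")   # 2025 figure
DEFAULT_RATE = Decimal("0.22")  # assumption: the rough-estimate default rate


def full_year_net(ytd_net: Decimal, months_elapsed: int,
                  owner_estimate: Optional[Decimal] = None) -> Tuple[Decimal, str]:
    """Hypothetical helper: return the full-year figure and the label to show with it."""
    if owner_estimate is not None:  # seasonal business: use the owner's number
        return owner_estimate, "owner estimate, not projected from YTD"
    # Multiplying first gives the same value as YTD / months * 12
    projected = ytd_net * 12 / months_elapsed
    return projected, f"projected, YTD / {months_elapsed} months x 12"


def annual_liability(annual_net: Decimal) -> Decimal:
    """Hypothetical helper: SE tax plus rough income tax on a full-year figure."""
    base = annual_net * Decimal("0.9235")
    se_tax = min(base, WAGE_BASE) * Decimal("0.124") + base * Decimal("0.029")
    income_tax = (annual_net - se_tax / 2) * DEFAULT_RATE
    return se_tax + income_tax


annual_net, label = full_year_net(Decimal("64000"), 6)
total = annual_liability(annual_net)
print(annual_net, label)                 # 128000 projected, YTD / 6 months x 12
print(round(total), round(total / 4))    # 44256 11064
```

Returning the label alongside the number makes it harder to print a projection as if it
came from the books.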

---

## Quarterly due dates (2025 tax year)

| Quarter | Period covered | Payment due |
|---------|---------------|-------------|
| Q1 | Jan 1 – Mar 31 | April 15, 2025 |
| Q2 | Apr 1 – May 31 | June 16, 2025 |
| Q3 | Jun 1 – Aug 31 | September 15, 2025 |
| Q4 | Sep 1 – Dec 31 | January 15, 2026 |

A due date that falls on a weekend or legal holiday moves to the next business day, so the
dates differ from year to year. Confirm the current year's dates rather than carrying these
forward.
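
As a cross-check only, the shift can be sketched by starting from the 15th and rolling past
weekends and holidays. The function names are hypothetical, and the holiday set is an input
you would have to supply; the published IRS dates still decide.

```python
from datetime import date, timedelta
from typing import FrozenSet, List


def roll_forward(day: date, holidays: FrozenSet[date]) -> date:
    """Hypothetical helper: move past Saturdays, Sundays, and listed holidays."""
    while day.weekday() >= 5 or day in holidays:  # 5 = Saturday, 6 = Sunday
        day += timedelta(days=1)
    return day


def due_dates(tax_year: int, holidays: FrozenSet[date] = frozenset()) -> List[date]:
    """Hypothetical helper. Assumption: the caller supplies any legal holidays."""
    nominal = [
        date(tax_year, 4, 15),
        date(tax_year, 6, 15),
        date(tax_year, 9, 15),
        date(tax_year + 1, 1, 15),  # Q4 is paid in January of the next year
    ]
    return [roll_forward(day, holidays) for day in nominal]


print([day.isoformat() for day in due_dates(2025)])
# ['2025-04-15', '2025-06-16', '2025-09-15', '2026-01-15']
```

June 15, 2025 is a Sunday, which is why Q2 lands on June 16.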

---

## When a quarter has already been missed

Today's date can land past a due date with nothing paid against it. Do not fold a
missed quarter silently into the remaining ones — say it out loud, because a late
payment accrues interest and penalty from its own due date, not from the next one.

Handle it in three parts:

1. **Name what was missed.** "Q2 was due June 16 and I don't see a payment against
   it." Amount and date, not a vague warning.
2. **Show the catch-up separately from the going-forward number.** One line for what
   is late, one line for the next scheduled payment. Two decisions, two figures.
3. **Send the penalty question to the accountant.** Underpayment penalty and interest
   are computed per quarter on Form 2210 and depend on prior-year figures this skill
   does not have. Flag that it applies; never estimate the amount.

When dividing the unpaid liability across remaining quarters, count only quarters whose due
date is still ahead. If none are left, say the balance is due with the return and note the
filing deadline.
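
A minimal sketch of the two-figure split, assuming four equal installments and payments
credited to the earliest quarter first. The name `split_payments` and the dollar amounts are
hypothetical. It deliberately computes no penalty.

```python
from datetime import date
from decimal import Decimal
from typing import Dict, Optional, Tuple

DUE = {  # 2025 tax year
    "Q1": date(2025, 4, 15),
    "Q2": date(2025, 6, 16),
    "Q3": date(2025, 9, 15),
    "Q4": date(2026, 1, 15),
}


def split_payments(annual: Decimal, paid: Decimal,
                   today: date) -> Tuple[Dict[str, Decimal], Optional[Decimal]]:
    """Hypothetical helper: return (late amount per quarter, next scheduled payment)."""
    installment = annual / len(DUE)  # assumption: equal installments
    unapplied = paid
    missed = {}
    for quarter, due in DUE.items():
        if due < today:
            # Assumption: payments cover the earliest quarter first
            applied = min(unapplied, installment)
            unapplied -= applied
            if applied < installment:
                missed[quarter] = installment - applied

    quarters_ahead = sum(1 for due in DUE.values() if due >= today)
    if quarters_ahead == 0:
        return missed, None  # nothing left to schedule; balance is due with the return
    # The late amount is kept out of the going-forward figure
    remaining = max(annual - paid - sum(missed.values()), Decimal(0))
    return missed, remaining / quarters_ahead


missed, next_payment = split_payments(Decimal("40000"), Decimal("10000"), date(2025, 7, 1))
for quarter, amount in missed.items():
    print(f"{quarter} late: USD {amount:,.0f}")    # Q2 late: USD 10,000
print(f"Next payment: USD {next_payment:,.0f}")    # Next payment: USD 10,000
```

Folding Q2 into the remaining quarters would show USD 15,000 per quarter and hide that
USD 10,000 of it is already late.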

---

## Safe harbor rule

To avoid underpayment penalties, total estimated payments must be at least the lesser of:
- **100%** of prior year tax liability (or **110%** if prior year AGI exceeded USD 150,000)
- **90%** of current year tax liability

Always note this in output. The user's accountant should confirm prior-year tax figures.
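
The comparison can be sketched as follows, assuming a single filer and prior-year figures
the accountant has confirmed. The name `safe_harbor_minimum` and the sample amounts are
hypothetical.

```python
from decimal import Decimal

HIGH_AGI_THRESHOLD = Decimal("150000")  # assumption: single filer


def safe_harbor_minimum(prior_tax: Decimal, prior_agi: Decimal,
                        current_tax: Decimal) -> Decimal:
    """Hypothetical helper: smallest total payment that meets the safe harbor."""
    factor = Decimal("1.10") if prior_agi > HIGH_AGI_THRESHOLD else Decimal("1.00")
    return min(prior_tax * factor, current_tax * Decimal("0.90"))


# Hypothetical figures: prior-year tax 20,000, current-year estimate 30,000
print(safe_harbor_minimum(Decimal("20000"), Decimal("120000"), Decimal("30000")))  # 20000.00
print(safe_harbor_minimum(Decimal("20000"), Decimal("160000"), Decimal("30000")))  # 22000.00
```

Meeting the minimum avoids the penalty, not the tax: the rest is still due with the return.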

---

## What the estimate does NOT include

Always list these exclusions in every output:
- State and local income taxes
- QBI deduction (Section 199A — can reduce federal tax by up to 20%)
- Home office deduction
- Vehicle deductions
- Depreciation / Section 179
- Retirement contributions (SEP-IRA, Solo 401k) — can significantly reduce SE tax base
- Health insurance deduction for self-employed
- Prior-year net operating loss carryforward

These can meaningfully reduce the final number. Flag them so the accountant applies them.
