# Connector Query Guide

How to pull the right data from each connector for each mode. Ledgers are peers
(`../../../shared/connector-neutrality.md`): use whichever is connected. Both modes
(quarterly and year-end) cover US federal tax only; the country check in the skill's
Step 0 runs before any of this.

---

## Xero — Quarterly mode (P&L)

Call `get_profit_and_loss` for January 1 through the last day of the most recently
completed quarter. Capture the same three figures as the QuickBooks path: total income,
total expenses, and net profit.

Read `get_organisation_info` first if the business context has no Country or Currency:
it returns both, plus the base currency the P&L is in. `get_organisation_financial_year`
returns the year end. This path was built for a US organisation on a calendar year. A
non-calendar year end changes which months "YTD" covers, so resolve the dates once and
say which basis the estimate is on.
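
A minimal sketch of that date resolution, assuming the financial year ends on a month end
and that a quarter counts as completed only once its last day has passed. `ytd_range` is
a hypothetical helper, not a Xero tool.

```python
import calendar
from datetime import date


def ytd_range(today: date, fy_end_month: int = 12) -> tuple[date, date]:
    """Hypothetical helper: year start through the last completed quarter end."""
    fy_start_month = fy_end_month % 12 + 1
    # Whole months elapsed since the current financial year began (0 to 11).
    elapsed = (today.month - fy_start_month) % 12
    # Count months from year 0 so the arithmetic crosses year boundaries cleanly.
    fy_start = today.year * 12 + today.month - 1 - elapsed
    done = elapsed // 3 * 3  # months covered by completed quarters
    if done == 0:
        # Still in the first quarter: the last completed quarter closed the prior year.
        fy_start -= 12
        done = 12
    start_year, start_month0 = divmod(fy_start, 12)
    end_year, end_month0 = divmod(fy_start + done - 1, 12)
    last_day = calendar.monthrange(end_year, end_month0 + 1)[1]
    return (date(start_year, start_month0 + 1, 1),
            date(end_year, end_month0 + 1, last_day))


print(ytd_range(date(2025, 8, 14)))                  # Jan 1 to Jun 30, 2025
print(ytd_range(date(2025, 11, 5), fy_end_month=6))  # Jul 1 to Sep 30, 2025
```

The edge case to watch is a run during the first quarter, when the most recently completed
quarter belongs to the previous year.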

**Confirm each tool name in this section before the first live run.**

---

## Xero — Year-end mode (contractor payments)

Two reads, in this order:

1. **`get_1099_report_summary`**. For a US organisation, Xero already computes the
   1099 view: payees, totals for the year, and each contact's tax-ID status. This is the
   expected output of Path 2 in one call. Use it as the candidate list and skip to the
   W-9 check.
2. **`get_bills`** with `include_line_items=true`, status `PAID`, grouped by
   `contact.name`. Use it when the summary is unavailable, or to cross-check it.
   **Attribute each bill to the year it was paid, not the year it was dated:** 1099
   totals are by payment date, so a bill dated in December and paid in January belongs
   to the later year. Read the payment date from the bill's payments (or
   `fully_paid_on_date` where the connector exposes it), pull bills from both calendar
   years around the boundary, and sum per contact by payment year. Exclude bills coded
   to goods, refunds, and transfers.
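
The payment-year rule can be sketched as follows. The record shape (`contact`, `coding`,
`payments`) and the sample figures are assumptions for illustration, not the `get_bills`
schema.

```python
from collections import defaultdict
from datetime import date
from decimal import Decimal

EXCLUDED_CODING = {"goods", "refund", "transfer"}  # assumed labels


def totals_by_payment_year(bills: list[dict]) -> dict[tuple[str, int], Decimal]:
    """Sum payments per (contact, payment year); the bill date is never read."""
    totals = defaultdict(Decimal)
    for bill in bills:
        if bill["coding"] in EXCLUDED_CODING:
            continue
        for payment in bill["payments"]:
            totals[(bill["contact"], payment["date"].year)] += payment["amount"]
    return dict(totals)


# Hypothetical December bill, paid half in December and half in January.
bills = [{
    "contact": "Example Studio", "coding": "services", "dated": date(2025, 12, 10),
    "payments": [{"date": date(2025, 12, 20), "amount": Decimal("400")},
                 {"date": date(2026, 1, 8), "amount": Decimal("400")}],
}]
print(totals_by_payment_year(bills))
```

Summing individual payments splits a part-paid bill across the two years. A single
`fully_paid_on_date` would put the whole amount in the later year, so prefer the payment
list when both are available.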

For each contact, capture: name, whether a tax ID is present (the W-9 signal), total paid,
and payment dates. Xero's contact record holds a tax number field; treat an empty field as
no W-9 on file.

Worked example, shape only:

```
Xero 1099 summary, tax year 2025:
  Rivera Design Co        USD 14,200   tax ID on file
  M. Okafor               USD  2,850   no tax ID — collect W-9
  Northgate Electrical    USD    580   under threshold — near-threshold list
```

From here, apply the same aggregation, threshold, and W-9 logic as for every other source.
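
A sketch of the check that sorts the three sample rows. USD 600 is the 1099-NEC threshold
for tax year 2025, passed in as a parameter because it depends on the year. The USD 400
floor for the near-threshold list is the skill's own (USD 400–USD 599); the `classify`
helper is hypothetical.

```python
from decimal import Decimal


def classify(total: Decimal, has_tax_id: bool,
             threshold: Decimal, near_floor: Decimal) -> str:
    """Hypothetical helper: label one payee's yearly total."""
    if total >= threshold:  # exactly at the threshold is reportable
        return "tax ID on file" if has_tax_id else "collect W-9"
    if total >= near_floor:  # tax-ID status is not consulted below the threshold
        return "near-threshold list"
    return "below threshold"


THRESHOLD_2025 = Decimal("600")
NEAR_FLOOR = Decimal("400")

for name, total, has_id in [("Rivera Design Co", "14200", True),
                            ("M. Okafor", "2850", False),
                            ("Northgate Electrical", "580", False)]:
    print(name, classify(Decimal(total), has_id, THRESHOLD_2025, NEAR_FLOOR))
```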

---

## QuickBooks — Quarterly mode (P&L)

Pull a **Profit & Loss** report for the period January 1 through the last day of the most recently completed quarter.

Key fields to capture:
- `Total Income` (gross revenue)
- `Total Expenses` (all operating expenses)
- `Net Ordinary Income` (= income − expenses; this is the basis for tax calculation)

If QuickBooks returns multiple income/expense categories, sum them. You want the single
bottom-line net profit figure.

**If the user's QuickBooks is on cash basis**, use the figures as reported. If it is on
accrual basis, note that in the output so the accountant can confirm which basis to use
for estimated taxes.
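
A minimal sketch of the roll-up and the basis note, assuming the report has been flattened
into `(section, amount)` category rows with subtotal rows already removed. The section
labels, the `summarise_pnl` helper, and the figures are hypothetical. QuickBooks reports
cost of goods sold as its own section, so the sketch subtracts it separately.

```python
from collections import defaultdict
from decimal import Decimal


def summarise_pnl(rows: list[tuple[str, Decimal]], basis: str) -> dict:
    """Hypothetical helper: collapse category rows into the headline figures."""
    totals = defaultdict(Decimal)
    for section, amount in rows:  # assumed sections: income, cogs, expense
        totals[section] += amount
    return {
        "income": totals["income"],
        "expenses": totals["expense"],
        "net": totals["income"] - totals["cogs"] - totals["expense"],
        # Any basis other than cash carries a note for the accountant.
        "note": None if basis == "cash" else "Accrual basis: accountant to confirm.",
    }


rows = [("income", Decimal("80000")), ("income", Decimal("20000")),
        ("cogs", Decimal("10000")),
        ("expense", Decimal("30000")), ("expense", Decimal("5000"))]
print(summarise_pnl(rows, "accrual")["net"])  # 55000
```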

---

## QuickBooks — Year-end mode (contractor payments)

Pull all **bill payments and checks** to vendors for the full tax year (Jan 1 – Dec 31).

Filter for:
- Vendor type = "1099 eligible" (if the user has tagged vendors in QuickBooks)
- OR any vendor whose category is: consulting, contract labor, subcontractor, freelance, design, legal, accounting, marketing, staffing

For each vendor record, capture:
- Vendor name (legal name if available)
- EIN / SSN (from vendor profile — indicates W-9 on file)
- Total payments for the year
- Payment dates and amounts (for cross-reference)
- Vendor type / 1099 eligibility flag

**Common issue:** Many QuickBooks users do not tag vendors as 1099-eligible. If
`1099 eligible` returns few or no results, pull ALL vendors with significant payment
totals and let the user / accountant classify them. Note this in output.
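
One way to combine the filter and its fallback. The field names, the `floor` amount, and
the reading of "few" as under three tagged vendors are all assumptions.

```python
from decimal import Decimal

SERVICE_CATEGORIES = {
    "consulting", "contract labor", "subcontractor", "freelance", "design",
    "legal", "accounting", "marketing", "staffing",
}


def candidate_vendors(vendors: list[dict], floor: Decimal,
                      min_tagged: int = 3) -> tuple[list[dict], bool]:
    """Hypothetical helper: return (candidates, needs_manual_classification)."""
    tagged = sum(1 for v in vendors if v["eligible_1099"])
    if tagged < min_tagged:  # assumed meaning of "few or no results"
        # Tagging looks unused: keep every vendor at or above the floor for review.
        return [v for v in vendors if v["total"] >= floor], True
    picked = [v for v in vendors
              if v["eligible_1099"] or v["category"].lower() in SERVICE_CATEGORIES]
    return picked, False


vendors = [  # hypothetical records, none tagged
    {"name": "A", "eligible_1099": False, "category": "Design", "total": Decimal("900")},
    {"name": "B", "eligible_1099": False, "category": "Supplies", "total": Decimal("700")},
    {"name": "C", "eligible_1099": False, "category": "Legal", "total": Decimal("80")},
]
picked, manual = candidate_vendors(vendors, floor=Decimal("500"))
print([v["name"] for v in picked], manual)  # ['A', 'B'] True
```

The second return value is what triggers the note in the output.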

### When the connector returns totals with no payee breakdown

Try the live connector first, then fall back. Three steps:

1. **Try the live connector.** Attempt to pull vendor-level payment records via the
   QuickBooks MCP. If it returns individual payee records with name, amount, and account
   category, use them directly and skip the rest of this section.

2. **Detect an aggregate-only response.** If the response carries only category-level
   totals — "Contract labor: USD 7,500" with no payee breakdown — the connector does not
   support vendor-level queries on this account. Ask for an export:

   > "QuickBooks returned summary data only — I need payee-level detail to build your 1099
   > list. Please export a **Transaction List by Vendor** report (QuickBooks → Reports →
   > Expenses → Transaction List by Vendor, filtered to this tax year) and upload the CSV
   > here. I'll process it automatically."

3. **Process the CSV.** Map columns: payee name, amount, date, payment method, and
   EIN/SSN status. From there the aggregation and threshold logic is identical regardless
   of which source the data came from.

If the QuickBooks MCP later exposes vendor payment records directly, step 1 simply
succeeds and the fallback is skipped. No skill change is needed — the try-first order
handles it.

---

## PayPal — Year-end mode

Pull all **"Goods & Services" payments sent** (not received) for the tax year.

Key fields:
- Recipient name / email
- Total amount per recipient (aggregate for the year)
- Transaction type = "Payment" or "Business Payment"
- Date

**Exclude:** personal payments ("Friends & Family"), refunds, disputes, transfers
to own accounts.
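
A sketch of the filter and the per-recipient total. The record fields (`direction`, `kind`,
`disputed`) and sample rows are assumptions, not PayPal's schema; only the two transaction
type values come from the list above.

```python
from collections import defaultdict
from datetime import date
from decimal import Decimal

KEEP_TYPES = {"Payment", "Business Payment"}  # refunds and transfers fall outside this set


def paypal_totals(txns: list[dict], year: int) -> dict[str, Decimal]:
    """Hypothetical helper: goods-and-services payments sent, per recipient."""
    totals = defaultdict(Decimal)
    for t in txns:
        if (t["direction"] == "sent" and t["kind"] == "goods_services"
                and t["type"] in KEEP_TYPES and not t["disputed"]
                and t["date"].year == year):
            # Normalise the email so one recipient is not split across spellings.
            totals[t["email"].strip().lower()] += t["amount"]
    return dict(totals)


base = {"direction": "sent", "kind": "goods_services", "type": "Payment",
        "disputed": False, "date": date(2025, 3, 1)}
txns = [
    {**base, "email": "Sam@example.com", "amount": Decimal("400")},
    {**base, "email": "sam@example.com", "amount": Decimal("350")},
    {**base, "email": "sam@example.com", "amount": Decimal("90"), "kind": "friends_family"},
]
print(paypal_totals(txns, 2025))  # {'sam@example.com': Decimal('750')}
```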

**1099-K note:** PayPal issues its own 1099-K to any recipient who receives ≥ USD 600
in goods & services payments. Flag this in output — the accountant determines whether
the business must also issue a 1099-NEC or can rely on PayPal's 1099-K.

---

## Stripe — Year-end mode

Pull all **transfers to external accounts** (payouts to contractors, not payouts to the
business owner's own bank).

Key fields:
- Recipient name / ID
- Total transferred per recipient for the year
- Payment description / metadata (to confirm these are for services)

**Exclude:** Stripe payouts to the business's own bank account.
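
A minimal sketch of that exclusion, assuming the IDs of the business's own accounts are
known and the list is already limited to the tax year. The field names and IDs are
hypothetical, not Stripe's schema.

```python
from collections import defaultdict
from decimal import Decimal


def stripe_totals(transfers: list[dict],
                  own_ids: set[str]) -> tuple[dict[str, Decimal], set[str]]:
    """Hypothetical helper: return (totals per recipient, recipients to review)."""
    totals = defaultdict(Decimal)
    review = set()
    for t in transfers:
        if t["recipient"] in own_ids:
            continue  # money moving to the business's own bank
        totals[t["recipient"]] += t["amount"]
        if not t.get("description"):
            review.add(t["recipient"])  # nothing confirms this was for services
    return dict(totals), review


transfers = [
    {"recipient": "own_bank", "amount": Decimal("9000")},
    {"recipient": "contractor_1", "amount": Decimal("800"), "description": "Logo design"},
    {"recipient": "contractor_2", "amount": Decimal("650")},
]
print(stripe_totals(transfers, {"own_bank"}))
```

A transfer with no description stays in the total but is marked for review, since dropping
it could push a contractor under the threshold unnoticed.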

**1099-K note:** Same as PayPal — Stripe issues 1099-K to contractors above the
threshold. Flag and defer to accountant.

---

## Square — both modes

Square is a peer of PayPal and Stripe in the payments category, but it holds less of what
this skill needs. Say what it cannot do, in one line, and move on.

**Quarterly mode:** the P&L comes from the ledger, not from Square. Square's payments
list (all locations — `ListPayments` without `location_id` returns only the main one)
gives gross card receipts for the period, useful only as a cross-check that the ledger's
income line is not missing a location. Never substitute it for the P&L.
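
A sketch of that cross-check, assuming payments were already fetched once per location.
The record fields, location names, and amounts are hypothetical.

```python
from collections import defaultdict
from decimal import Decimal


def square_cross_check(payments: list[dict],
                       ledger_income: Decimal) -> tuple[dict[str, Decimal], Decimal]:
    """Hypothetical helper: return (gross per location, Square gross minus ledger)."""
    by_location = defaultdict(Decimal)
    for p in payments:
        by_location[p["location"]] += p["amount"]
    gap = sum(by_location.values(), Decimal("0")) - ledger_income
    return dict(by_location), gap


payments = [{"location": "Main", "amount": Decimal("42000")},
            {"location": "Kiosk", "amount": Decimal("6500")}]
by_location, gap = square_cross_check(payments, ledger_income=Decimal("42000"))
if gap > 0:
    print(f"Square exceeds ledger income by USD {gap}; check {sorted(by_location)}")
```

A positive gap is a prompt to look, not a correction: fees, refunds, or sales tax could
also explain it. A zero or negative gap proves little, because the ledger may include
non-card income.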

**Year-end mode:** Square exposes no payments *to* external parties through the
connector — its payouts go to the business's own bank, and contractor pay lives in Square
Payroll, which the connector does not reach. Square contributes nothing to the 1099-NEC
list. Say so by name in the Sources section rather than leaving it out silently.

**1099-K note:** like PayPal and Stripe, Square issues a 1099-K to the *business* for
card receipts above the threshold. That is the business's own income reporting, not a
contractor's; note it for the accountant so gross receipts on the return reconcile to the
processors.

---

## Ramp — both modes

Ramp exposes card transactions with GL and category coding, vendor bills with their
approval history, vendor records, and reimbursements.

- **Quarterly mode:** card spend by category, for the expense side of the estimate. Anything not yet synced to the ledger is spend the P&L does not include; name it as an adjustment rather than folding it in silently.
- **Year-end mode:** vendor and bill records help confirm a payee list built from the ledger. Ramp is a cross-check, not the source of truth.
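
For the quarterly case, a sketch that keeps the ledger figure and the adjustment on
separate lines. The `synced` flag, the other field names, and the amounts are assumptions,
not Ramp's schema.

```python
from collections import defaultdict
from decimal import Decimal


def unsynced_adjustment(ledger_net: Decimal, card_txns: list[dict]) -> dict:
    """Hypothetical helper: report unsynced spend beside the ledger's net profit."""
    pending = defaultdict(Decimal)
    for t in card_txns:
        if not t["synced"]:  # synced spend is already in the P&L
            pending[t["category"]] += t["amount"]
    total = sum(pending.values(), Decimal("0"))
    return {"ledger_net": ledger_net,            # unchanged
            "unsynced_by_category": dict(pending),
            "adjusted_net": ledger_net - total}  # shown as a named adjustment


card_txns = [{"category": "Travel", "amount": Decimal("1200"), "synced": False},
             {"category": "Software", "amount": Decimal("300"), "synced": True}]
print(unsynced_adjustment(Decimal("55000"), card_txns)["adjusted_net"])  # 53800
```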

Ramp can approve bills and mark them ready to sync. **Nothing in this skill writes.** Read only.

---

## Expensify — both modes

**Read-only search.** It covers expense reports, individual expenses, receipts, invoices,
trips, category-grouped totals, and approval statuses.

- **Quarterly mode:** category-grouped expense totals, for the deduction side.
- **Receipt substantiation is a first-class filter.** Search for expenses with no receipt attached and report the total and the count. That is the line the accountant acts on: an expense without a receipt is a deduction that may not hold.
- Expensify does not carry contractor payee detail suitable for a 1099 list. Do not build one from it.
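
The receipt line reduces to a count and a total. A minimal sketch, assuming each expense
carries a hypothetical `has_receipt` flag; the sample amounts are illustrative.

```python
from decimal import Decimal


def missing_receipts(expenses: list[dict]) -> tuple[int, Decimal]:
    """Hypothetical helper: (count, total) of expenses with no receipt attached."""
    amounts = [e["amount"] for e in expenses if not e["has_receipt"]]
    return len(amounts), sum(amounts, Decimal("0"))


expenses = [{"amount": Decimal("84.20"), "has_receipt": False},
            {"amount": Decimal("310.00"), "has_receipt": True},
            {"amount": Decimal("45.80"), "has_receipt": False}]
count, total = missing_receipts(expenses)
print(f"{count} expenses without receipts, USD {total}")
# 2 expenses without receipts, USD 130.00
```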

---

## NetSuite — both modes

Pull the P&L via `ns_runReport` for the quarterly path, and vendor bill payments by payee
via `ns_runCustomSuiteQL` for the year-end path. Capture the same fields as the QuickBooks
path. NetSuite vendor records carry a tax-ID field; use it as the W-9 signal.

---

## MYOB — quarterly mode only

**Read-only, and P&L-side only.** MYOB gives net profit with a monthly or quarterly
breakdown and a prior-year comparison, which is the input the quarterly estimate needs.

What it cannot do:

- **No contractor or payee detail.** MYOB has no role in 1099 prep. Say so and fall back to PayPal, Stripe, or a CSV for the payee list.
- **No bank balances.**
- **Three financial years only** — the current and prior two. Anything older is unavailable.

Resolve the business's financial-year dates once before pulling the P&L, and reuse them.
Any "last quarter" or "FYTD" reference means the financial year, not the calendar year,
unless the owner says otherwise. If the financial year is not the calendar year, say which
basis the estimate is on; the accountant needs that stated.
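
A sketch of the financial-year dates and the three-year limit, assuming the year starts on
the first of a month. Both helpers are hypothetical, and the July start is only an example.

```python
from datetime import date, timedelta


def financial_year(day: date, start_month: int) -> tuple[date, date]:
    """Hypothetical helper: first and last day of the financial year containing day."""
    start_year = day.year if day.month >= start_month else day.year - 1
    start = date(start_year, start_month, 1)
    end = date(start_year + 1, start_month, 1) - timedelta(days=1)
    return start, end


def within_window(requested: date, today: date, start_month: int) -> bool:
    """True if requested falls in the current or prior two financial years."""
    current = financial_year(today, start_month)[0].year
    wanted = financial_year(requested, start_month)[0].year
    return 0 <= current - wanted <= 2


today = date(2025, 11, 5)
print(financial_year(today, 7))                    # Jul 1, 2025 to Jun 30, 2026
print(within_window(date(2023, 6, 30), today, 7))  # False
```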

---

## Zoho Books — both modes

The connector has no report endpoints, so both modes are assembled from document
lists and labelled as such.

**Quarterly mode.** Call `list_invoices` for January 1 through the quarter end
with `response_option=3` (summed `total`), and `list_expenses` for the same range
summed on `total`. Invoiced income minus recorded expenses is the net figure:
**an invoiced-and-recorded estimate, not a P&L.** Say that in the output; the
accountant confirms the basis. `get_organization` supplies `country_code`,
`currency_code`, and `fiscal_year_start_month` for the Step 0 country check
and the YTD dates.
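
A minimal sketch that keeps the label attached to the number. Only the `total` field comes
from the text; `zoho_estimate` and the amounts are hypothetical.

```python
from decimal import Decimal


def zoho_estimate(invoiced_total: Decimal, expenses: list[dict]) -> dict:
    """Hypothetical helper: summed invoices minus summed expense records."""
    # str() first so a JSON float keeps its printed value as a Decimal.
    spent = sum((Decimal(str(e["total"])) for e in expenses), Decimal("0"))
    return {"net": invoiced_total - spent,
            "label": "invoiced-and-recorded estimate, not a P&L"}


estimate = zoho_estimate(Decimal("48000"), [{"total": 1200.5}, {"total": 799.5}])
print(estimate["net"], estimate["label"])
```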

**Year-end mode.** Call `list_contacts` with `contact_type=vendor`, reading
`track_1099` (Zoho's own 1099-eligible flag) and, as the W-9 signal,
`tax_id_type` / tax ID presence. Then call `list_expenses` per `vendor_id` for
the tax year and sum `total` by payment year.

**What it cannot do:** there is no bill object and no vendor-payment list, so
only expenses count toward each payee's total. A vendor paid through bills in
Zoho Books is invisible here. Say so, and when the business uses bills, ask for
the **Payments Made** or **Vendor Balances** export from Reports to build the
payee list.

---

## Desktop / CSV fallback

If any connector is unavailable, ask the user to:
1. Export a P&L from their ledger as CSV:
   - QuickBooks: Reports → Profit & Loss → Export
   - Xero: Reports → Profit and Loss → Export
   - Zoho Books: Reports → Profit and Loss → Export
   - For the year-end path: Xero's 1099 report or a Payable Invoice Summary by contact, or Zoho Books' Payments Made report by vendor
2. Export a transaction history from PayPal (Activity → Download → CSV)
3. Export a payout report from Stripe (Dashboard → Payouts → Export), and check that it lists transfers to contractors, not only payouts to the business's own bank

When reading uploaded CSVs, look for these columns (names vary by export):
- P&L: `Description`, `Amount`, `Type` (Income / Expense)
- PayPal: `Name`, `Type`, `Amount`, `Date`, `Transaction ID`
- Stripe: `Description`, `Amount`, `Created date`, `Status`

If columns don't match, ask the user to identify the payee name and amount columns.
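
A sketch of that column check using the names listed above. It matches on case and
whitespace only and reports the rest, rather than guessing. `match_columns` and the sample
header row are hypothetical.

```python
EXPECTED = {
    "pnl": ["Description", "Amount", "Type"],
    "paypal": ["Name", "Type", "Amount", "Date", "Transaction ID"],
    "stripe": ["Description", "Amount", "Created date", "Status"],
}


def match_columns(header: list[str], source: str) -> tuple[dict[str, str], list[str]]:
    """Hypothetical helper: return (expected name -> actual header, missing names)."""
    lookup = {h.strip().lower(): h for h in header}
    found, missing = {}, []
    for name in EXPECTED[source]:
        if name.lower() in lookup:
            found[name] = lookup[name.lower()]
        else:
            missing.append(name)  # ask the user which column this is
    return found, missing


header = ["Date", " name", "Type", "Gross", "Transaction ID"]  # assumed sample
found, missing = match_columns(header, "paypal")
print(missing)  # ['Amount']
```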
