# Worked Example: Quarterly Estimated Tax

**Scenario:** Sarah runs a freelance graphic design business as a sole proprietor.
She asks: "How much should I pay in estimated taxes for Q2?"

---

## Step 1: Pull YTD P&L from QuickBooks

QuickBooks P&L, January 1 through March 31, 2025:

- Gross income: USD 48,000
- Operating expenses: USD 12,500 (software, equipment, marketing)
- Net ordinary income: **USD 35,500**
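
Every later figure is derived from this net number, so it can be worth confirming that it ties out before using it. A minimal sketch, assuming the report has no cost of goods sold line; the `pnl` keys and the `checked_net` helper are hypothetical names for illustration, not a QuickBooks export format or API.

```python
from decimal import Decimal

# Hypothetical record shape; not a QuickBooks export format.
pnl = {
    "gross_income": Decimal("48000"),
    "operating_expenses": Decimal("12500"),
    "net_ordinary_income": Decimal("35500"),
}


def checked_net(report):
    """Hypothetical helper: return net income if it equals gross minus expenses."""
    # Assumption: no cost of goods sold between gross income and expenses.
    expected = report["gross_income"] - report["operating_expenses"]
    if expected != report["net_ordinary_income"]:
        raise ValueError(
            f"reported net {report['net_ordinary_income']} != computed {expected}"
        )
    return expected


print(checked_net(pnl))  # 35500
```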

---

## Step 2: Ask about prior payments

> "Have you made any estimated tax payments so far this year?"

Sarah: "I paid USD 2,000 in April for Q1."
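
Her answer sets the amount already paid; the calendar sets how many installments remain to cover the rest. A rough sketch, assuming the standard federal due dates for a calendar-year filer (April 15, June 15, September 15, and January 15 of the next year). It moves weekend dates to the following Monday but ignores legal holidays and disaster extensions. The function names are hypothetical.

```python
from datetime import date, timedelta


def due_dates(tax_year):
    """Hypothetical helper: the four federal installment due dates."""
    # Assumption: calendar-year filer; holidays and extensions are not modeled.
    nominal = [
        date(tax_year, 4, 15),
        date(tax_year, 6, 15),
        date(tax_year, 9, 15),
        date(tax_year + 1, 1, 15),
    ]
    adjusted = []
    for d in nominal:
        # weekday() is 5 for Saturday and 6 for Sunday; step forward to Monday.
        while d.weekday() >= 5:
            d += timedelta(days=1)
        adjusted.append(d)
    return adjusted


def remaining_installments(tax_year, today):
    """Hypothetical helper: due dates that fall on or after `today`."""
    return [d for d in due_dates(tax_year) if d >= today]


left = remaining_installments(2025, date(2025, 4, 24))
print(len(left), left[0])  # 3 2025-06-16
```

June 15, 2025 is a Sunday, so the Q2 date lands on June 16.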

---

## Step 3: Calculate

```
YTD net profit (Q1):        USD 35,500
Annualized net profit:      USD 35,500 × 4 = USD 142,000  ← rough annualization

Self-employment tax:
  SE base:         USD 142,000 × 92.35% = USD 131,137
  SE tax:          USD 131,137 × 15.3%  = USD 20,064
  (SE base is below the 2025 Social Security wage base of USD 176,100,
   so the full 15.3% rate applies)
  Deductible half: USD 20,064 ÷ 2       = USD 10,032

Federal income tax:
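  Adjusted net: USD 142,000 − USD 10,032 = USD 131,968
  Rate:         22%, applied flat to the full adjusted net (simplification: ignores
                the standard deduction and lower brackets; the actual bracket
                depends on filing status and household income)
  Federal tax:  USD 131,968 × 22%        = USD 29,033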

Total estimated annual liability:
  SE tax + federal = USD 20,064 + USD 29,033 = USD 49,097

Quarterly breakdown:
  Annual liability:       USD 49,097
  Payments made (Q1):    −USD 2,000
  Remaining:              USD 47,097 ÷ 3 remaining quarters = USD 15,699 per quarter
  Q2 payment due June 16: ~USD 15,700 (June 15 falls on a Sunday)
```
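
The calculation above can be sketched as code. This is a minimal version under the same simplifications: one flat income tax rate, no deductions beyond half of SE tax, and whole-dollar rounding at each step. It splits the 15.3% into its 12.4% Social Security and 2.9% Medicare parts so the wage base cap can apply, and it assumes no W-2 wages and ignores the Additional Medicare Tax. The `estimate` function and its parameter names are hypothetical.

```python
from decimal import Decimal, ROUND_HALF_UP

SE_BASE_FACTOR = Decimal("0.9235")
SS_RATE = Decimal("0.124")        # Social Security part of the 15.3%
MEDICARE_RATE = Decimal("0.029")  # Medicare part of the 15.3%
SS_WAGE_BASE_2025 = Decimal("176100")


def dollars(amount):
    """Round to whole dollars, half up."""
    return amount.quantize(Decimal("1"), rounding=ROUND_HALF_UP)


def estimate(ytd_net, months, paid, installments_left, flat_rate):
    """Hypothetical helper: rough annual liability and per-installment payment."""
    # Assumption: income is level all year (12 / 3 months gives the "x 4").
    annual = ytd_net * 12 / months

    se_base = dollars(annual * SE_BASE_FACTOR)
    # Assumption: no W-2 wages use up the cap; Additional Medicare Tax is ignored.
    se_tax = dollars(
        min(se_base, SS_WAGE_BASE_2025) * SS_RATE + se_base * MEDICARE_RATE
    )
    deductible_half = dollars(se_tax / 2)

    # Assumption: one flat rate; no standard deduction, QBI, or bracket schedule.
    income_tax = dollars((annual - deductible_half) * flat_rate)

    total = se_tax + income_tax
    remaining = max(total - paid, Decimal("0"))
    return {
        "se_tax": se_tax,
        "income_tax": income_tax,
        "total": total,
        "per_installment": dollars(remaining / installments_left),
    }


sarah = estimate(Decimal("35500"), 3, Decimal("2000"), 3, Decimal("0.22"))
print(sarah["total"], sarah["per_installment"])  # 49097 15699
```

`Decimal` keeps rates such as 0.9235 exact, so the rounded figures match the hand calculation.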

---

## Step 4: Output delivered to Sarah

```
## Estimated tax summary — Q2 2025
Prepared April 24, 2025 · For review by your accountant · Not tax advice

**YTD net profit (Jan 1 – Mar 31):** USD 35,500
**Estimated annual net profit:** USD 142,000 (annualized from Q1 actual)
**Business type assumed:** Sole proprietor (confirm with accountant)

### Self-employment tax
USD 142,000 × 92.35% × 15.3% = USD 20,064
Deductible SE half: USD 10,032

### Federal income tax estimate
Adjusted net income: USD 131,968
Assumed bracket: 22% (confirm with accountant — household income affects this)
Federal income tax estimate: USD 29,033

### Total estimated annual liability
USD 20,064 + USD 29,033 = **USD 49,097**

### Q2 payment
Annual liability:      USD 49,097
Less Q1 payment made: −USD 2,000
Remaining:             USD 47,097 ÷ 3 quarters = **~USD 15,700 due by June 16, 2025**

### Safe harbor note
To avoid underpayment penalty: ensure total 2025 payments ≥ 100% of your 2024
tax (or 110% if 2024 AGI > USD 150,000). Ask your accountant for that figure.

### Assumptions — review with your accountant
- Federal bracket: 22% (effective rate may differ)
- Business structure: sole proprietor (assumed)
- Annualization: Q1 × 4 — income may be seasonal
- State taxes: not included
- QBI deduction (up to 20%): not applied — could reduce federal tax significantly
- Retirement contributions, home office, vehicle: not applied
```
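
Once the accountant supplies the 2024 figures, the safe harbor note can be turned into a number. A sketch, assuming the general federal rule (the smaller of 90% of current-year tax or 100%/110% of prior-year tax) with four equal installments, no withholding, and a 2024 return covering 12 months. It does not model the annualized income installment method or compute any penalty. The 2024 tax and AGI values are hypothetical placeholders, not Sarah's data, and the function names are hypothetical.

```python
from decimal import Decimal


def required_annual_payment(current_tax, prior_tax, prior_agi,
                            agi_threshold=Decimal("150000")):
    """Hypothetical helper: smaller of the current-year and prior-year targets."""
    # Pass agi_threshold=Decimal("75000") for married filing separately.
    prior_factor = Decimal("1.10") if prior_agi > agi_threshold else Decimal("1.00")
    return min(current_tax * Decimal("0.90"), prior_tax * prior_factor)


def catch_up_payment(required_annual, installment_number, paid):
    """Hypothetical helper: payment that brings the running total up to pace."""
    # Assumption: four equal installments and no withholding.
    cumulative_target = required_annual * installment_number / 4
    return max(cumulative_target - paid, Decimal("0"))


current_tax = Decimal("49097")  # estimated 2025 liability from the example
paid = Decimal("2000")          # Q1 payment

# Hypothetical 2024 figures, for illustration only.
low_prior = required_annual_payment(current_tax, Decimal("30000"), Decimal("120000"))
high_prior = required_annual_payment(current_tax, Decimal("60000"), Decimal("200000"))

print(f"{catch_up_payment(low_prior, 2, paid):.2f}")   # 13000.00
print(f"{catch_up_payment(high_prior, 2, paid):.2f}")  # 20093.65
```

Under these placeholder inputs, the ~USD 15,700 Q2 payment is on pace in the first case and short in the second, which is why the 2024 figure matters.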
