# Worked Example: Year-End 1099 Prep

**Scenario:** Marcus owns a digital marketing agency. He asks: "I need to send out
my 1099s — can you pull together a list of who needs one?"

---

## Step 1: Pull contractor payments from all sources

**QuickBooks** (Jan 1 – Dec 31, 2024):

| Vendor | Total paid | 1099 eligible? | EIN/SSN on file? |
|--------|-----------|----------------|-----------------|
| Jenna Torres (copywriter) | USD 8,400 | Yes | Yes |
| Apex Web Solutions | USD 15,200 | Yes | Yes |
| Bob Nguyen | USD 550 | No | No |
| FedEx | USD 320 | No | No |
| Spark Digital Inc. | USD 6,000 | Yes | Yes |

**PayPal** (goods & services payments sent, 2024):

| Recipient | Total sent | Notes |
|-----------|-----------|-------|
| jenna.torres@email.com | USD 1,200 | Likely same as QuickBooks vendor |
| designbymike@gmail.com | USD 2,100 | Not in QuickBooks |
| Bob Nguyen | USD 480 | Name matches QuickBooks vendor |

**Stripe** (not connected — skipped)
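
PayPal lists recipients by email or display name, so they have to be lined up with QuickBooks vendors by hand or by heuristic. The sketch below is one minimal way to suggest matches, assuming that identical name tokens indicate the same payee. The helpers `name_tokens` and `suggest_match` are hypothetical, not part of any QuickBooks or PayPal API.

```python
import re

QB_VENDORS = [
    "Jenna Torres (copywriter)",
    "Apex Web Solutions",
    "Bob Nguyen",
    "FedEx",
    "Spark Digital Inc.",
]
PAYPAL_RECIPIENTS = ["jenna.torres@email.com", "designbymike@gmail.com", "Bob Nguyen"]


def name_tokens(label):
    """Hypothetical helper: reduce a name or email to a set of lowercase words."""
    label = re.sub(r"\(.*?\)", "", label)  # drop notes such as "(copywriter)"
    label = label.split("@")[0]  # keep only the part of an email before "@"
    return frozenset(re.findall(r"[a-z]+", label.lower()))


def suggest_match(recipient, vendors):
    """Hypothetical helper: return the first vendor with identical tokens, else None."""
    # Assumption: equal token sets mean "probably the same payee".
    tokens = name_tokens(recipient)
    return next((v for v in vendors if name_tokens(v) == tokens), None)


matches = {r: suggest_match(r, QB_VENDORS) for r in PAYPAL_RECIPIENTS}
for recipient, vendor in matches.items():
    print(f"{recipient} -> {vendor or 'not in QuickBooks'}")
```

A suggested match is only a lead: two people can share a name, so Marcus should confirm each pairing.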

---

## Step 2: Aggregate and deduplicate

Cross-referencing QuickBooks and PayPal:

| Payee | QuickBooks | PayPal | Total | Notes |
|-------|-----------|--------|-------|-------|
| Jenna Torres | USD 8,400 | USD 1,200 | **USD 9,600** | Same person; PayPal email matches vendor name |
| Apex Web Solutions | USD 15,200 | n/a | **USD 15,200** | |
| Spark Digital Inc. | USD 6,000 | n/a | **USD 6,000** | |
| Northwind Design (owner unknown) | n/a | USD 2,100 | **USD 2,100** | PayPal recipient designbymike@gmail.com; not in QuickBooks; legal name unknown |
| Bob Nguyen | USD 550 | USD 480 | **USD 1,030** | Each source is under USD 600, but the combined total is over; flagged |
| FedEx | USD 320 | n/a | USD 320 | Below threshold; goods/shipping, exempt |
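
The totals above can be reproduced with a minimal sketch that maps each source label to one payee and sums per source. The `ALIASES` map is a hypothetical, manually confirmed lookup. The sum also assumes the PayPal payments are not already booked in QuickBooks; if they are, adding them would double-count.

```python
from collections import defaultdict

# (source, label as shown in that source, amount in whole USD)
PAYMENTS = [
    ("quickbooks", "Jenna Torres (copywriter)", 8400),
    ("quickbooks", "Apex Web Solutions", 15200),
    ("quickbooks", "Bob Nguyen", 550),
    ("quickbooks", "FedEx", 320),
    ("quickbooks", "Spark Digital Inc.", 6000),
    ("paypal", "jenna.torres@email.com", 1200),
    ("paypal", "designbymike@gmail.com", 2100),
    ("paypal", "Bob Nguyen", 480),
]

# Hypothetical lookup: source label -> single payee name (confirm by hand).
ALIASES = {
    "Jenna Torres (copywriter)": "Jenna Torres",
    "jenna.torres@email.com": "Jenna Torres",
    "designbymike@gmail.com": "Northwind Design",
}

by_payee = defaultdict(lambda: defaultdict(int))
for source, label, amount in PAYMENTS:
    # Labels without an alias are used unchanged.
    by_payee[ALIASES.get(label, label)][source] += amount

# Assumption: no payment appears in both QuickBooks and PayPal.
totals = {payee: sum(sources.values()) for payee, sources in by_payee.items()}
for payee, total in totals.items():
    print(f"{payee}: USD {total:,}")
```

Keeping the per-source split in `by_payee` lets the accountant see how much of each total went through PayPal.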

---

## Step 3: Apply USD 600 threshold and W-9 check

- Jenna Torres: USD 9,600 ✅ → **1099-NEC required** · W-9 on file (EIN recorded in QB)
- Apex Web Solutions: USD 15,200 ✅ → **1099-NEC candidate** · W-9 on file · Note: may be a corp (confirm)
- Spark Digital Inc.: USD 6,000 ✅ → **1099-NEC candidate** · W-9 on file · "Inc." — likely corp exempt (confirm)
- Northwind Design: USD 2,100 ✅ → **1099-NEC required** · W-9 not on file — must collect
- Bob Nguyen: USD 1,030 ✅ → **1099-NEC required** · W-9 not on file — must collect
- FedEx: USD 320 → below threshold; goods/shipping — not required
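
The checks above can be sketched as a small filter on combined totals. `Payee`, `review`, and `CORP_HINTS` are hypothetical names, and the name-based corporation check is only an assumption for raising a flag; the tax classification on the W-9 is what settles it.

```python
from dataclasses import dataclass

NEC_THRESHOLD = 600  # USD, the threshold this example applies to 2024 payments
CORP_HINTS = {"inc", "corp", "solutions"}  # assumption: words that merit a review


@dataclass(frozen=True)
class Payee:
    """Hypothetical record for one aggregated payee."""
    name: str
    total: int
    services: bool  # False for goods or shipping
    w9_on_file: bool


def review(payee):
    """Hypothetical helper: return (goes on prep list, follow-up actions)."""
    if not payee.services or payee.total < NEC_THRESHOLD:
        return False, []
    follow_ups = []
    words = {w.strip(".,").lower() for w in payee.name.split()}
    if words & CORP_HINTS:
        follow_ups.append("confirm corporation exemption")
    if not payee.w9_on_file:
        follow_ups.append("collect W-9")
    return True, follow_ups


PAYEES = [
    Payee("Jenna Torres", 9600, True, True),
    Payee("Apex Web Solutions", 15200, True, True),
    Payee("Spark Digital Inc.", 6000, True, True),
    Payee("Northwind Design", 2100, True, False),
    Payee("Bob Nguyen", 1030, True, False),
    Payee("FedEx", 320, False, False),
]

results = {p.name: review(p) for p in PAYEES}
for name, (listed, follow_ups) in results.items():
    print(name, "on prep list" if listed else "not required", follow_ups)
```

Possible corporations stay on the list with a flag instead of being dropped, so a wrong guess from the name cannot hide a required filing.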

---

## Step 4: Output delivered to Marcus

```
## 1099 prep list — 2024
Prepared January 10, 2025 · For review by your accountant · Not tax advice

### Summary
- Contractors paying: 5 candidates identified
- Require 1099-NEC (≥USD 600 for services): 5
- Missing W-9: 2 — action required before January 31
- Corporation exemption review needed: 2 (Apex, Spark)
- PayPal overlap: 2 contractors (Jenna Torres, Northwind Design) — see note below

### 1099-NEC candidates

| Payee | Total paid | Source(s) | W-9 status | Notes |
|-------|-----------|-----------|------------|-------|
| Jenna Torres | USD 9,600 | QB + PayPal | ✅ EIN on file | PayPal also paid USD 1,200 — confirm 1099-K handling |
| Apex Web Solutions | USD 15,200 | QuickBooks | ✅ EIN on file | "Solutions" — may be corp; confirm exemption with accountant |
| Spark Digital Inc. | USD 6,000 | QuickBooks | ✅ EIN on file | "Inc." — likely corp-exempt; confirm with accountant |
| Northwind Design | USD 2,100 | PayPal only | ⚠️ Missing W-9 | Full name unknown — obtain before filing |
| Bob Nguyen | USD 1,030 | QB + PayPal | ⚠️ Missing W-9 | Combined QB (USD 550) + PayPal (USD 480) = USD 1,030 |

### Missing W-9 action list
These contractors must provide a W-9 before you can file:

1. **Northwind Design** — paid USD 2,100 via PayPal. Obtain full legal name and W-9.
   IRS W-9 form: https://www.irs.gov/pub/irs-pdf/fw9.pdf
2. **Bob Nguyen** — paid USD 1,030 (QB + PayPal). W-9 not on file for either source.

### Payment processor note (PayPal)
Jenna Torres and Northwind Design received payments via PayPal. PayPal issues its own
1099-K to contractors receiving ≥USD 600 in goods & services payments. Your accountant
should confirm whether you still need to issue a 1099-NEC for these two, or whether
PayPal's 1099-K covers the reporting obligation.

### Next steps for your accountant
- [ ] Collect W-9 from Northwind Design (full legal name needed first)
- [ ] Collect W-9 from Bob Nguyen
- [ ] Confirm corporation exemption for Apex Web Solutions
- [ ] Confirm corporation exemption for Spark Digital Inc.
- [ ] Confirm 1099-K overlap handling for Jenna Torres and Northwind Design (PayPal)
- [ ] File 1099-NECs by January 31, 2025
- [ ] File 1096 transmittal with IRS by January 31, 2025
```
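
How the PayPal amounts are treated can change who ends up with a 1099-NEC. This minimal sketch compares both treatments for the contractors paid through PayPal, assuming the QuickBooks amounts were paid directly (check or bank transfer) rather than by card or PayPal. The function `meets_threshold` is hypothetical, and the final call belongs to the accountant.

```python
NEC_THRESHOLD = 600  # USD

# payee -> (QuickBooks USD, PayPal USD)
# Assumption: the QuickBooks amounts were paid directly, not via a processor.
SPLITS = {
    "Jenna Torres": (8400, 1200),
    "Northwind Design": (0, 2100),
    "Bob Nguyen": (550, 480),
}


def meets_threshold(direct, paypal, include_paypal):
    """Hypothetical helper: return (amount counted, whether it reaches the threshold)."""
    amount = direct + (paypal if include_paypal else 0)
    return amount, amount >= NEC_THRESHOLD


comparison = {
    payee: {
        "combined": meets_threshold(direct, paypal, include_paypal=True),
        "direct_only": meets_threshold(direct, paypal, include_paypal=False),
    }
    for payee, (direct, paypal) in SPLITS.items()
}
for payee, outcome in comparison.items():
    print(payee, outcome)
```

With PayPal excluded, Jenna Torres still qualifies at USD 8,400, while Northwind Design (USD 0) and Bob Nguyen (USD 550) drop below USD 600.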
