# Good / Bad Patterns

Common failure modes and how to avoid them.

---

## Calculations

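**BAD:** Apply 22% to gross revenue. This skips both expenses and SE tax, so even a
plausible-looking total is only a coincidence.
```
Gross revenue: USD 120,000
Tax estimate: USD 120,000 × 22% = USD 26,400  ← wrong base, no SE tax
```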

**GOOD:** Apply the bracket rate to net profit AFTER deducting half of SE tax, then
add the SE tax itself.
```
Gross revenue: USD 120,000
Expenses:      USD 45,000
Net profit:    USD 75,000
SE tax:        USD 75,000 × 92.35% × 15.3% = USD 10,628
Deductible ½: USD 5,314
Adjusted net:  USD 75,000 − USD 5,314 = USD 69,686
Fed. tax est.: USD 69,686 × 22% = USD 15,331
Total:         USD 10,628 + USD 15,331 = USD 25,959
```
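
The same steps can be sketched in code so the arithmetic is not redone by hand. The
function name and return keys are hypothetical. The sketch assumes a single flat bracket
rate and ignores the standard deduction, QBI, state tax, and the Social Security wage base.

```python
SE_EARNINGS_FACTOR = 0.9235  # share of net profit subject to SE tax
SE_TAX_RATE = 0.153          # Social Security + Medicare


def estimate_federal_tax(gross: float, expenses: float, bracket_rate: float) -> dict:
    """Hypothetical helper: rough sole-prop estimate using one flat bracket rate."""
    # Assumption: a loss is treated as zero profit, so nothing is owed.
    net_profit = max(gross - expenses, 0.0)
    # Assumption: income is below the Social Security wage base.
    se_tax = net_profit * SE_EARNINGS_FACTOR * SE_TAX_RATE
    # Half of SE tax is deducted before the bracket rate is applied.
    adjusted_net = net_profit - se_tax / 2
    income_tax = adjusted_net * bracket_rate
    return {
        "se_tax": round(se_tax),
        "income_tax": round(income_tax),
        "total": round(se_tax + income_tax),
    }


print(estimate_federal_tax(120_000, 45_000, 0.22))
```

Rounding happens only on output, so intermediate steps do not accumulate error.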

---

## Assumptions

**BAD:** State a dollar figure without any context.
> "Your Q2 estimated payment is USD 6,500."

**GOOD:** State the figure with the assumptions table.
> "Based on 22% federal bracket, sole proprietor structure, and no prior-year
> safe harbor data: **Q2 payment ≈ USD 6,500**. State taxes not included.
> QBI deduction not applied. Review with your accountant."
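
One way to enforce this is to make the formatter refuse to emit a bare number. A minimal
sketch; `format_estimate` and its message layout are hypothetical.

```python
def format_estimate(quarter: str, amount: float, assumptions: list) -> str:
    """Hypothetical helper: never returns a figure without its assumptions."""
    if not assumptions:
        raise ValueError("refusing to state a figure without assumptions")
    listed = "; ".join(assumptions)
    return (
        f"{quarter} payment: about USD {amount:,.0f}. "
        f"Assumptions: {listed}. Review with your accountant."
    )


print(format_estimate("Q2", 6500, [
    "22% federal bracket",
    "sole proprietor structure",
    "no prior-year safe harbor data",
    "state taxes not included",
    "QBI deduction not applied",
]))
```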

---

## 1099 threshold

**BAD:** Only flag vendors with a QuickBooks "1099 eligible" tag.
Many QuickBooks users never set this flag. Silently missing contractors is worse
than over-flagging.

**GOOD:** Pull ALL vendors with ≥ USD 600 in total payments for the year (confirm the
IRS threshold for the tax year being filed), then note which ones are 1099-eligible
per QuickBooks and which are flagged by category heuristics.
Let the accountant make the final call.
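
A minimal sketch of filtering on the total first and annotating second. The record
fields (`vendor`, `amount`, `category`), the category list, and the function name are
assumptions for illustration, not a QuickBooks API.

```python
from collections import defaultdict

THRESHOLD_USD = 600
# Assumption: hypothetical categories that usually indicate payments for services.
SERVICE_CATEGORIES = {"contract labor", "consulting", "legal"}


def candidates_1099(payments: list, qb_eligible: set) -> list:
    """Hypothetical helper: every vendor at or above the threshold, with both signals."""
    totals = defaultdict(float)
    categories = defaultdict(set)
    for p in payments:
        totals[p["vendor"]] += p["amount"]
        categories[p["vendor"]].add(p["category"].lower())
    return [
        {
            "vendor": vendor,
            "total": total,
            "qb_flag": vendor in qb_eligible,
            "category_flag": bool(categories[vendor] & SERVICE_CATEGORIES),
        }
        for vendor, total in sorted(totals.items())
        # Only the yearly total decides inclusion; the flags never drop a vendor.
        if total >= THRESHOLD_USD
    ]
```

Summing per vendor matters: two USD 350 invoices cross the threshold even though
neither does alone.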

---

## Payee deduplication

**BAD:** Auto-merge "Bob Smith" and "Robert Smith Design LLC" because they sound similar.
These could be different people or the same person's sole-prop vs. LLC.

**GOOD:** Flag likely duplicates for human review.
> "These look like they may be the same person — confirm before filing:
> Bob Smith (USD 1,200) | Robert Smith Design (USD 800) — combined would be USD 2,000"
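
A minimal sketch of flagging without merging, assuming a simple shared-word match is
enough to surface candidates. The helper names and the ignored-word list are hypothetical.

```python
import re
from itertools import combinations

# Assumption: words too common to suggest two payees are related.
IGNORED_WORDS = {"llc", "inc", "corp", "co", "the", "and"}


def name_words(name: str) -> set:
    """Lowercase words in a payee name, minus the ignored ones."""
    return set(re.findall(r"[a-z0-9]+", name.lower())) - IGNORED_WORDS


def possible_duplicates(totals: dict) -> list:
    """Hypothetical helper: pairs to review, with the combined total. Nothing is merged."""
    return [
        (a, b, totals[a] + totals[b])
        for a, b in combinations(totals, 2)
        if name_words(a) & name_words(b)
    ]


print(possible_duplicates({"Bob Smith": 1200, "Robert Smith Design LLC": 800}))
```

Shared-word matching over-flags on purpose: a false match costs one question, while a
wrong merge puts one payee's income on another's form.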

---

## PayPal / Stripe 1099-K overlap

**BAD:** Instruct the user to file 1099-NECs for all contractors paid via PayPal.

**GOOD:** Flag the overlap and defer to the accountant.
> "Contractors paid via PayPal or Stripe may already receive a 1099-K from those
> platforms. Your accountant should confirm whether you also need to issue a
> 1099-NEC — double-reporting is an issue some accountants handle differently."
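
To make the overlap easy to review, each contractor's total can be split by payment
channel. A minimal sketch; the `channel` field, its values, and the function name are
assumptions.

```python
# Assumption: hypothetical channel labels for platforms that may issue a 1099-K.
PLATFORM_CHANNELS = {"paypal", "stripe"}


def split_by_channel(payments: list) -> dict:
    """Hypothetical helper: platform vs. direct totals per vendor, plus a review flag."""
    result = {}
    for p in payments:
        entry = result.setdefault(
            p["vendor"], {"platform": 0, "direct": 0, "review_1099k": False}
        )
        if p["channel"].lower() in PLATFORM_CHANNELS:
            entry["platform"] += p["amount"]
            # Flag only; whether a 1099-NEC is needed is left to the accountant.
            entry["review_1099k"] = True
        else:
            entry["direct"] += p["amount"]
    return result
```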

---

## Corporation exemption

**BAD:** Automatically exclude "Smith Consulting Inc." from the 1099 list because it
has "Inc." in the name.

**GOOD:** Flag it for the accountant with a note.
> "Smith Consulting Inc. — USD 4,500. Corporations are generally exempt from 1099-NEC
> requirements, but confirm with your accountant (S-corps and some professional corps
> are exceptions)."
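
A minimal sketch that treats a corporate suffix as a reason to annotate, never to drop.
The suffix pattern and function name are assumptions; a name alone does not establish
tax classification, which is what the vendor's Form W-9 reports.

```python
import re

# Assumption: suffixes that suggest, but do not prove, a corporation.
CORP_PATTERN = re.compile(r"\b(inc|incorporated|corp|corporation)\b", re.IGNORECASE)


def annotate_corporations(totals: dict) -> list:
    """Hypothetical helper: keeps every vendor and notes likely corporations."""
    rows = []
    for name, total in totals.items():
        note = ""
        if CORP_PATTERN.search(name):
            note = "Possible corporation; confirm exemption with accountant."
        rows.append((name, total, note))
    return rows


print(annotate_corporations({"Smith Consulting Inc.": 4500}))
```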

---

## Tax advice boundary

**BAD:** "You should use a SEP-IRA to reduce your tax bill."

**GOOD:** "Your accountant may recommend a SEP-IRA or Solo 401(k) contribution to
reduce taxable income — these can significantly change the estimate above."

The skill surfaces options; the accountant advises.

---

## S-corp owners

**BAD:** Apply SE tax to an S-corp owner's full income.

**GOOD:** Note that SE tax applies only to W-2 wages for S-corp shareholders, not to
K-1 distributions — and ask the user to confirm their business structure before
running calculations. If unsure, default to sole prop math and note the assumption.
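
A minimal sketch of branching on structure before any SE tax math. The entity labels and
function name are hypothetical, and the sole prop branch assumes income below the Social
Security wage base.

```python
from typing import Optional, Tuple


def se_tax_for(entity: Optional[str], net_profit: float) -> Tuple[float, str]:
    """Hypothetical helper: returns (SE tax, note to show the user)."""
    if entity == "s_corp":
        # Not applied to full income; SE tax applies only to W-2 wages, not K-1 distributions.
        return 0.0, "S-corp: SE tax applies only to W-2 wages, not K-1 distributions; tax on W-2 wages is not included."
    if entity not in ("sole_prop", None):
        raise ValueError(f"unsupported business structure: {entity}")
    # Assumption: income is below the Social Security wage base.
    tax = max(net_profit, 0.0) * 0.9235 * 0.153
    if entity is None:
        return tax, "Structure not confirmed; assumed sole proprietor."
    return tax, "Sole proprietor."
```

Returning the note alongside the number keeps the fallback assumption visible in the output.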
