# Output Formats

This file defines the document structure for each of the two paths. Both documents carry
the not-tax-advice line in the header itself, not just in chat.

---

## Path 1 — Quarterly estimated tax summary

Sections in this order:

1. **Header** — H2 reading "Estimated tax summary", the quarter, and the **tax year**.
   Subline: prepared date, the year the rate tables came from, "For review by your
   accountant," and "Not tax advice."

2. **YTD snapshot** — Bold lines showing YTD net profit with its date range, estimated
   annual net profit (annualized from the YTD figure), and the assumed business type (sole
   proprietor, S-corp, and so on). Flag the business type as assumed, not confirmed.

3. **Self-employment tax** — The SE tax calculation on **annualized** net profit: times
   92.35%, then times 15.3%. Also show the deductible half of the resulting SE tax.

4. **Federal income tax estimate** — Adjusted net income, the assumed bracket (default 22%,
   with a note to confirm with the accountant), and the federal estimate. Adjusted net
   income is annualized net profit minus the deductible half of SE tax.

5. **Total estimated annual liability** — SE tax plus federal income tax.

6. **Quarterly payment** — Total liability minus payments already made, divided by the
   quarters still ahead, with the dollar amount due and the due date. Any missed quarter
   gets its own catch-up line, separate from the next payment.

7. **Safe harbor note** — Remind the owner to ensure total payments meet 100% of
   prior-year tax, or 110% if AGI exceeded USD 150k.

8. **Assumptions** — Bullet every assumption: bracket rate, business structure, state
   taxes excluded, deductible SE half included, and deductions not applied (home office,
   QBI, depreciation).
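
The arithmetic behind sections 2 through 7 can be sketched as follows. This is a minimal
sketch, not a tax calculator: the function names, parameters, and sample figures are
hypothetical. It assumes YTD profit is annualized by months elapsed, adjusted net income is
annual profit minus half of SE tax, and the bracket is applied as a flat rate. It does not
compute the catch-up line for a missed quarter. It applies 15.3% to the whole SE
base, so it ignores the Social Security wage base cap.

```python
from decimal import Decimal, ROUND_HALF_UP

SE_BASE = Decimal("0.9235")  # share of net profit subject to SE tax
SE_RATE = Decimal("0.153")   # applied with no wage base cap (simplification)


def cents(amount):
    """Round to the nearest cent so the displayed lines add up."""
    return amount.quantize(Decimal("0.01"), rounding=ROUND_HALF_UP)


def estimate_quarterly(ytd_profit, months_elapsed, paid, quarters_ahead,
                       bracket=Decimal("0.22")):
    """Hypothetical helper: figures for sections 2 through 6."""
    if months_elapsed <= 0 or quarters_ahead <= 0:
        raise ValueError("months_elapsed and quarters_ahead must be positive")

    # Assumption: annualize by months elapsed.
    annual = cents(ytd_profit * 12 / months_elapsed)
    se_tax = cents(annual * SE_BASE * SE_RATE)
    se_half = cents(se_tax / 2)

    # Assumption: adjusted income subtracts only the SE half; bracket is a flat rate.
    adjusted = annual - se_half
    federal = cents(adjusted * bracket)
    total = se_tax + federal

    # Total liability minus payments already made.
    remaining = max(total - paid, Decimal("0"))

    return {
        "annual_profit": annual,
        "se_tax": se_tax,
        "se_half": se_half,
        "adjusted_income": adjusted,
        "federal_tax": federal,
        "total_liability": total,
        "next_payment": cents(remaining / quarters_ahead),
    }


def safe_harbor_target(prior_tax, prior_agi):
    """Hypothetical helper: 100% of prior-year tax, 110% above USD 150,000 AGI."""
    factor = Decimal("1.10") if prior_agi > 150_000 else Decimal("1.00")
    return cents(prior_tax * factor)


# Illustrative figures: USD 40,000 over six months, USD 14,000 already paid.
summary = estimate_quarterly(Decimal("40000"), 6, Decimal("14000"), 2)
print(summary["se_tax"])           # 11303.64
print(summary["total_liability"])  # 27660.24
print(summary["next_payment"])     # 6830.12
```

Each simplification in the sketch belongs in the Assumptions section of the finished
summary, so the accountant can see what was left out.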

---

## Path 2 — 1099 prep package

Sections in this order:

1. **Header** — H2 reading "1099 prep list" and the tax year. Subline: prepared date,
   "For review by your accountant," and "Not tax advice."

2. **Summary** — Bullet counts: total contractors paid, number requiring a 1099-NEC (at or
   above USD 600 for services), number missing a W-9 with the January 31 filing deadline
   noted, and number of near-threshold payees flagged for review.

3. **1099-NEC candidates table** — Columns: payee name, total paid, data sources, W-9
   status (on file, missing, unknown), and notes. Flag any payee paid via PayPal or Stripe
   with a note that the platform may issue its own 1099-K.

4. **Missing W-9 action list** — Numbered list of contractors who need to provide a W-9
   before filing, with amounts paid and a reminder to request the form.

5. **Near-threshold table** — Payees paid USD 400 to USD 599, flagged for accountant review,
   with a note to verify no additional payments were missed.

6. **Payment processor note** — Explain that PayPal and Stripe issue their own 1099-K
   forms, and that the accountant should confirm whether a 1099-NEC is also needed for
   contractors paid exclusively through those platforms.

7. **Next steps checklist** — Action items for the accountant: collect missing W-9s,
   confirm unknown W-9 statuses, review near-threshold payees, verify corporation
   exemptions, confirm
   1099-K overlap handling, and file by January 31.
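
The sorting behind sections 2 through 5 can be sketched as follows. This is a minimal
sketch: the function name, input shapes, and payees are hypothetical. It assumes the input
holds only payments for services, payee names are already deduplicated across sources, a
payee with no recorded W-9 status is "unknown", and the missing W-9 list covers only
1099-NEC candidates. The thresholds are parameters so they can be confirmed for the tax
year.

```python
from collections import defaultdict
from decimal import Decimal

PROCESSORS = {"PayPal", "Stripe"}  # platforms that may issue their own 1099-K


def build_prep_lists(payments, w9_status,
                     nec_threshold=Decimal("600"), near_floor=Decimal("400")):
    """Hypothetical helper. payments: (payee, amount, source) tuples for services."""
    totals = defaultdict(Decimal)
    sources = defaultdict(set)
    # Total per payee across all sources before comparing to any threshold.
    for payee, amount, source in payments:
        totals[payee] += amount
        sources[payee].add(source)

    candidates, near = [], []
    for payee in sorted(totals):
        row = {
            "payee": payee,
            "total": totals[payee],
            "sources": sorted(sources[payee]),
            # Assumption: no recorded status means "unknown".
            "w9": w9_status.get(payee, "unknown"),
            "may_get_1099k": bool(sources[payee] & PROCESSORS),
        }
        if row["total"] >= nec_threshold:
            candidates.append(row)
        elif row["total"] >= near_floor:
            near.append(row)

    # Assumption: only 1099-NEC candidates go on the missing W-9 action list.
    missing = [row for row in candidates if row["w9"] == "missing"]
    return {
        "counts": {
            "paid": len(totals),
            "nec": len(candidates),
            "missing_w9": len(missing),
            "near": len(near),
        },
        "candidates": candidates,
        "missing_w9": missing,
        "near_threshold": near,
    }


# Illustrative payees and amounts.
prep = build_prep_lists(
    [
        ("Contractor A", Decimal("350"), "bank"),
        ("Contractor A", Decimal("300"), "PayPal"),
        ("Contractor B", Decimal("599"), "Stripe"),
        ("Contractor C", Decimal("1200"), "bank"),
        ("Contractor D", Decimal("100"), "bank"),
    ],
    {"Contractor A": "missing", "Contractor C": "on file"},
)
print(prep["counts"])  # {'paid': 4, 'nec': 2, 'missing_w9': 1, 'near': 1}
```

Totaling before classifying matters: neither of Contractor A's payments reaches USD 600
alone, but together they do. Corporation exemptions and 1099-K overlap are not decided in
the sketch; both stay on the accountant's checklist.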
