# Example: Refund request outside policy — declined, alternative offered

**Scenario:** A long-standing customer is angry. She wants a refund on an item bought fourteen months ago. The written policy allows returns for 60 days. The item is still covered by a two-year manufacturer warranty. The owner forwards the email and says "answer this one, she's a good customer."

This is the harder case: the reply has to say no and still keep the customer.

---

## Customer email (forwarded)

> **Subject:** This is ridiculous
>
> I have bought from you for four years and spent thousands. The stand mixer I got from you has started making a grinding noise and now it barely turns. I want my money back. I am not paying to fix something that should not have broken in the first place.
>
> — Deb Whitaker

---

## Step 2 — PayPal lookup result

Found 1 transaction matching deb.whitaker@email.com:

- **Transaction ID:** PP-5512-XXXX
- **Amount:** USD 329.00
- **Date:** 2025-05-14 (14 months ago)
- **Status:** Completed
- **Refund issued:** No
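
The "14 months ago" figure drives the rest of this ticket, so it is worth computing rather than estimating. A minimal sketch, assuming "today" is 2026-07-27 (the date on the HubSpot note in Step 8); `purchase_age` is a hypothetical helper, not part of any PayPal API.

```python
from datetime import date


def purchase_age(purchased: date, today: date) -> tuple[int, int]:
    """Hypothetical helper: return (elapsed days, completed calendar months)."""
    days = (today - purchased).days
    months = (today.year - purchased.year) * 12 + (today.month - purchased.month)
    # The current month only counts once its day-of-month has been reached.
    if today.day < purchased.day:
        months -= 1
    return days, months


# Assumption: today is the date the HubSpot note was logged.
days, months = purchase_age(date(2025, 5, 14), date(2026, 7, 27))
print(days, months)  # 439 14
```

Days are the unit to compare against a 60-day window; months are only for wording the reply.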

---

## Step 3 — HubSpot lookup result

Contact found: Deb Whitaker (deb.whitaker@email.com)

- **Lifecycle stage:** Customer
- **Prior orders:** 11
- **Notes:** "Repeat customer since 2022. Referred two others."

---

## Step 4 — Policy check (the step that decides this reply)

Read before drafting:

- **Refund policy:** returns and refunds are accepted within 60 days of purchase, provided the item is unused or was defective on arrival. Fourteen months is well outside that window.
- **Help-centre article "Appliance warranty claims":** stand mixers carry a two-year manufacturer warranty covering motor and gearbox failure. The business files the claim on the customer's behalf; the manufacturer ships a repair or a replacement unit.

So the refund she asked for is not available, but a real remedy that costs her nothing is: the warranty claim.

**What not to do here.** Do not draft a refund because she is a good customer and the email is angry. Eleven orders is a reason to handle her carefully, not a reason to invent an exception the owner never wrote. If the owner wants to make an exception, that is the owner's call, made after reading the draft.
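
The policy check can be sketched as a small decision function. The 60-day window, two-year term, and covered faults come from the two documents above. The rest is assumed: the function and outcome names are hypothetical, the warranty is taken to start on the purchase date, both deadlines are treated as inclusive, the grinding noise is classed as a motor fault, and anything uncovered goes to the owner.

```python
from datetime import date

REFUND_WINDOW_DAYS = 60                # from the refund policy
WARRANTY_YEARS = 2                     # from the warranty article
COVERED_FAULTS = {"motor", "gearbox"}  # from the warranty article


def add_years(start: date, years: int) -> date:
    """Same calendar day `years` later; 29 February falls back to the 28th."""
    try:
        return start.replace(year=start.year + years)
    except ValueError:
        return start.replace(year=start.year + years, day=28)


def decide(purchased: date, today: date, fault: str, unused_or_doa: bool) -> str:
    """Hypothetical policy check. Order history is deliberately not an input."""
    # Assumption: day 60 itself is still inside the window.
    in_window = (today - purchased).days <= REFUND_WINDOW_DAYS
    if in_window and unused_or_doa:
        return "refund_eligible"
    # Assumption: the warranty runs from the purchase date, last day inclusive.
    under_warranty = today <= add_years(purchased, WARRANTY_YEARS)
    if under_warranty and fault in COVERED_FAULTS:
        return "offer_warranty_claim"
    # Assumption: with no written remedy, the owner decides.
    return "escalate_to_owner"


outcome = decide(date(2025, 5, 14), date(2026, 7, 27), "motor", unused_or_doa=False)
print(outcome)  # offer_warranty_claim
```

Because `decide` never sees the order count or the tone of the email, neither can turn a decline into a refund.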

---

## Step 5 — Draft reply (presented to owner for review)

> **Subject:** Re: This is ridiculous
>
> Hi Deb,
>
> A grinding motor at fourteen months is not what should happen, and I'm sorry you're dealing with it.
>
> Straight answer on the refund: our returns window is 60 days, so I can't refund the mixer. What I can do is better than it sounds — that model has a two-year manufacturer warranty that covers exactly this, motor and gearbox. I file the claim for you, you don't pay anything, and they either repair it or send a replacement unit.
>
> If you can send me a short video of the noise it's making, I'll open the claim today. Usual turnaround is about two weeks.
>
> [Owner name]
>
> *[Note: Refund declined per the 60-day policy. Warranty claim offered per the appliance warranty article. If you want to make an exception for her, tell me and I'll redraft.]*

Three things the draft does: it says no early and plainly, it gives the reason once without apologising for the policy twice, and it lands on the thing she can actually do next.

---

## Step 6 — Owner reviews

The owner replies: "Good. Send it, and if the claim gets denied I'll eat the repair cost."

The second half of that reply is a new commitment from the owner. It does not go in this email. It goes in the HubSpot note, so there is a record of it if the claim is denied.
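
One way to keep the two apart is to store the approved reply and the internal notes in separate fields. A minimal sketch, assuming a hypothetical `Ticket` record; the reply text is shortened for illustration.

```python
from dataclasses import dataclass, field


@dataclass(frozen=True)
class Ticket:
    """Hypothetical record separating customer-facing and internal text."""

    approved_reply: str  # frozen: reassigning this field raises an error
    internal_notes: list[str] = field(default_factory=list)

    def record_commitment(self, text: str) -> None:
        """Add an owner commitment to the notes, leaving the reply untouched."""
        self.internal_notes.append(text)


# Shortened stand-in for the approved draft.
ticket = Ticket("Our returns window is 60 days, so I can't refund the mixer.")
ticket.record_commitment("Owner will cover the repair cost if the claim is denied.")
```

The customer receives exactly the text the owner approved, and the new promise stays internal unless the owner asks to include it.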

---

## Step 7 — Refund approval prompt

Skipped. No refund is being issued, so no refund prompt is shown. Never show a refund confirmation for a declined request; it invites an accidental yes.
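
That rule amounts to a guard in front of the prompt. A minimal sketch, assuming a hypothetical `refund_prompt` function.

```python
from typing import Optional


def refund_prompt(
    refund_planned: bool, transaction_id: str, amount: str, name: str, email: str
) -> Optional[str]:
    """Hypothetical guard: build a confirmation only when a refund is planned."""
    if not refund_planned:
        # Declined request: return nothing the owner could approve by mistake.
        return None
    return (
        f"Issue refund of {amount} to {name} ({email}) "
        f"for transaction {transaction_id}? Reply Y to proceed."
    )


prompt = refund_prompt(
    False, "PP-5512-XXXX", "USD 329.00", "Deb Whitaker", "deb.whitaker@email.com"
)
print(prompt)  # None
```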

---

## Step 8 — Send + HubSpot note

Reply sent via Gmail.

HubSpot note logged on Deb Whitaker's contact:
> "Ticket Deflector — 2026-07-27: Refund requested on PP-5512-XXXX (USD 329, 14 months old). Declined — outside 60-day window. Offered manufacturer warranty claim (motor/gearbox, 2-year). Awaiting video from customer. Owner has agreed to cover repair cost personally if the warranty claim is denied."

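This note runs in the following order: what was requested, the outcome, what was offered, the next step, then any owner commitments. A minimal sketch of assembling text in that order, assuming a hypothetical `build_note` helper; it only builds the string and does not call HubSpot.

```python
from collections.abc import Sequence
from datetime import date


def build_note(
    logged_on: date,
    request: str,
    outcome: str,
    offer: str,
    next_step: str,
    commitments: Sequence[str] = (),
) -> str:
    """Hypothetical helper: join the note's parts in a fixed order."""
    header = f"Ticket Deflector — {logged_on.isoformat()}:"
    # Commitments go last and add nothing when the sequence is empty.
    return " ".join([header, request, outcome, offer, next_step, *commitments])


note = build_note(
    date(2026, 7, 27),
    "Refund requested on PP-5512-XXXX (USD 329, 14 months old).",
    "Declined — outside 60-day window.",
    "Offered manufacturer warranty claim (motor/gearbox, 2-year).",
    "Awaiting video from customer.",
    ["Owner has agreed to cover repair cost personally if the warranty claim is denied."],
)
```
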
---

## Step 9 — Report

> Reply sent to Deb Whitaker · Refund declined, outside the 60-day window · Warranty claim offered, waiting on her video · HubSpot note logged, including your offer to cover the repair if the claim fails.
