# Example: Refund request — PayPal transaction found

**Scenario:** A customer emails to say their order arrived damaged and asks for a full refund. The owner forwards the email and says "answer this customer."

---

## Customer email (forwarded)

> **Subject:** Damaged product — need refund
>
> Hi, I ordered a cutting board set last month and it arrived cracked. I'd like a full refund please. My order number is PP-3847-XXXX.
>
> — Sarah M.

---

## Step 2 — PayPal lookup result

Found 1 transaction matching sarah.m@email.com. Its ID matches the order number quoted in the email:

- **Transaction ID:** PP-3847-XXXX
- **Amount:** USD 64.00
- **Date:** 2026-03-28
- **Status:** Completed
- **Refund issued:** No
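
One way to pick out the matching transaction is sketched here. `Transaction` and `find_match` are hypothetical names, not PayPal API types.

```python
from dataclasses import dataclass
from decimal import Decimal


@dataclass(frozen=True)
class Transaction:
    """Hypothetical record mirroring the lookup fields; not a PayPal API type."""
    transaction_id: str
    payer_email: str
    currency: str
    amount: Decimal
    status: str
    refund_issued: bool


def find_match(transactions, email, order_id):
    """Return the single match, or None if the owner should decide."""
    matches = [
        t for t in transactions
        if t.payer_email.lower() == email.lower() and t.transaction_id == order_id
    ]
    if len(matches) != 1:
        return None  # No match, or an ambiguous one.
    return matches[0]


lookup = [
    Transaction("PP-3847-XXXX", "sarah.m@email.com", "USD",
                Decimal("64.00"), "Completed", False),
]
match = find_match(lookup, "sarah.m@email.com", "PP-3847-XXXX")
print(match.amount)  # 64.00
```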

---

## Step 3 — HubSpot lookup result

Contact found: Sarah M. (sarah.m@email.com)

- Lifecycle stage: Customer
- Prior orders: 2
- Notes: "Returning customer — sent holiday promo Dec 2025."

---

## Step 4 — Draft reply (presented to owner for review)

> **Subject:** Re: Damaged product — need refund
>
> Hi Sarah,
>
> So sorry to hear your cutting board set arrived cracked — that's definitely not okay. I've pulled up your order and I'm issuing a full refund of USD 64.00. You should see it back on your original payment method within 3–5 business days.
>
> Thanks for letting me know, and I appreciate your patience. Really sorry about this.
>
> [Owner name]
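
The amount in the draft should come from the PayPal record rather than being retyped. A minimal sketch, assuming a hypothetical `refund_sentences` helper that fills only the refund portion of the reply and reuses the draft's 3–5 business day window as a default:

```python
from decimal import Decimal


def refund_sentences(currency, amount, window="3–5 business days"):
    """Hypothetical helper: build the refund portion of the reply."""
    # Two decimal places are assumed, which suits USD amounts.
    return (
        f"I've pulled up your order and I'm issuing a full refund of "
        f"{currency} {amount:.2f}. You should see it back on your original "
        f"payment method within {window}."
    )


# Currency and amount are taken from the PayPal lookup result.
refund_text = refund_sentences("USD", Decimal("64.00"))
print(refund_text)
```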

---

## Step 5 — Owner approves draft (no edits)

The owner approves the draft as written. The reply is not sent yet: it promises a refund, so the refund gets its own approval first.

---

## Step 6 — Refund approval prompt

> *"Issue refund of USD 64.00 to Sarah M. (sarah.m@email.com) for transaction PP-3847-XXXX? Reply Y to proceed."*

Owner replies: **Y**

→ Refund issued via PayPal.
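
This approval gate can be sketched as a function that moves no money without an explicit yes. `confirm_and_refund`, `ask`, and `issue_refund` are hypothetical stand-ins for the chat prompt and the PayPal call.

```python
from decimal import Decimal


def confirm_and_refund(name, email, transaction_id, currency, amount,
                       ask, issue_refund):
    """Refund only on an explicit Y; return True if the refund call was made.

    ask and issue_refund are hypothetical callables supplied by the caller.
    """
    prompt = (
        f"Issue refund of {currency} {amount:.2f} to {name} ({email}) "
        f"for transaction {transaction_id}? Reply Y to proceed."
    )
    # Only "Y" counts as approval; any other reply is a decline.
    if ask(prompt).strip() != "Y":
        return False
    issue_refund(transaction_id, amount)
    return True


refunds = []  # Records calls in place of a real PayPal refund.
approved = confirm_and_refund(
    "Sarah M.", "sarah.m@email.com", "PP-3847-XXXX", "USD", Decimal("64.00"),
    ask=lambda prompt: "Y",
    issue_refund=lambda txn_id, amt: refunds.append((txn_id, amt)),
)
print(approved)  # True
```

Treating every reply other than Y as a decline means an ambiguous answer costs one extra prompt instead of an unintended refund.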

---

## Step 7 — Send + HubSpot note

Reply sent via Gmail.

HubSpot note logged on Sarah M.'s contact:
> "Ticket Deflector — 2026-04-23: Customer reported damaged product. Full refund of USD 64.00 issued via PayPal (PP-3847-XXXX). Reply sent via email."
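
Because the note states that the reply was sent, it makes sense to log it only after the send succeeds. A rough sketch, where `refund_note`, `send_and_log`, `send_reply`, and `log_note` are hypothetical names rather than Gmail or HubSpot API calls, and `send_reply` is assumed to raise on failure:

```python
from datetime import date
from decimal import Decimal


def refund_note(day, issue, currency, amount, transaction_id):
    """Hypothetical helper: format the HubSpot note text."""
    return (
        f"Ticket Deflector \u2014 {day.isoformat()}: Customer reported {issue}. "
        f"Full refund of {currency} {amount:.2f} issued via PayPal "
        f"({transaction_id}). Reply sent via email."
    )


def send_and_log(reply, note, send_reply, log_note):
    """Send first, then log, using hypothetical caller-supplied callables."""
    send_reply(reply)  # Assumed to raise on failure, which skips the note.
    log_note(note)


events = []  # Records calls in place of real Gmail and HubSpot requests.
note = refund_note(date(2026, 4, 23), "damaged product", "USD",
                   Decimal("64.00"), "PP-3847-XXXX")
send_and_log(
    "Hi Sarah, ...", note,
    send_reply=lambda body: events.append("sent"),
    log_note=lambda body: events.append("logged"),
)
print(events)  # ['sent', 'logged']
```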

---

## Step 8 — Report

> Reply sent to Sarah M. · Refund of USD 64.00 issued (PP-3847-XXXX) · HubSpot note logged.
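
One possible way to assemble this line is to list only the actions that completed. `build_report`, its flags, and the fallback message are hypothetical.

```python
from decimal import Decimal


def build_report(name, currency, amount, transaction_id,
                 reply_sent, refund_issued, note_logged):
    """Hypothetical helper: summarize the completed actions on one line."""
    parts = []
    if reply_sent:
        parts.append(f"Reply sent to {name}")
    if refund_issued:
        parts.append(
            f"Refund of {currency} {amount:.2f} issued ({transaction_id})"
        )
    if note_logged:
        parts.append("HubSpot note logged")
    if not parts:
        return "No actions taken."  # Assumed fallback wording.
    line = " · ".join(parts)
    # Avoid a doubled period when the line already ends with one ("Sarah M.").
    return line if line.endswith(".") else line + "."


report = build_report("Sarah M.", "USD", Decimal("64.00"), "PP-3847-XXXX",
                      reply_sent=True, refund_issued=True, note_logged=True)
print(report)
```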
