# Gotchas — ticket-deflector

Edge cases where this skill is most likely to go wrong.

---

## Gotcha: Matching the owner's voice, not a generic "professional" tone

**Why it matters:** The value of this skill is that responses sound like the owner wrote them. The owner rewrites a bland corporate draft from scratch, so producing one saves them nothing.

### ✗ Bad

> Dear Customer,
>
> Thank you for reaching out. We apologize for any inconvenience and are committed to resolving your issue in a timely manner. Please allow 3–5 business days for processing.
>
> Sincerely, Customer Support

### ✓ Good

Read `../../../shared/voice-profile.md` first and draft in the owner's actual register. A short, direct owner gets a short, direct draft. A warm, chatty owner gets a warm draft that keeps their punctuation quirks.

If that file holds no profile yet, follow its "When there is no sample" instruction: ask for three emails the owner was happy with. If the owner declines or has nothing handy, write plainly and say the draft is un-voiced rather than inventing a personality.
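
The fallback order can be sketched as a small decision function. This is a minimal sketch: `choose_voice`, its arguments, and the action names are hypothetical.

```python
from typing import List, Optional, Tuple


def choose_voice(has_profile: bool, samples: Optional[List[str]]) -> Tuple[str, str]:
    """Return (action, message for the owner). All names here are hypothetical.

    samples is None when the owner has not been asked yet, the three emails
    when they shared them, and an empty list when they declined or had
    nothing handy.
    """
    if has_profile:
        # A saved profile wins: draft in the owner's register.
        return "draft_in_voice", ""
    if samples is None:
        # No profile and no request made yet: ask before drafting.
        return "ask_for_samples", "Can you share three emails you were happy with?"
    if samples:
        # The owner shared the three emails: draft in their register.
        return "draft_in_voice", ""
    # Nothing to imitate: write plainly and say so.
    return "draft_plain", "This draft is un-voiced."


print(choose_voice(has_profile=False, samples=[]))
```

Keeping "not asked yet" (`None`) separate from "asked, got nothing" (`[]`) stops the skill from dropping to a plain draft before the owner has had a chance to share samples.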

---

## Gotcha: Flagging data gaps inline, not at the end

**Why it matters:** If PayPal has no matching transaction and the draft says "your refund of USD 64.00 is being processed," the owner will send the customer a false claim. A data gap must be visible at the point where it affects the message.

### ✗ Bad

Draft the reply as if all data is available, then add a footnote: "Note: I couldn't find a PayPal transaction."

### ✓ Good

Insert the gap notice inside the draft at the exact sentence where it matters:

> Hi Sarah, thanks for reaching out. I've looked into your order *[Note: No PayPal transaction found for this email — verify order ID before sending]* and want to get this sorted.

The owner sees the problem before clicking send.
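
One way to enforce this is to build the notice into the sentence that depends on the missing data. A minimal sketch, assuming the lookup yields a formatted amount or `None` when PayPal has no match; `order_sentence` and `GAP_NOTE` are hypothetical names.

```python
from typing import Optional

# Hypothetical constant; the wording follows the notice used in this skill.
GAP_NOTE = (
    "*[Note: No PayPal transaction found for this email; "
    "verify order ID before sending]*"
)


def order_sentence(name: str, amount: Optional[str]) -> str:
    """Build the opening of a reply. amount is None when the lookup found nothing."""
    opening = f"Hi {name}, thanks for reaching out. I've looked into your order"
    if amount is None:
        # The notice takes the slot where the order details would have gone,
        # and no amount is stated.
        return f"{opening} {GAP_NOTE} and want to get this sorted."
    return f"{opening} for {amount} and want to get this sorted."


print(order_sentence("Sarah", None))
```

Because the notice and the amount share one slot, a draft cannot state an amount and report the gap at the same time.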

---

## Gotcha: Multiple PayPal transactions for the same customer

**Why it matters:** When a customer has two orders (one refunded, one not), a simple "most recent" lookup can pick the wrong one, and the draft then describes the wrong order.

### ✗ Bad

Auto-pick the most recent transaction and proceed without telling the owner.

### ✓ Good

Surface all matching transactions and pause:

> *"Found 2 PayPal transactions for this customer: (1) USD 49.00 · 2026-03-14 · Completed · (2) USD 129.00 · 2026-04-01 · Completed. Which one is this about?"*

Wait for the owner to confirm before writing the draft.
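
The pause can be sketched as a lookup that returns a question instead of a transaction whenever there is more than one match. This is a minimal sketch: `Transaction`, its fields, and `resolve_transaction` are hypothetical and do not mirror PayPal's API, and proceeding without asking on a single match is an assumption.

```python
from dataclasses import dataclass
from typing import List, Optional, Tuple


@dataclass(frozen=True)
class Transaction:
    """Hypothetical record; not PayPal's schema."""
    currency: str
    amount: str
    date: str  # ISO 8601 (YYYY-MM-DD), so string order is date order
    status: str


def resolve_transaction(
    matches: List[Transaction],
) -> Tuple[Optional[Transaction], Optional[str]]:
    """Return (transaction, None), (None, question), or (None, None) for no match."""
    if not matches:
        # No match is a data gap, flagged inline in the draft instead.
        return None, None
    if len(matches) == 1:
        # Assumption: a single match is safe to use without asking.
        return matches[0], None
    # Several matches: list them all, oldest first, and pick none.
    ordered = sorted(matches, key=lambda t: t.date)
    items = " · ".join(
        f"({i}) {t.currency} {t.amount} · {t.date} · {t.status}"
        for i, t in enumerate(ordered, start=1)
    )
    question = (
        f"Found {len(ordered)} PayPal transactions for this customer: "
        f"{items}. Which one is this about?"
    )
    return None, question


chosen, question = resolve_transaction([
    Transaction("USD", "129.00", "2026-04-01", "Completed"),
    Transaction("USD", "49.00", "2026-03-14", "Completed"),
])
print(question)
```

The date sort only orders the list shown to the owner; it never selects a transaction.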
